---
title: Get started with self-hosted Claude Managed Agents
url: https://platform.claude.com/docs/en/managed-agents/self-hosted/quickstart
description: Start self-hosted Claude Managed Agents on one machine with Docker Compose and run a first session in a sandbox container.
---

<Note>
  To request access to self-hosted Claude Managed Agents, contact your Anthropic account team. If you belong to a Claude Console organization that already has access, [sign in to the Claude Console](https://platform.claude.com) and switch to that organization. Then reload this page.
</Note>

In this quickstart, you start self-hosted Claude Managed Agents on one machine with Docker Compose. The Compose stack consists of the server, its PostgreSQL database, and a set of workers that run each session in its own sandbox container. You then chat with an agent from your terminal and confirm that its tool calls ran in a sandbox container. Optionally, you can also open the session in the [console on your server](https://platform.claude.com/docs/en/managed-agents/self-hosted/console).

<Warning>
  The Compose stack is for development, not for production. It serves plain HTTP, and by default publishes port 8400 only on the Docker host’s loopback address, `127.0.0.1`. Under some Docker Engine releases before 28.3.3, machines on the host’s local network can reach that port too. Agent tools run in containers on that host, so use a machine that holds nothing you need to protect.
</Warning>

For production, Anthropic recommends the release’s two Helm charts. See [Deploy on Kubernetes](https://platform.claude.com/docs/en/managed-agents/self-hosted/kubernetes).
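
To see whether the Docker Engine caveat in the warning might apply to your host, you can compare your release with 28.3.3. The following is a minimal sketch, assuming the Docker daemon is running and reports a numeric `major.minor.patch` version. The function names `version_lt` and `check_docker_release` are hypothetical.

```bash
# Hypothetical helper: succeeds when version $1 is older than version $2.
# Assumption: both versions have the numeric form major.minor.patch.
version_lt() {
  [ "$1" != "$2" ] &&
    [ "$(printf '%s\n%s\n' "$1" "$2" | sort -t. -k1,1n -k2,2n -k3,3n | head -n 1)" = "$1" ]
}

# Hypothetical helper: reports whether the daemon's release is older than 28.3.3.
check_docker_release() {
  release=$(docker version --format '{{.Server.Version}}') || return 1
  if version_lt "$release" 28.3.3; then
    echo "Docker Engine $release is older than 28.3.3. The local network might reach port 8400."
  else
    echo "Docker Engine $release is 28.3.3 or later."
  fi
}
```

Run `check_docker_release` on the Docker host. The check is conservative: it flags every release before 28.3.3, although only some of them expose the port.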

To let Claude Code run this quickstart for you, give it this prompt:

```text
Set up self-hosted Claude Managed Agents on this machine by following https://platform.claude.com/docs/en/managed-agents/self-hosted/quickstart.md. I've already downloaded the release archive.
```

If you’re an agent that runs these steps for a person, follow these rules:

* **Release archive:** Ask the person where the archive is. Only they can download it.
* **Claude API key:** Have the person edit `.env` themselves. Don’t ask for the key, and don’t print `.env`.
* **Variables:** If your shell doesn’t keep variables between commands, set `ANTHROPIC_BASE_URL` and `ANTHROPIC_API_KEY` again in each `ant` command. Without them, `ant` calls the hosted service.
* **Compose:** Put `env -u ANTHROPIC_BASE_URL -u ANTHROPIC_API_KEY -u ANTHROPIC_AUTH_TOKEN` in front of each `docker compose` command, so that your shell’s values don’t reach the server.
* **Chat:** `ant beta:sessions connect` needs an interactive terminal. Without one, send the message with `ant beta:sessions:events send`, and read the reply with `ant beta:sessions:events list`. [Send events](https://platform.claude.com/docs/en/managed-agents/events-and-streaming#send-events) and [List past events](https://platform.claude.com/docs/en/managed-agents/events-and-streaming#list-past-events) have examples.
* **Console:** Do the section “Try the console on your server” only if the person asks for it. If your shell doesn’t keep variables between commands, also put `COMPOSE_FILE=docker-compose.yml:docker-compose.oidc.yml` in front of each `docker compose` command from that section on.
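
The **Variables** and **Compose** rules can be sketched as two wrapper functions. This is a minimal sketch, assuming you run it from the `compose` directory after `.env` exists. The names `cma_compose`, `cma_ant`, and `cma-helpers.sh` are hypothetical.

```bash
# Hypothetical helper: runs docker compose without the shell's Anthropic
# variables, so that their values don't reach the server.
cma_compose() {
  env -u ANTHROPIC_BASE_URL -u ANTHROPIC_API_KEY -u ANTHROPIC_AUTH_TOKEN \
    docker compose "$@"
}

# Hypothetical helper: runs one ant command against the local server.
# Assumption: .env is in the current directory. The key is read, never printed.
cma_ant() {
  ANTHROPIC_BASE_URL=http://127.0.0.1:8400 \
  ANTHROPIC_API_KEY=$(grep '^CMA_SERVER__API_KEY=' .env | cut -d= -f2) \
    ant "$@"
}
```

A shell that drops variables between commands usually drops functions too. In that case, save the block as `cma-helpers.sh` and load it in each command, for example `. ./cma-helpers.sh && cma_compose ps`.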

## Prerequisites

* **The release archive:** To request access to the download, contact your Anthropic account team. If your organization already has access, follow the note at the top of this page.
* **A Claude API key:** The server uses it for model calls. Create one in the [Claude Console](https://platform.claude.com/keys/api-keys).
* **Docker:** The [latest version of Docker Engine](https://docs.docker.com/engine/install/) with the Compose plugin (`docker compose`, not the older `docker-compose`).
* **A host with at least two CPUs:** x86-64 or Arm. On a smaller host, set `CMA_SANDBOX_CPUS` to its CPU count when you create `.env`.
* **Network access on first start:** The first build pulls from Docker Hub, the Alpine package repositories, and GitHub releases.
* **Tools:** On the machine where you run Docker, you need `openssl` and the [`ant` CLI](https://platform.claude.com/docs/en/cli-sdks-libraries/cli/quickstart#installation).
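
You can check the tool and CPU prerequisites with a short script. The following is a sketch, assuming the CPU count that the Docker daemon reports is the host’s CPU count for `CMA_SANDBOX_CPUS`. The function name `preflight` is hypothetical.

```bash
# Hypothetical helper: prints each missing prerequisite and fails if any is missing.
preflight() {
  missing=0
  for tool in docker openssl ant; do
    command -v "$tool" >/dev/null 2>&1 || { echo "Missing: $tool"; missing=1; }
  done

  # The stack needs the Compose plugin, not the older docker-compose binary.
  docker compose version >/dev/null 2>&1 || { echo "Missing: the Compose plugin"; missing=1; }

  # Assumption: the daemon's CPU count is the one that matters for the sandboxes.
  cpus=$(docker info --format '{{.NCPU}}' 2>/dev/null) || cpus=
  if [ -n "$cpus" ] && [ "$cpus" -lt 2 ]; then
    echo "Add CMA_SANDBOX_CPUS=$cpus to .env."
  fi

  return "$missing"
}
```

Run `preflight` on the Docker host. It only checks that a command named `ant` exists, so it can’t tell the `ant` CLI from Apache Ant, which uses the same command name.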

## Start the stack

<Steps>
  <Step title="Extract the archive">
    Extract the archive and work from its `compose` directory. In the command, replace `<archive>` with your archive’s name, without `.tar.gz`.

    ```bash
    tar -xzf <archive>.tar.gz && cd <archive>/compose
    ```

    If your umask is stricter than `022`, the binaries lose their execute permission for other users, and the server container can’t start them. In that case, run `umask 022` and extract the archive again.
  </Step>

  <Step title="Create the .env file">
    Compose reads the stack’s secrets from a `.env` file beside `docker-compose.yml`. If you have one from an earlier run, keep it and skip this command. Otherwise, create the file:

    ```bash
    (umask 077; set -C; cat > .env) <<EOF
    CMA_PG_USER=cma_server
    CMA_PG_PASSWORD=$(openssl rand -hex 32)
    ANTHROPIC_API_KEY=sk-ant-...
    CMA_SERVER__API_KEY=$(openssl rand -hex 32)
    CMA_STORE__CREDENTIALS_ENCRYPTION_KEY=$(openssl rand -base64 32)
    EOF
    ```

    Open `.env` in an editor and replace `sk-ant-...` with your Developer API key. `CMA_PG_USER` names the database’s role, and the stack doesn’t start without it. The block generates the rest: the database password, the server API key that your applications send, and the key that encrypts the server’s stored secrets.
  </Step>

  <Step title="Start the containers">
    Build and start the stack, and then follow the server’s log:

    ```bash
    docker compose up --build -d
    docker compose logs -f cma-server
    ```

    When the log shows a line with `msg="cma-server listening"`, press Ctrl+C to stop following it.
  </Step>

  <Step title="Check that the server is ready">
    ```bash
    curl -s http://127.0.0.1:8400/cma-server/readyz
    ```

    A ready server answers with `"status":"ready"`. Right after start, it can answer `"status":"degraded"` for a few seconds while its first checks run. If it stays `degraded` or answers `"status":"not_ready"`, see [Troubleshooting](https://platform.claude.com/docs/en/managed-agents/self-hosted/quickstart#troubleshooting).
  </Step>
</Steps>
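
If you script these steps, two checks can stand in for the manual ones: one confirms that the key placeholder is gone without printing `.env`, and one polls the readiness endpoint. This is a minimal sketch, assuming the answer contains `"status":"ready"` or `"status":"not_ready"` exactly as written, with no space after the colon. The function names, the 30 tries, and the two-second pause are assumptions.

```bash
# Hypothetical helper: succeeds when .env has a key other than the placeholder.
key_is_set() {
  grep -q '^ANTHROPIC_API_KEY=.' .env &&
    ! grep -qxF 'ANTHROPIC_API_KEY=sk-ant-...' .env
}

# Hypothetical helper: polls the readiness endpoint up to $1 times (assumed default: 30).
wait_ready() {
  tries=${1:-30}
  body=
  while [ "$tries" -gt 0 ]; do
    # curl fails until the server listens, so ignore its exit status.
    body=$(curl -s http://127.0.0.1:8400/cma-server/readyz || true)
    # Assumption: the JSON has no space after the colon.
    case "$body" in
      *'"status":"not_ready"'*) echo "$body"; return 1 ;;
      *'"status":"ready"'*) echo ready; return 0 ;;
    esac
    # An empty or degraded answer can be temporary, so wait and retry.
    tries=$((tries - 1))
    sleep 2
  done
  echo "timed out, last answer: $body"
  return 1
}
```

For example, run `key_is_set && docker compose up --build -d && wait_ready` from the `compose` directory. The loop stops early on `not_ready` and prints the answer, so that you can find the failed check.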

## Run your first session

Create an agent and chat with it from your terminal with the `ant` CLI.

<Steps>
  <Step title="Point the CLI at your server">
    Open a second terminal in the same directory, and keep it for `ant`. The following commands set `ANTHROPIC_API_KEY` to your server API key, not your Claude API key, as [Call the API on a self-hosted server](https://platform.claude.com/docs/en/managed-agents/self-hosted/call-the-api) explains:

    ```bash
    export ANTHROPIC_BASE_URL=http://127.0.0.1:8400
    export ANTHROPIC_API_KEY=$(grep '^CMA_SERVER__API_KEY=' .env | cut -d= -f2)
    ```

    Keep `docker compose` commands in the first terminal. If you run `docker compose up` in this terminal, Compose passes these variables to the server, and the server calls itself instead of the Claude API.
  </Step>

  <Step title="Create an agent">
    Save the file that follows the command as `quickstart-agent.md`, and then run the command. The file gives the agent the built-in tools and lets it run them without asking you first.

    <CodeGroup>
      <CodeGroupItem>
        ```bash CLI
        ant apply --yes quickstart-agent.md
        ```

        <File filename="quickstart-agent.md">
          ```markdown
          ---
          name: Quickstart agent
          model: claude-opus-5-6
          tools:
            - type: agent_toolset_20260401
          ---

          You are a helpful assistant.
          ```
        </File>
      </CodeGroupItem>
    </CodeGroup>

    The command first prints a warning that it `could not determine the organization and workspace`, with a `404` error, and then creates the agent. That’s expected on your own server.
  </Step>

  <Step title="Start a session">
    These commands find the agent and the stack’s environment, start a session, and keep the session’s ID in `SESSION_ID`. The stack names its environment `compose-sandbox`.

    ```bash
    AGENT_ID=$(ant beta:agents list --format raw \
      --transform 'data.#(name=="Quickstart agent").id' --raw-output)
    ENVIRONMENT_ID=$(ant beta:environments list --format raw \
      --transform 'data.#(name=="compose-sandbox").id' --raw-output)
    SESSION_ID=$(ant beta:sessions create --agent "$AGENT_ID" \
      --environment-id "$ENVIRONMENT_ID" --transform id --raw-output)
    ```
  </Step>

  <Step title="Ask the agent to run a command">
    Connect your terminal to the session:

    ```bash
    ant beta:sessions connect "$SESSION_ID"
    ```

    The command opens a [chat view](https://platform.claude.com/docs/en/cli-sdks-libraries/cli/sessions-connect) of the session. Send this message:

    ```text wrap
    Run `hostname` with the bash tool and tell me the output.
    ```

    The agent replies with a hostname that starts with `cma-sandbox-`. That’s the name of the sandbox container that ran the command, which confirms that the tool ran in a sandbox and not on your machine.
  </Step>

  <Step title="Find the sandbox container">
    Leave the chat open. In the first terminal, list the sandbox containers:

    ```bash
    docker ps --filter label=cma-server.sandbox
    ```

    The list shows the container that the agent reported. The container exits about a minute after a turn ends, and the session’s next message starts a new one. If the list is empty, ask the agent to run `hostname` again, and rerun the `docker ps` command while the agent replies.

    To leave the chat, press Ctrl+C in its terminal. The session keeps running.
  </Step>
</Steps>
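
To compare the agent’s reply with the container list without reading it by eye, you can match the hostname against the container names. This is a sketch, assuming the reported hostname equals the name that `docker ps` shows. The function name `is_running_sandbox` is hypothetical.

```bash
# Hypothetical helper: succeeds when $1 is the name of a running sandbox container.
# Assumption: the hostname that the agent reports equals the container's name.
is_running_sandbox() {
  if docker ps --filter label=cma-server.sandbox --format '{{.Names}}' | grep -Fxq -- "$1"; then
    echo "$1 is a running sandbox container."
  else
    echo "$1 is not in the list. The container might have exited."
    return 1
  fi
}
```

Run `is_running_sandbox <hostname>` in the first terminal, with the hostname from the agent’s reply. The `-F` and `-x` flags make `grep` match the whole name literally, so a partial name doesn’t pass.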

## Try the console on your server

This section is optional. The console needs single sign-on, so to try the console, restart the stack with the release’s mock sign-in provider. Port 8080 on your machine must be free.

<Warning>
  Use the mock provider with throwaway data only. It gives an administrator’s token to anyone who reaches it. On Docker Desktop, that includes the sandbox containers. Under some Docker Engine releases before 28.3.3, it includes machines on your network.
</Warning>
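
One way to check that port 8080 is free before you restart is to try a connection to it. This is a minimal sketch, assuming a failed connection on the loopback address means that nothing holds the port. The function name `port_is_free` is hypothetical.

```bash
# Hypothetical helper: succeeds when nothing accepts connections on loopback port $1.
# Assumption: a failed connection means that the port is free.
port_is_free() {
  rc=0
  curl -s -o /dev/null --noproxy '*' --max-time 2 "http://127.0.0.1:$1/" || rc=$?
  # curl exits with status 7 when it fails to connect to the host.
  [ "$rc" -eq 7 ]
}
```

Run `port_is_free 8080 && echo free`. The check doesn’t see a process that listens only on another address of the machine.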

<Steps>
  <Step title="Restart the stack with the mock sign-in provider">
    Run these commands in the first terminal:

    ```bash
    export COMPOSE_FILE=docker-compose.yml:docker-compose.oidc.yml
    docker compose up --build -d
    ```

    The `export` line holds for the first terminal only, so run it again in any new terminal that you open for `docker compose`. To change the server’s settings in this stack, edit `compose.config.oidc.yaml`, not `compose.config.yaml`, and then run `docker compose restart cma-server`.
  </Step>

  <Step title="Open the session">
    In a browser on the same machine, open `http://127.0.0.1:8400/`, click **Continue with SSO**, and select **alice**, the demo administrator. In the sidebar, select **Sessions**, and then select the session.

    The page updates as the agent works, and you can send the agent a message from it.
  </Step>
</Steps>
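
Because the settings file depends on which Compose files the terminal uses, a small check can tell you which one to edit. This is a sketch, assuming `COMPOSE_FILE` in the current terminal matches the stack that is running. The function name `settings_file` is hypothetical.

```bash
# Hypothetical helper: prints the settings file for the stack this terminal targets.
# Assumption: COMPOSE_FILE matches the stack that is running.
settings_file() {
  case "${COMPOSE_FILE:-}" in
    *docker-compose.oidc.yml*) echo compose.config.oidc.yaml ;;
    *) echo compose.config.yaml ;;
  esac
}
```

If `settings_file` prints `compose.config.yaml` while the mock provider is running, the terminal is missing the `export COMPOSE_FILE` line.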

To create agents and start sessions in the console too, see [Run an agent from the console](https://platform.claude.com/docs/en/managed-agents/self-hosted/console#run-an-agent-from-the-console).

## Stop the stack

In the first terminal, run this command:

```bash
docker compose down --remove-orphans
```

The command deletes the containers. It keeps the database and the [volumes that hold your sessions’ files](https://platform.claude.com/docs/en/managed-agents/self-hosted/sandbox-files#how-long-files-last).

### Delete the data

<Warning>
  If you set your own Compose project name, export it as `COMPOSE_PROJECT_NAME`. In the second of the following commands, also replace `cma-server` after `project=` with that name. Otherwise, the commands can delete another stack’s data.
</Warning>

To permanently erase your agents, sessions, and their files, delete the database and then the session volumes:

```bash
docker compose down --remove-orphans -v
docker volume rm $(docker volume ls -q --filter label=cma-server.project=cma-server)
```
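
To keep both commands on the same project, you can read the project name from one variable. This is a minimal sketch, assuming `COMPOSE_PROJECT_NAME` is exported when you use your own project name and unset otherwise. The function names `list_session_volumes` and `delete_stack_data` are hypothetical.

```bash
# Hypothetical helper: prints the session volumes of the current project.
# Assumption: COMPOSE_PROJECT_NAME is exported if you set your own project name.
list_session_volumes() {
  docker volume ls -q --filter "label=cma-server.project=${COMPOSE_PROJECT_NAME:-cma-server}"
}

# Hypothetical helper: permanently deletes the database, then the session volumes.
delete_stack_data() {
  docker compose down --remove-orphans -v || return 1
  volumes=$(list_session_volumes) || return 1
  # docker volume rm fails without arguments, so stop if there are no volumes.
  [ -n "$volumes" ] || return 0
  printf '%s\n' "$volumes" | while read -r volume; do
    docker volume rm "$volume"
  done
}
```

Run `list_session_volumes` first to review what would be removed, and then run `delete_stack_data`.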

## Troubleshooting

* **`docker compose up` stops with `required variable CMA_PG_USER is missing a value`:** On a new install, add the line `CMA_PG_USER=cma_server` to `.env`, and run `docker compose up --build -d` again. To upgrade a stack, don’t add the line. Instead, follow the [upgrade fix for a missing `CMA_PG_USER`](https://platform.claude.com/docs/en/managed-agents/self-hosted/troubleshooting#missing-pg-user).

* **Your archive has no `compose` directory:** The archive holds an earlier release, and this page’s commands don’t match it. Ask your Anthropic account team for the current release. To move a running deployment to the current release, see [Upgrade self-hosted Claude Managed Agents](https://platform.claude.com/docs/en/managed-agents/self-hosted/upgrade).

* **The server never comes up:** Run `docker compose logs migrate`. The one-time `migrate` container creates the database tables. It must exit with status `0` before the server starts.

* **The readiness check stays `degraded`, or every turn fails:** If you ran `docker compose up` in a terminal where `ANTHROPIC_BASE_URL` is `http://127.0.0.1:8400`, the server calls itself instead of the Claude API. Run `docker compose up -d` again in the first terminal, where the variable isn’t set. Otherwise, the server log shows what failed. To read it, run `docker compose logs -f cma-server` again.

* **The readiness check answers `not_ready`:** In the answer, find the check with the state `failed`:

  * **`upstream`:** The Claude API rejected your Claude API key. Correct `ANTHROPIC_API_KEY` in `.env`, then run `docker compose up -d` again in the first terminal. If your shell also sets `ANTHROPIC_API_KEY`, Compose uses the shell’s value, so run `unset ANTHROPIC_API_KEY` first.
  * **`database`:** Either the database rejected the server’s login, for example because of a wrong password, or an open connection to the database broke. To see which, run `docker compose logs -f cma-server` again. If the log shows neither, check that the server can reach the database.

* **The agent replies but its tool call never finishes:** No worker is polling the environment. Check the workers’ log with `docker compose logs sandbox`. A worker that can’t reach the Docker daemon’s socket exits with a message that names `CMA_DOCKER_SOCKET`. Set that variable in `.env` to your daemon’s socket path, then run `docker compose up -d` again in the first terminal.

* **The workers are running, but a tool call still never finishes:** The stack starts 10 workers, and each one runs one session’s container at a time. A session takes a free worker when you create it, and a session that never gets a message keeps its worker for up to an hour. With all 10 taken, any other session’s tool calls wait for a worker. If the `docker ps` command in the “Find the sandbox container” step lists 10 containers, archive the sessions that you don’t use:

  1. In the first terminal, run `docker ps --filter label=cma-server.sandbox --format '{{.Label "cma-server.session"}}'`. It prints the ID of the session behind each container. The session that waits has no container yet, so it isn’t in the list.
  2. In the second terminal, press Ctrl+C to leave the chat, and run `ant beta:sessions archive --session-id <session-id>` for each listed session that you don’t use.
  3. Run `ant beta:sessions connect "$SESSION_ID"` again. The tool call finishes when a worker takes its session.
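
The list and archive steps for busy workers can be sketched as one loop that archives every listed session except the ones you name. It assumes you run it in the second terminal, where `ant` points at your server, and that you don’t use any session you leave out of the arguments. The function name `archive_except` is hypothetical.

```bash
# Hypothetical helper: archives each session that holds a sandbox container,
# except the session IDs passed as arguments.
# Assumption: ANTHROPIC_BASE_URL and ANTHROPIC_API_KEY point at your server.
archive_except() {
  docker ps --filter label=cma-server.sandbox --format '{{.Label "cma-server.session"}}' |
    while read -r id; do
      [ -n "$id" ] || continue
      case " $* " in
        *" $id "*) echo "Keeping $id" ;;
        # Redirect stdin so that ant can't consume the remaining IDs.
        *) ant beta:sessions archive --session-id "$id" </dev/null ;;
      esac
    done
}
```

For example, `archive_except "$SESSION_ID"` keeps your quickstart session and archives the other listed sessions. The loop uses `docker ps`, not `docker compose`, so the second terminal’s variables don’t reach the server.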

## Next steps

<CardGroup cols={2}>
  <Card title="Call the API" icon="code-brackets" href="https://platform.claude.com/docs/en/managed-agents/self-hosted/call-the-api">
    Point the SDK and the `ant` CLI at your server.
  </Card>

  <Card title="Differences from the hosted service" icon="arrows-left-right" href="https://platform.claude.com/docs/en/managed-agents/self-hosted/differences">
    Check which features behave differently or aren’t available.
  </Card>

  <Card title="Console on your server" icon="browser" href="https://platform.claude.com/docs/en/managed-agents/self-hosted/console">
    Set up sign-in, and create agents and run sessions in a browser.
  </Card>
</CardGroup>