---
title: Accept workload authorization grants
url: https://platform.claude.com/docs/en/managed-agents/self-hosted/accept-workload-authorization-grants
description: Set up an OAuth authorization server and an MCP server for the grants that a self-hosted Claude Managed Agents deployment signs.
---

Set up your authorization server and MCP server for the [workload authorization grants](https://platform.claude.com/docs/en/managed-agents/self-hosted/workload-authorization-grants) that a [self-hosted Claude Managed Agents](https://platform.claude.com/docs/en/managed-agents/self-hosted) deployment trades for access tokens.

## Check that your authorization server fits

The grant is a JSON Web Token (JWT), sent under the JWT bearer grant type ([RFC 7523](https://www.rfc-editor.org/rfc/rfc7523)) along with the `resource` and `scope` parameters. Its `typ` header follows the [Workload Authorization Grant](https://datatracker.ietf.org/doc/draft-carleton-workload-authz-grant/) draft specification.
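
As a minimal sketch of what your token endpoint receives, the following code parses such a request. The grant type URN and the `assertion` parameter come from RFC 7523. The function name, the URLs, the scope name, and the rule of one `resource` per request are assumptions for illustration.

```python
from urllib.parse import parse_qs, urlencode

# Grant type URN that RFC 7523 defines for JWT bearer grants.
JWT_BEARER = "urn:ietf:params:oauth:grant-type:jwt-bearer"


def parse_token_request(body: str) -> dict:
    """Hypothetical helper: extract the grant, resource, and scope from a form body."""
    params = parse_qs(body)  # Blank values are dropped, as if they were omitted.
    # Assumption: every parameter, including `resource`, appears at most once.
    if any(len(values) != 1 for values in params.values()):
        raise ValueError("invalid_request")
    form = {name: values[0] for name, values in params.items()}
    if form.get("grant_type") != JWT_BEARER:
        raise ValueError("unsupported_grant_type")
    if "assertion" not in form or "resource" not in form:
        raise ValueError("invalid_request")
    return {
        "grant": form["assertion"],
        "resource": form["resource"],
        "scope": form.get("scope"),  # None means "use the server's default".
    }


# Placeholder values: a real `assertion` is the signed grant.
example_body = urlencode({
    "grant_type": JWT_BEARER,
    "assertion": "header.claims.signature",
    "resource": "https://mcp.example.com/mcp",
    "scope": "tools.read",
})
request = parse_token_request(example_body)
```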

The deployment’s users create agents and choose the MCP server, scope, and tenant (`aud_tenant`), so make all of these checks on every request:

* The signature uses `RS256`, `ES256`, `ES384`, or `ES512` and verifies under the key set that you trust for `iss`.
* The grant’s `typ` header is `oauth-wag+jwt`, `aud` holds your issuer URL, `exp` hasn’t passed, and `jti` is new.
* The `iss` and `agent_id` claims together name an agent that the deployment’s operator listed for you. Don’t identify the agent by `sub`, which can change, or by a claim that agents share.
* The agent is allowed to use the MCP server in `resource`.
* The agent is allowed the scope that the `scope` parameter requests, or your default scope if the parameter is absent.
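
These checks can be sketched in order as follows. Every function and parameter name is hypothetical, and `verify` stands in for your JWT library’s signature check. The data shapes, the in-memory `jti` store, and the `invalid_target` code (from RFC 8707) for a disallowed `resource` are assumptions.

```python
import base64
import json
import time

ALGORITHMS = ("RS256", "ES256", "ES384", "ES512")


class GrantError(Exception):
    """Hypothetical error whose message is the OAuth error code."""


def _decode(part: str) -> dict:
    """Decode one base64url JWT segment into a JSON object."""
    value = json.loads(base64.urlsafe_b64decode(part + "=" * (-len(part) % 4)))
    if not isinstance(value, dict):
        raise ValueError("segment isn't a JSON object")
    return value


def check_grant(token, resource, scope, *, my_issuer, key_sets, agents,
                default_scope, seen_jti, verify, now=None):
    """Return the set of scopes to issue, or raise GrantError.

    Assumed shapes: key_sets maps iss to a key set, agents maps
    (iss, agent_id) to {resource: allowed scopes}, and
    verify(token, alg, key_set) returns True for a valid signature.
    """
    now = time.time() if now is None else now
    try:
        head, body, _signature = token.split(".")
        header, claims = _decode(head), _decode(body)
    except ValueError:
        raise GrantError("invalid_grant") from None

    iss, agent_id, jti = (claims.get(k) for k in ("iss", "agent_id", "jti"))
    if not all(isinstance(v, str) for v in (iss, agent_id, jti)):
        raise GrantError("invalid_grant")

    # The unverified `iss` only selects the key set that must verify the token.
    alg = header.get("alg")
    if alg not in ALGORITHMS or iss not in key_sets:
        raise GrantError("invalid_grant")
    if not verify(token, alg, key_sets[iss]):
        raise GrantError("invalid_grant")

    aud, exp = claims.get("aud"), claims.get("exp")
    audiences = aud if isinstance(aud, list) else [aud]  # String or array.
    if (header.get("typ") != "oauth-wag+jwt" or my_issuer not in audiences
            or not isinstance(exp, (int, float)) or exp <= now
            or (iss, jti) in seen_jti):
        raise GrantError("invalid_grant")
    seen_jti.add((iss, jti))  # Assumption: a set; use shared storage in practice.

    # Identify the agent by iss and agent_id together, never by `sub`.
    resources = agents.get((iss, agent_id))
    if resources is None:
        raise GrantError("invalid_grant")
    if resource not in resources:
        raise GrantError("invalid_target")  # Assumed code, from RFC 8707.

    requested = set((scope or default_scope).split())
    if not requested <= resources[resource]:
        raise GrantError("invalid_scope")
    return requested
```

The sketch records `jti` only after the signature verifies, so forged grants can’t fill the store or block real ones.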

Don’t accept grants if you can’t make one of the listed checks, or if your authorization server or the MCP server serves several tenants. In those cases, first have the operator ask their Anthropic account team.

The one exception is Keycloak, an open-source authorization server that lacks the `typ`, `agent_id`, and `resource` checks. [Set up Keycloak for workload authorization grants](https://platform.claude.com/docs/en/managed-agents/self-hosted/accept-workload-authorization-grants-keycloak) makes up for them and replaces steps 1 to 6 of the next section.

## Trust the deployment

As the authorization server’s administrator, follow these steps:

1. From the operator, get the deployment’s issuer URL and the key set at its `jwks_uri`.
2. Trust both for grants. If you fetch the key set, cache it for 5 minutes at most. If you paste it in, replace it immediately and in full with each new set, including in any registered client.
3. Issue short-lived bearer tokens and no refresh tokens. Give each an audience that only the MCP server in `resource` accepts.
4. If you also issue the deployment’s single sign-on tokens, get the `audiences` of its `auth.issuers` entry, and keep them out of agents’ tokens. An MCP server could otherwise call the deployment’s API.
5. Serve [RFC 8414](https://www.rfc-editor.org/rfc/rfc8414) or OpenID Connect metadata with no redirect. It needs the exact `issuer`, the JWT bearer grant type in `grant_types_supported`, and an `https` `token_endpoint` with no query. A token endpoint on a private address must share your issuer URL’s host.
6. If you require a client, register one that authenticates with `private_key_jwt` under the deployment’s key set, and give it an ID other than the deployment’s issuer URL. The client assertion’s `aud` is your issuer URL, and its `exp` is 150 seconds after its `iat`. Allow only the JWT bearer grant type, and accept each `jti` once.
7. Give the operator your exact issuer URL, token endpoint, scope names, and any client ID. Also tell them whether any service on those ports or on the MCP server’s port, such as an admin API, trusts the deployment’s network.
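
Steps 2, 5, and 6 can be sketched in code. All names are hypothetical, and `fetch` stands in for an HTTP request to `jwks_uri`. The sketch assumes that “host” means the hostname without the port, that 150 seconds is a safe upper bound on an assertion’s lifetime, and that the assertion’s `iss` and `sub` hold the client ID, as OpenID Connect defines for `private_key_jwt`.

```python
import time
from urllib.parse import urlsplit

JWT_BEARER = "urn:ietf:params:oauth:grant-type:jwt-bearer"


class KeySetCache:
    """Step 2 (hypothetical class): never serve a key set older than 5 minutes."""

    MAX_AGE = 300  # Seconds.

    def __init__(self, fetch, clock=time.monotonic):
        self._fetch, self._clock = fetch, clock
        self._keys, self._fetched_at = None, 0.0

    def get(self):
        now = self._clock()
        if self._keys is None or now - self._fetched_at >= self.MAX_AGE:
            # Replace the whole set. If fetch raises, the error propagates
            # and the stale set isn't returned.
            self._keys = self._fetch()
            self._fetched_at = now
        return self._keys


def metadata_problems(meta, issuer, endpoint_is_private):
    """Step 5 (hypothetical helper): list what's wrong with the metadata."""
    problems = []
    if meta.get("issuer") != issuer:  # Exact match, so a trailing slash counts.
        problems.append("issuer")
    if JWT_BEARER not in meta.get("grant_types_supported", []):
        problems.append("grant_types_supported")
    endpoint = meta.get("token_endpoint", "")
    parts = urlsplit(endpoint)
    if parts.scheme != "https" or "?" in endpoint:
        problems.append("token_endpoint")
    # Assumption: compare hostnames and ignore ports.
    if endpoint_is_private and parts.hostname != urlsplit(issuer).hostname:
        problems.append("token_endpoint host")
    return problems


def client_assertion_ok(claims, client_id, issuer, seen_jti, now):
    """Step 6 (hypothetical helper): check claims after the signature verifies."""
    aud = claims.get("aud")
    audiences = aud if isinstance(aud, list) else [aud]
    iat, exp, jti = claims.get("iat"), claims.get("exp"), claims.get("jti")
    if not all(isinstance(v, (int, float)) for v in (iat, exp)):
        return False
    if not isinstance(jti, str) or jti in seen_jti:
        return False
    if not claims.get("iss") == claims.get("sub") == client_id:
        return False
    # Assumption: treat 150 seconds as the longest lifetime to accept.
    if issuer not in audiences or exp <= now or exp - iat > 150:
        return False
    seen_jti.add(jti)
    return True
```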

## Set up the MCP server

As the MCP server’s owner, follow these steps:

1. Serve [RFC 9728](https://www.rfc-editor.org/rfc/rfc9728) metadata at the well-known address, and at any `resource_metadata` address in your `401`, with no redirect. Set `resource` to the URL that agents call, and add the authorization server’s exact issuer URL to `authorization_servers`.
2. Before you act on a request, verify or introspect its token. Check the issuer, expiry, scope, and audience.
3. Answer `401` to a missing or invalid token, and `403` to a missing scope. After a tool has started, report any failure as a tool error instead. Otherwise, the deployment can send the request again, and the tool runs twice.
4. Keep tokens out of tool results and descriptions.
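
A minimal sketch of these steps follows, without a web framework or the JSON-RPC envelope. The URLs and function names are hypothetical. `verify_token` stands in for signature verification or introspection and is assumed to return the token’s claims, with `scope` as a space-separated string, or `None`.

```python
import time

# Hypothetical URLs. RFC 9728 inserts the well-known segment before the path.
RESOURCE = "https://mcp.example.com/mcp"
ISSUER = "https://as.example.com"
METADATA_URL = "https://mcp.example.com/.well-known/oauth-protected-resource/mcp"

# Step 1: the document to serve at METADATA_URL.
METADATA = {"resource": RESOURCE, "authorization_servers": [ISSUER]}


def handle_tool_call(authorization, required_scope, run_tool, verify_token, now=None):
    """Hypothetical handler: return (status, headers, body) for one tool call."""
    now = time.time() if now is None else now
    challenge = f'Bearer resource_metadata="{METADATA_URL}"'
    unauthorized = (401, {"WWW-Authenticate": challenge}, None)

    # Step 2: finish every token check before the tool starts.
    scheme, _, token = (authorization or "").partition(" ")
    if scheme.lower() != "bearer" or not token:
        return unauthorized
    claims = verify_token(token)
    if claims is None:
        return unauthorized
    aud = claims.get("aud")
    audiences = aud if isinstance(aud, list) else [aud]
    # Assumption: the audience is the resource URL itself.
    if (claims.get("iss") != ISSUER or claims.get("exp", 0) <= now
            or RESOURCE not in audiences):
        return unauthorized
    if required_scope not in claims.get("scope", "").split():
        header = 'Bearer error="insufficient_scope"'
        return 403, {"WWW-Authenticate": header}, None

    # Step 3: after this point, a failure becomes a tool error, not an HTTP error.
    try:
        text, is_error = str(run_tool()), False
    except Exception:
        # Step 4: a fixed message, so exception text can't leak the token.
        text, is_error = "The tool failed.", True
    return 200, {}, {"content": [{"type": "text", "text": text}], "isError": is_error}
```

Because `run_tool` never receives the token, it can’t echo the token into a result.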

## Check the result

The [operator’s tests](https://platform.claude.com/docs/en/managed-agents/self-hosted/workload-authorization-grants#check-the-result) exercise only your `agent_id` and `scope` checks, and expect `invalid_grant` and `invalid_scope`, respectively. Confirm the untested checks in your configuration. A self-signed grant or client assertion must fail on its signature. Send the MCP server a working token with two letters near its end swapped, then a valid token for another audience. Each request must get `401`.
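
The two MCP server checks can be scripted along these lines. The function names are hypothetical, and the sketch assumes a server that takes JSON-RPC over HTTP `POST` and checks the token on a `ping` request.

```python
import json
import urllib.error
import urllib.request


def swap_near_end(token: str) -> str:
    """Hypothetical helper: swap the last adjacent pair of different letters."""
    chars = list(token)
    start = token.rfind(".") + 1  # Stay in a JWT's signature; 0 for opaque tokens.
    for i in range(len(chars) - 2, start - 1, -1):
        a, b = chars[i], chars[i + 1]
        if a != b and a.isalpha() and b.isalpha():
            chars[i], chars[i + 1] = b, a
            return "".join(chars)
    raise ValueError("no pair of different letters to swap")


def status_for(url: str, token: str) -> int:
    """Hypothetical helper: send a ping (assumed method) and return the HTTP status."""
    body = json.dumps({"jsonrpc": "2.0", "id": 1, "method": "ping"}).encode()
    request = urllib.request.Request(url, data=body, method="POST", headers={
        "Authorization": f"Bearer {token}",
        "Content-Type": "application/json",
        "Accept": "application/json, text/event-stream",
    })
    try:
        with urllib.request.urlopen(request, timeout=10) as response:
            return response.status
    except urllib.error.HTTPError as error:
        return error.code  # urlopen raises for statuses such as 401.


def rejects_bad_tokens(url: str, working: str, other_audience: str) -> bool:
    """Return True if both bad tokens get 401."""
    return all(status_for(url, t) == 401
               for t in (swap_near_end(working), other_audience))


tampered = swap_near_end("aaa.bbb.QRs7")  # "aaa.bbb.QsR7"
```

Swapping two different letters always changes a character other than the last one. That matters because the last base64url character can carry unused bits that some decoders ignore, so editing it alone might leave the signature valid.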