---
title: Call the API on a self-hosted server
url: https://platform.claude.com/docs/en/managed-agents/self-hosted/call-the-api
description: Point the official SDK, cURL, or the ant CLI at your self-hosted Claude Managed Agents server, start a session, and read the agent's reply. Then connect workers of your own, if you need them.
---

<Note>
  To request access to self-hosted Claude Managed Agents, contact your Anthropic account team. If you belong to a Claude Console organization that already has access, [sign in to the Claude Console](https://platform.claude.com) and switch to that organization. Then reload this page.
</Note>

A self-hosted Claude Managed Agents server has the same API as Anthropic’s hosted [Managed Agents](https://platform.claude.com/docs/en/managed-agents/overview) service. Your code calls it with the official SDK, cURL, or the `ant` CLI. Two things change: the base URL is your server’s address, and the API key is your [server API key](https://platform.claude.com/docs/en/managed-agents/self-hosted#the-three-credentials) instead of a Claude API key.

To create agents and run sessions in a browser, see [Use the console on your server](https://platform.claude.com/docs/en/managed-agents/self-hosted/console).

## Prerequisites

* **A running server:** Start one with [Get started with self-hosted Claude Managed Agents](https://platform.claude.com/docs/en/managed-agents/self-hosted/quickstart) or [Deploy on Kubernetes](https://platform.claude.com/docs/en/managed-agents/self-hosted/kubernetes).
* **Access to the server:** If someone else runs the server, ask them for its address and how to authenticate. If they use single sign-on, see [Let developers log in from a terminal](https://platform.claude.com/docs/en/managed-agents/self-hosted/configure#let-developers-log-in-from-a-terminal).
* **The `ant` CLI:** Install the latest version, as the [CLI quickstart](https://platform.claude.com/docs/en/cli-sdks-libraries/cli/quickstart#installation) shows.

## Point your client at your server

The SDK and the `ant` CLI read the server address from `ANTHROPIC_BASE_URL` and the API key from `ANTHROPIC_API_KEY`. Set both variables in a terminal that you keep for this server.

For the [quickstart stack](https://platform.claude.com/docs/en/managed-agents/self-hosted/quickstart), run these commands from the directory that holds your `.env` file:

```bash
export ANTHROPIC_BASE_URL=http://127.0.0.1:8400
export ANTHROPIC_API_KEY=$(grep '^CMA_SERVER__API_KEY=' .env | cut -d= -f2)
```

On Kubernetes, set the two variables as [Run a session](https://platform.claude.com/docs/en/managed-agents/self-hosted/kubernetes#run-a-session) shows, and keep its port-forward running.

In that terminal, every `ant` command, such as `ant beta:agents list`, reaches your server. Don’t run Claude Code or `docker compose` there, because both read the same variables and would pick up your server’s address and key.
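
If you'd rather not export the key into a whole terminal, you can set the two variables for one process only. The following minimal sketch builds them from the text of the quickstart `.env` file. The `server_env` helper is hypothetical, and it assumes that the key is unquoted in the file.

```python
def server_env(env_text: str, base_url: str = "http://127.0.0.1:8400") -> dict[str, str]:
    """Hypothetical helper: return the two variables for a quickstart server."""
    prefix = "CMA_SERVER__API_KEY="
    for line in env_text.splitlines():
        if line.startswith(prefix):
            # Assumption: the value is unquoted. Keep everything after the first "=".
            return {
                "ANTHROPIC_BASE_URL": base_url,
                "ANTHROPIC_API_KEY": line[len(prefix):],
            }
    raise KeyError("CMA_SERVER__API_KEY isn't set in the .env text")
```

Merge the result into the environment of a child process, for example through the `env` argument of `subprocess.run`. Only that process sees the values, so other tools in the terminal keep their own settings.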

## Start a session

A session needs the ID of an agent and the ID of an environment:

* **Agent:** Create one as [Create an agent](https://platform.claude.com/docs/en/managed-agents/agent-setup#create-an-agent) shows, with your client pointed at your server. If you send raw HTTP requests, replace `https://api.anthropic.com` in the URL with `$ANTHROPIC_BASE_URL`. If your server refuses the model, see [Use a newer model](https://platform.claude.com/docs/en/managed-agents/self-hosted/inference-provider#use-a-newer-model).
* **Environment:** The quickstart stack creates one named `compose-sandbox`, and the Helm charts create one named `default`. `ant beta:environments list` prints each environment’s name and ID. If you run your own workers, use the environment ID that the admin CLI prints in [Run your own workers](https://platform.claude.com/docs/en/managed-agents/self-hosted/call-the-api#point-a-worker-at-your-server).

Put your two IDs in your shell, in place of these example IDs:

```bash
export AGENT_ID=agent_011CYm1BLqPXpQRk5khsSXrs
export ENVIRONMENT_ID=env_01595EKxaaTTGwwY3kyXdtbs
```

The following example creates a session and sends its first message in the same request:

<CodeGroup>
  ```bash cURL
  curl -sS --fail-with-body "$ANTHROPIC_BASE_URL/v1/sessions" \
    -H "x-api-key: $ANTHROPIC_API_KEY" \
    -H "anthropic-version: 2026-10-21" \
    -H "anthropic-beta: managed-agents-2026-04-01" \
    -H "content-type: application/json" \
    -d '{
      "agent": "'"$AGENT_ID"'",
      "environment_id": "'"$ENVIRONMENT_ID"'",
      "initial_events": [
        {
          "type": "user.message",
          "content": [{"type": "text", "text": "List the files in the working directory."}]
        }
      ]
    }'
  ```

  ```bash CLI
  ant beta:sessions create --agent "$AGENT_ID" --environment-id "$ENVIRONMENT_ID" \
    --initial-event '{type: user.message, content: [{type: text, text: "List the files in the working directory."}]}'
  ```

  ```python Python
  import os

  from anthropic import Anthropic

  client = Anthropic()

  session = client.beta.sessions.create(
      agent=os.environ["AGENT_ID"],
      environment_id=os.environ["ENVIRONMENT_ID"],
      initial_events=[
          {
              "type": "user.message",
              "content": [
                  {"type": "text", "text": "List the files in the working directory."}
              ],
          },
      ],
  )
  print(session.id)
  ```

  ```typescript TypeScript
  import Anthropic from "@anthropic-ai/sdk";

  const client = new Anthropic();

  const session = await client.beta.sessions.create({
    agent: process.env["AGENT_ID"]!,
    environment_id: process.env["ENVIRONMENT_ID"]!,
    initial_events: [
      {
        type: "user.message",
        content: [{ type: "text", text: "List the files in the working directory." }]
      }
    ]
  });
  console.log(session.id);
  ```

  ```csharp C#
  using System;
  using Anthropic;
  using Anthropic.Models.Beta.Agents;
  using Anthropic.Models.Beta.Sessions;
  using Anthropic.Models.Beta.Sessions.Events;

  AnthropicClient client = new();

  var session = await client.Beta.Sessions.Create(new()
  {
      Agent = Environment.GetEnvironmentVariable("AGENT_ID")!,
      EnvironmentID = Environment.GetEnvironmentVariable("ENVIRONMENT_ID")!,
      InitialEvents =
      [
          new BetaManagedAgentsUserMessageEventParams
          {
              Content =
              [
                  new BetaManagedAgentsTextBlock
                  {
                      Text = "List the files in the working directory.",
                  },
              ],
          },
      ],
  });
  Console.WriteLine(session.ID);
  ```

  ```go Go
  package main

  import (
  	"context"
  	"fmt"
  	"os"

  	"github.com/anthropics/anthropic-sdk-go/v2"
  )

  func main() {
  	client := anthropic.NewClient()

  	session, err := client.Beta.Sessions.New(context.Background(), anthropic.BetaSessionNewParams{
  		Agent: anthropic.BetaSessionNewParamsAgentUnion{
  			OfString: anthropic.String(os.Getenv("AGENT_ID")),
  		},
  		EnvironmentID: os.Getenv("ENVIRONMENT_ID"),
  		InitialEvents: []anthropic.BetaSessionNewParamsInitialEventUnion{{
  			OfUserMessage: &anthropic.BetaManagedAgentsUserMessageEventParams{
  				Content: []anthropic.BetaManagedAgentsUserMessageEventParamsContentUnion{{
  					OfText: &anthropic.BetaManagedAgentsTextBlockParam{
  						Text: "List the files in the working directory.",
  					},
  				}},
  			},
  		}},
  	})
  	if err != nil {
  		panic(err)
  	}
  	fmt.Println(session.ID)
  }
  ```

  ```java Java
  import com.anthropic.client.AnthropicClient;
  import com.anthropic.client.okhttp.AnthropicOkHttpClient;
  import com.anthropic.models.beta.sessions.SessionCreateParams;
  import com.anthropic.models.beta.sessions.events.BetaManagedAgentsUserMessageEventParams;

  void main() {
      AnthropicClient client = AnthropicOkHttpClient.fromEnv();

      var session = client.beta().sessions().create(SessionCreateParams.builder()
          .agent(System.getenv("AGENT_ID"))
          .environmentId(System.getenv("ENVIRONMENT_ID"))
          .addInitialEvent(BetaManagedAgentsUserMessageEventParams.builder()
              .addTextContent("List the files in the working directory.")
              .build())
          .build());
      IO.println(session.id());
  }
  ```

  ```php PHP
  <?php

  use Anthropic\Client;

  $client = new Client();

  $session = $client->beta->sessions->create(
      agent: (string) getenv('AGENT_ID'),
      environmentID: (string) getenv('ENVIRONMENT_ID'),
      initialEvents: [
          [
              'type' => 'user.message',
              'content' => [['type' => 'text', 'text' => 'List the files in the working directory.']],
          ],
      ],
  );
  echo $session->id, "\n";
  ```

  ```ruby Ruby
  require "anthropic"

  client = Anthropic::Client.new

  session = client.beta.sessions.create(
    agent: ENV.fetch("AGENT_ID"),
    environment_id: ENV.fetch("ENVIRONMENT_ID"),
    initial_events: [
      {
        type: :"user.message",
        content: [{type: :text, text: "List the files in the working directory."}]
      }
    ]
  )
  puts session.id
  ```

  ```rust Rust
  use anthropic::{
      Client,
      types::beta::sessions::{BetaManagedAgentsSessionInitialEventParams, SessionCreateParams},
  };

  #[tokio::main]
  async fn main() -> anyhow::Result<()> {
      let client = Client::from_env()?;

      let task = "List the files in the working directory.";
      let event = BetaManagedAgentsSessionInitialEventParams::user_message(task);
      let params = SessionCreateParams::builder()
          .agent(std::env::var("AGENT_ID")?)
          .environment_id(std::env::var("ENVIRONMENT_ID")?)
          .add_initial_event(event)
          .build();
      let session = client.beta().sessions().create(params).await?;
      println!("{}", session.id);
      Ok(())
  }
  ```
</CodeGroup>

The response holds the session’s ID, which starts with `sesn_`. The agent starts work at once. Its built-in tools, such as `bash`, run on a worker that serves the environment.
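
If you created the session with cURL, you can pull the ID out of the JSON response for later commands. This sketch assumes that the ID is in a top-level `id` field, as `session.id` in the SDK examples suggests. The `export_session_id` helper is hypothetical.

```python
import json
import shlex


def export_session_id(response_body: str) -> str:
    """Hypothetical helper: turn a create-session response into an export line."""
    # Assumption: the session's ID is the top-level "id" field.
    session_id = json.loads(response_body)["id"]
    if not session_id.startswith("sesn_"):
        raise ValueError(f"not a session ID: {session_id}")
    # Quote the value so that the line is safe to paste into a shell.
    return f"export SESSION_ID={shlex.quote(session_id)}"


print(export_session_id('{"id": "sesn_011CZkZAtmR3yMPDzynEDxu7"}'))
# export SESSION_ID=sesn_011CZkZAtmR3yMPDzynEDxu7
```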

To watch the session, open the [console on your server](https://platform.claude.com/docs/en/managed-agents/self-hosted/console) in a browser, select **Sessions**, and then select the session. A session that you started with the server API key, as on this page, appears only to administrators.

To follow the session in your terminal instead, pass its ID to [`ant beta:sessions connect`](https://platform.claude.com/docs/en/cli-sdks-libraries/cli/sessions-connect):

```bash
ant beta:sessions connect sesn_011CZkZAtmR3yMPDzynEDxu7
```

For what else a session can do, such as pinning an agent version, see [Start a session](https://platform.claude.com/docs/en/managed-agents/sessions).

## Send a message and read the reply

Put your session’s ID in your shell, in place of this example ID:

```bash
export SESSION_ID=sesn_011CZkZAtmR3yMPDzynEDxu7
```

Wait until the session is idle before you run the next example. The example stops reading when a turn ends. If an earlier turn is still running, its end can stop the example before the reply to your message arrives. The console and `ant beta:sessions connect` both show the session’s status.
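
To wait in code, one option is to poll the status until the earlier turn ends. In this sketch, `get_status` is a hypothetical function that you supply to look up the session’s status. The values `idle` and `terminated` are assumptions based on the event names on this page.

```python
import time
from collections.abc import Callable


def wait_until_idle(
    get_status: Callable[[], str],  # Hypothetical: returns the session's status.
    timeout: float = 300.0,
    interval: float = 2.0,
) -> None:
    """Poll until the session is idle, or raise an error."""
    deadline = time.monotonic() + timeout
    while True:
        status = get_status()
        # Assumption: the status values match the session.status_* event names.
        if status == "idle":
            return
        if status == "terminated":
            raise RuntimeError("the session ended before it became idle")
        if time.monotonic() >= deadline:
            raise TimeoutError(f"the session is still {status}")
        time.sleep(interval)
```

A session that pauses for a tool call also sends `session.status_idle`, so an `idle` status alone might not mean that the turn is over.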

The following example sends a message and prints the agent’s reply. It opens the session’s event stream first, because a stream delivers only the events that come after it opens:

<CodeGroup exclude="shell">
  <CodeGroupItem language="cURL">
    This workflow needs more logic than a single shell command. Use the [Anthropic SDK](https://platform.claude.com/docs/en/cli-sdks-libraries/overview) to run it.
  </CodeGroupItem>

  <CodeGroupItem language="CLI">
    This workflow needs more logic than a single shell command. To send messages and read the replies in your terminal, use [`ant beta:sessions connect`](https://platform.claude.com/docs/en/cli-sdks-libraries/cli/sessions-connect).
  </CodeGroupItem>

  ```python Python
  import os

  from anthropic import Anthropic

  client = Anthropic()
  session_id = os.environ["SESSION_ID"]

  with client.beta.sessions.events.stream(session_id) as stream:
      client.beta.sessions.events.send(
          session_id,
          events=[
              {
                  "type": "user.message",
                  "content": [
                      {"type": "text", "text": "Summarize what you did in one sentence."}
                  ],
              },
          ],
      )

      for event in stream:
          match event.type:
              case "agent.message":
                  for block in event.content:
                      if block.type == "text":
                          print(block.text, end="")
              case "session.error":
                  error_message = event.error.message if event.error else "unknown"
                  print(f"\n[Error: {error_message}]")
              case "session.status_idle":
                  if event.stop_reason.type != "requires_action":
                      break
              case "session.status_terminated":
                  break
  ```

  ```typescript TypeScript
  import Anthropic from "@anthropic-ai/sdk";

  const client = new Anthropic();
  const sessionId = process.env["SESSION_ID"]!;

  const stream = await client.beta.sessions.events.stream(sessionId);
  await client.beta.sessions.events.send(sessionId, {
    events: [
      {
        type: "user.message",
        content: [{ type: "text", text: "Summarize what you did in one sentence." }]
      }
    ]
  });

  events: for await (const event of stream) {
    switch (event.type) {
      case "agent.message":
        for (const block of event.content) {
          if (block.type === "text") {
            process.stdout.write(block.text);
          }
        }
        break;
      case "session.error":
        console.log(`\n[Error: ${event.error?.message ?? "unknown"}]`);
        break;
      case "session.status_idle":
        if (event.stop_reason.type !== "requires_action") {
          break events;
        }
        break;
      case "session.status_terminated":
        break events;
    }
  }
  ```

  ```csharp C#
  using System;
  using Anthropic;
  using Anthropic.Models.Beta.Sessions.Events;

  AnthropicClient client = new();
  var sessionId = Environment.GetEnvironmentVariable("SESSION_ID")!;

  using var stream = await client.Beta.Sessions.Events.WithRawResponse.StreamStreaming(sessionId);
  await client.Beta.Sessions.Events.Send(sessionId, new()
  {
      Events =
      [
          new BetaManagedAgentsUserMessageEventParams
          {
              Content = [new BetaManagedAgentsTextBlock { Text = "Summarize what you did in one sentence." }],
          },
      ],
  });

  await foreach (var streamEvent in stream.Enumerate())
  {
      if (streamEvent.Value is BetaManagedAgentsAgentMessageEvent message)
      {
          foreach (var block in message.Content)
          {
              if (block.Value is BetaManagedAgentsTextBlock textBlock)
              {
                  Console.Write(textBlock.Text);
              }
          }
      }
      else if (streamEvent.Value is BetaManagedAgentsSessionErrorEvent error)
      {
          Console.WriteLine($"\n[Error: {error.Error?.Message ?? "unknown"}]");
      }
      else if (streamEvent.Value is BetaManagedAgentsSessionStatusIdleEvent idle
          && idle.StopReason?.Value is not BetaManagedAgentsSessionRequiresAction)
      {
          break;
      }
      else if (streamEvent.Value is BetaManagedAgentsSessionStatusTerminatedEvent)
      {
          break;
      }
  }
  ```

  ```go Go
  package main

  import (
  	"cmp"
  	"context"
  	"fmt"
  	"os"

  	"github.com/anthropics/anthropic-sdk-go/v2"
  )

  func main() {
  	client := anthropic.NewClient()
  	ctx := context.Background()
  	sessionID := os.Getenv("SESSION_ID")

  	stream := client.Beta.Sessions.Events.StreamEvents(ctx, sessionID, anthropic.BetaSessionEventStreamParams{})
  	defer stream.Close()

  	if _, err := client.Beta.Sessions.Events.Send(ctx, sessionID, anthropic.BetaSessionEventSendParams{
  		Events: []anthropic.BetaManagedAgentsEventParamsUnion{{
  			OfUserMessage: &anthropic.BetaManagedAgentsUserMessageEventParams{
  				Content: []anthropic.BetaManagedAgentsUserMessageEventParamsContentUnion{{
  					OfText: &anthropic.BetaManagedAgentsTextBlockParam{
  						Text: "Summarize what you did in one sentence.",
  					},
  				}},
  			},
  		}},
  	}); err != nil {
  		panic(err)
  	}

  events:
  	for stream.Next() {
  		switch event := stream.Current().AsAny().(type) {
  		case anthropic.BetaManagedAgentsAgentMessageEvent:
  			for _, block := range event.Content {
  				if block.Type == "text" {
  					fmt.Print(block.Text)
  				}
  			}
  		case anthropic.BetaManagedAgentsSessionErrorEvent:
  			fmt.Printf("\n[Error: %s]\n", cmp.Or(event.Error.Message, "unknown"))
  		case anthropic.BetaManagedAgentsSessionStatusIdleEvent:
  			if _, paused := event.StopReason.AsAny().(anthropic.BetaManagedAgentsSessionRequiresAction); !paused {
  				break events
  			}
  		case anthropic.BetaManagedAgentsSessionStatusTerminatedEvent:
  			break events
  		}
  	}
  	if err := stream.Err(); err != nil {
  		panic(err)
  	}
  }
  ```

  ```java Java
  import com.anthropic.client.AnthropicClient;
  import com.anthropic.client.okhttp.AnthropicOkHttpClient;
  import com.anthropic.core.JsonObject;
  import com.anthropic.models.beta.sessions.events.BetaManagedAgentsUserMessageEventParams;
  import com.anthropic.models.beta.sessions.events.EventSendParams;

  void main() {
      AnthropicClient client = AnthropicOkHttpClient.fromEnv();
      var sessionId = System.getenv("SESSION_ID");

      try (var stream = client.beta().sessions().events().streamStreaming(sessionId)) {
          client.beta().sessions().events().send(
              sessionId,
              EventSendParams.builder()
                  .addEvent(BetaManagedAgentsUserMessageEventParams.builder()
                      .addTextContent("Summarize what you did in one sentence.")
                      .build())
                  .build()
          );

          events:
          for (var event : stream) {
              switch (event.type().value()) {
                  case AGENT_MESSAGE -> {
                      for (var block : event.asAgentMessage().content()) {
                          block.text().ifPresent(textBlock -> IO.print(textBlock.text()));
                      }
                  }
                  case SESSION_ERROR -> {
                      var errorMessage =
                          event.asSessionError().error()._json().orElse(null) instanceof JsonObject json
                              ? json.values().get("message").asStringOrThrow()
                              : "unknown";
                      IO.println("\n[Error: " + errorMessage + "]");
                  }
                  case SESSION_STATUS_IDLE -> {
                      if (!event.asSessionStatusIdle().stopReason().isRequiresAction()) {
                          break events;
                      }
                  }
                  case SESSION_STATUS_TERMINATED -> {
                      break events;
                  }
                  default -> {}
              }
          }
      }
  }
  ```

  ```php PHP
  <?php

  use Anthropic\Beta\Sessions\Events\ManagedAgentsAgentMessageEvent;
  use Anthropic\Beta\Sessions\Events\ManagedAgentsSessionErrorEvent;
  use Anthropic\Beta\Sessions\Events\ManagedAgentsSessionRequiresAction;
  use Anthropic\Beta\Sessions\Events\ManagedAgentsSessionStatusIdleEvent;
  use Anthropic\Beta\Sessions\Events\ManagedAgentsSessionStatusTerminatedEvent;
  use Anthropic\Beta\Sessions\Events\ManagedAgentsTextBlock;
  use Anthropic\Client;

  $client = new Client();
  $sessionId = (string) getenv('SESSION_ID');

  $stream = $client->beta->sessions->events->streamStream($sessionId);
  $client->beta->sessions->events->send(
      $sessionId,
      events: [
          [
              'type' => 'user.message',
              'content' => [['type' => 'text', 'text' => 'Summarize what you did in one sentence.']],
          ],
      ],
  );

  foreach ($stream as $event) {
      switch (true) {
          case $event instanceof ManagedAgentsAgentMessageEvent:
              foreach ($event->content as $block) {
                  if ($block instanceof ManagedAgentsTextBlock) {
                      echo $block->text;
                  }
              }
              break;
          case $event instanceof ManagedAgentsSessionErrorEvent:
              printf("\n[Error: %s]\n", $event->error->message);
              break;
          case $event instanceof ManagedAgentsSessionStatusIdleEvent:
              if (!($event->stopReason instanceof ManagedAgentsSessionRequiresAction)) {
                  break 2; // Break foreach loop
              }
              break;
          case $event instanceof ManagedAgentsSessionStatusTerminatedEvent:
              break 2; // Break foreach loop
      }
  }
  $stream->close();
  ```

  ```ruby Ruby
  require "anthropic"

  client = Anthropic::Client.new
  session_id = ENV.fetch("SESSION_ID")

  stream = client.beta.sessions.events.stream_events(session_id)

  client.beta.sessions.events.send_(
    session_id,
    events: [{
      type: "user.message",
      content: [{type: "text", text: "Summarize what you did in one sentence."}]
    }]
  )

  stream.each do |event|
    case event
    when Anthropic::Beta::Sessions::BetaManagedAgentsAgentMessageEvent
      event.content.each do |block|
        print block.text if block.is_a?(Anthropic::Beta::Sessions::BetaManagedAgentsTextBlock)
      end
    when Anthropic::Beta::Sessions::BetaManagedAgentsSessionErrorEvent
      puts "\n[Error: #{event.error&.message || "unknown"}]"
    when Anthropic::Beta::Sessions::BetaManagedAgentsSessionStatusIdleEvent
      break unless event.stop_reason.is_a?(Anthropic::Beta::Sessions::BetaManagedAgentsSessionRequiresAction)
    when Anthropic::Beta::Sessions::BetaManagedAgentsSessionStatusTerminatedEvent
      break
    else
      # ignore other event types
    end
  end
  ```

  ```rust Rust
  use anthropic::{
      Client,
      types::beta::sessions::events::{
          BetaManagedAgentsAgentMessageContentBlock as Block, BetaManagedAgentsEventParams,
          BetaManagedAgentsSessionStatusIdleEventStopReason as StopReason,
          BetaManagedAgentsStreamSessionEvents as Event, EventSendParams,
      },
  };

  #[tokio::main]
  async fn main() -> anyhow::Result<()> {
      let client = Client::from_env()?;
      let session_id = std::env::var("SESSION_ID")?;

      let events = client.beta().sessions().events();
      let mut stream = events.stream(&session_id).await?;

      let task = "Summarize what you did in one sentence.";
      let params = EventSendParams::builder()
          .session_id(&session_id)
          .add_event(BetaManagedAgentsEventParams::user_message(task))
          .build();
      events.send(params).await?;

      while let Some(event) = stream.try_next().await? {
          match event {
              Event::AgentMessage(event) => {
                  for block in event.content {
                      if let Block::Text(block) = block {
                          print!("{}", block.text);
                      }
                  }
              }
              Event::SessionError(event) => {
                  let message = event.error.message().unwrap_or("unknown");
                  println!("\n[Error: {message}]");
              }
              Event::SessionStatusIdle(idle)
                  if let StopReason::RequiresAction(_) = idle.stop_reason => {}
              Event::SessionStatusIdle(_) | Event::SessionStatusTerminated(_) => break,
              _ => {}
          }
      }
      Ok(())
  }
  ```
</CodeGroup>

Besides printing `agent.message` text, the loop handles three events:

* **`session.status_idle`:** The loop ends, unless the event’s `stop_reason.type` is `requires_action`.
* **`session.status_terminated`:** The loop ends.
* **`session.error`:** The loop prints the error’s message and keeps reading, because the server can retry a failed model call and finish the turn.
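
To check these rules without a server, you can run them over plain dictionaries. The following sketch assumes that each dictionary has the same fields that the SDK examples read from an event. The `read_reply` helper is hypothetical.

```python
from collections.abc import Iterable


def read_reply(events: Iterable[dict]) -> tuple[str, list[str]]:
    """Hypothetical helper: return the reply text and any error messages."""
    text: list[str] = []
    errors: list[str] = []
    # Assumption: the dictionary keys mirror the SDK's event attributes.
    for event in events:
        kind = event["type"]
        if kind == "agent.message":
            text.extend(b["text"] for b in event["content"] if b["type"] == "text")
        elif kind == "session.error":
            # Record the error and keep reading, because the server can retry.
            errors.append((event.get("error") or {}).get("message", "unknown"))
        elif kind == "session.status_idle":
            # A pause for a tool call doesn't end the turn.
            if event["stop_reason"]["type"] != "requires_action":
                break
        elif kind == "session.status_terminated":
            break
    return "".join(text), errors
```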

`requires_action` means that the session has paused for a tool call. What ends the pause depends on the call:

* **A custom tool call, or a request to confirm a tool call:** Only your code can answer it. If your agent uses either, see [Answer tool calls that pause the session](https://platform.claude.com/docs/en/managed-agents/events-and-streaming#answer-tool-calls-that-pause-the-session).
* **A call to a tool that a worker runs, such as `bash`:** This call normally doesn’t pause the session. If no worker takes the call for about 3 minutes, the session pauses until a worker returns the result. Your code has nothing to answer then. Keep the stream open, and the turn resumes when a worker runs the call.

Your server can close a stream after 10 minutes with no events, even while the agent works. The sample loop doesn’t reconnect.

For the other events that a session sends, and how to reconnect without missing any, see [Session event stream](https://platform.claude.com/docs/en/managed-agents/events-and-streaming).
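
One common way to reconnect is to open a new stream, read the session’s past events, and skip any event that you already handled. The following is a minimal sketch of that pattern, not the guide’s exact method. `open_stream` and `list_events` are hypothetical functions that you supply. The sketch assumes that each event has a unique `id`, that `list_events` returns events in order, and that a closed stream ends without an exception.

```python
from collections.abc import Callable, Iterable, Iterator
from itertools import chain


def follow_turn(
    open_stream: Callable[[], Iterable[dict]],  # Hypothetical: connects when called.
    list_events: Callable[[], Iterable[dict]],  # Hypothetical: past events, in order.
    earlier_ids: set[str],  # IDs that existed before you sent your message.
    max_reconnects: int = 5,
) -> Iterator[dict]:
    """Yield each new event once, reconnecting until the turn ends."""
    seen = set(earlier_ids)
    for _ in range(max_reconnects + 1):
        # Open the stream before listing, so that no event falls between the two.
        stream = open_stream()
        for event in chain(list_events(), stream):
            # Assumption: every event has a unique "id".
            if event["id"] in seen:
                continue
            seen.add(event["id"])
            yield event
            if event["type"] == "session.status_terminated":
                return
            if (
                event["type"] == "session.status_idle"
                and event["stop_reason"]["type"] != "requires_action"
            ):
                return
    raise ConnectionError("the stream closed too many times")
```

Collect `earlier_ids` before you send the message. Otherwise, the end of an earlier turn in the past events would stop the loop too soon.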

## Move data in and out of a session

Data reaches a session and leaves it through the sandbox’s working directory or the Files API. [Sandbox files and time limit](https://platform.claude.com/docs/en/managed-agents/self-hosted/sandbox-files) explains how to move files and how long they last.

## Find more examples in the hosted guides

The hosted service’s guides explain the API’s [core concepts](https://platform.claude.com/docs/en/managed-agents/overview#core-concepts) and have examples for each feature. Their SDK and CLI examples call your server when you run them in the terminal where `ANTHROPIC_BASE_URL` and `ANTHROPIC_API_KEY` are set. Their cURL examples name `https://api.anthropic.com`, so replace that address with `$ANTHROPIC_BASE_URL` before you run one.
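
If your own code builds raw HTTP requests from the hosted URLs, the same swap applies: only the address changes, and the path stays the same. This sketch shows the swap with a hypothetical `to_server_url` helper.

```python
HOSTED = "https://api.anthropic.com"


def to_server_url(url: str, base_url: str) -> str:
    """Hypothetical helper: point a hosted API URL at your server."""
    if url != HOSTED and not url.startswith(HOSTED + "/"):
        raise ValueError(f"not a hosted API URL: {url}")
    # Drop a trailing slash from the base URL, then keep the path and query.
    return base_url.rstrip("/") + url[len(HOSTED):]


print(to_server_url("https://api.anthropic.com/v1/sessions", "http://127.0.0.1:8400"))
# http://127.0.0.1:8400/v1/sessions
```

In a cURL command, put the URL in double quotes so that the shell expands `$ANTHROPIC_BASE_URL`.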

For some features, your server needs a setting first, or an example needs a change:

| Task | Hosted guide | On your server |
| ----- | ----- | ----- |
| Set an agent’s model, system prompt, and versions | [Define your agent](https://platform.claude.com/docs/en/managed-agents/agent-setup) | Some fields [depend on your inference provider](https://platform.claude.com/docs/en/managed-agents/self-hosted/inference-provider/feature-support). |
| Choose built-in tools or add custom tools | [Tools](https://platform.claude.com/docs/en/managed-agents/tools) | To let agents search or fetch, first [turn on web tools](https://platform.claude.com/docs/en/managed-agents/self-hosted/web-tools#turn-on-web-tools). Which web tools are available depends on your inference provider. |
| Connect an MCP server and store its token | [MCP connector](https://platform.claude.com/docs/en/managed-agents/mcp-connector) and [Authenticate with vaults](https://platform.claude.com/docs/en/managed-agents/vaults) | Add the MCP server’s host to the [allowlist for MCP servers](https://platform.claude.com/docs/en/managed-agents/self-hosted/mcp-servers#allow-an-mcp-server). To [use OAuth credentials](https://platform.claude.com/docs/en/managed-agents/self-hosted/mcp-servers#oauth), add the token endpoint’s host too. |
| Give an agent skills | [Skills](https://platform.claude.com/docs/en/managed-agents/skills) | Keep each skill’s files in one top-level folder, as in `my-skill/SKILL.md`. The [prebuilt skills](https://platform.claude.com/docs/en/managed-agents/self-hosted/differences#features-that-arent-available) in that guide’s examples aren’t available, so upload custom skills instead. |
| Keep memory across sessions | [Using agent memory](https://platform.claude.com/docs/en/managed-agents/memory) | If you run your own workers, give them a writable `/mnt/memory` directory, as in [Memory stores in self-hosted sandboxes](https://platform.claude.com/docs/en/managed-agents/self-hosted-sandboxes-memory). |
| Hand work to other agents | [Multiagent orchestration](https://platform.claude.com/docs/en/managed-agents/multiagent-orchestration) | Your server’s settings can limit or turn off [dynamic workflows](https://platform.claude.com/docs/en/managed-agents/self-hosted/dynamic-workflows). |
| Work in a Git repository | [Accessing GitHub](https://platform.claude.com/docs/en/managed-agents/github) | [Allow the Git host](https://platform.claude.com/docs/en/managed-agents/self-hosted/git-repositories#allow-a-git-host) in your server’s settings. That guide’s example agent also needs `api.githubcopilot.com` on the allowlist for MCP servers. |
| Have a grader check the work against a rubric | [Define outcomes](https://platform.claude.com/docs/en/managed-agents/define-outcomes) | Outcomes aren’t available, and a `user.define_outcome` event gets a `400` error. Describe the task in a `user.message` event instead. |
| Follow a session and answer its tool calls | [Session event stream](https://platform.claude.com/docs/en/managed-agents/events-and-streaming) | That guide’s first example closes the stream at any pause, so start from the loop in [Send a message and read the reply](https://platform.claude.com/docs/en/managed-agents/self-hosted/call-the-api#send-a-message-and-read-the-reply) instead. |

[Differences from the hosted service](https://platform.claude.com/docs/en/managed-agents/self-hosted/differences) covers more features. Check it before you move an existing application.
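
Before you upload a custom skill, you can check the folder rule from the table. This sketch uses a hypothetical `skill_folder` helper. It assumes relative paths with forward slashes and a `SKILL.md` file directly in the folder, as in `my-skill/SKILL.md`. Your server might check more than this.

```python
from pathlib import PurePosixPath


def skill_folder(paths: list[str]) -> str:
    """Hypothetical helper: return the skill's one top-level folder."""
    parsed = [PurePosixPath(path) for path in paths]
    if any(len(path.parts) < 2 for path in parsed):
        raise ValueError("every file must be inside a folder")
    folders = {path.parts[0] for path in parsed}
    if len(folders) != 1:
        raise ValueError("use exactly one top-level folder")
    folder = folders.pop()
    # Assumption: SKILL.md sits directly in the top-level folder.
    if PurePosixPath(folder, "SKILL.md") not in parsed:
        raise ValueError(f"{folder}/SKILL.md is missing")
    return folder


print(skill_folder(["my-skill/SKILL.md"]))  # my-skill
```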

## Run your own workers

The [quickstart stack](https://platform.claude.com/docs/en/managed-agents/self-hosted/quickstart) creates an environment and runs its workers. So do the Helm charts in [Deploy on Kubernetes](https://platform.claude.com/docs/en/managed-agents/self-hosted/kubernetes). If those workers are all that you need, skip this section.

You run workers as you do for [self-hosted sandboxes](https://platform.claude.com/docs/en/managed-agents/self-hosted-sandboxes): the same `ant beta:worker` commands and SDK workers, in the ways that [Deploy self-hosted workers](https://platform.claude.com/docs/en/managed-agents/self-hosted-sandboxes-workers) shows. The exception is workers triggered by webhooks, because your server sends none.

### Create an environment and its key

Create an environment and an environment key with the admin CLI, not in the Claude Console. The CLI, `cma-server-admin`, is at the top of the release archive, so run the command from there. For `-base-url`, pass the address where your workers reach the server:

* **Workers on the machine that runs the quickstart stack:** `http://127.0.0.1:8400`
* **Workers on another machine:** the `https` address of the [TLS proxy that you put in front of the server](https://platform.claude.com/docs/en/managed-agents/self-hosted/kubernetes#put-tls-in-front-of-the-server)

The admin CLI calls the server at the same address, so run it on a machine that can reach that address.

```bash
echo "$ANTHROPIC_API_KEY" | ./cma-server-admin bootstrap \
  -base-url http://127.0.0.1:8400 -name my-env -key-file -
```

The command prints the worker’s settings, the command that starts a worker, and the key’s ID and expiry:

```text wrap
export ANTHROPIC_BASE_URL='http://127.0.0.1:8400'
export ANTHROPIC_ENVIRONMENT_ID='env_...'
export ANTHROPIC_ENVIRONMENT_KEY='sk-ant-oat01-...'
# the agent gets an unrestricted shell that runs as you and can reach anything you can
# in a new shell, make an empty directory, cd into it, paste the three export lines, then run the next line without its #
# mkdir -p cma-workspace && histchars= HISTFILE=/dev/null ant beta:worker poll --workdir "$PWD/cma-workspace"
# key id: 'etok_...'  expires: '...'
```

The command shows the key only once, so store the key, its ID, and its expiry in your secret manager. The key stops working after 365 days. Before then, follow [Replace an environment key for your own workers](https://platform.claude.com/docs/en/managed-agents/self-hosted/kubernetes#replace-an-environment-key-for-your-own-workers).
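
To store those values from a script, you can parse the command’s output. This sketch assumes that the output keeps the format in the sample above, which could change between releases. The `parse_bootstrap` helper and the `key_id` and `expires` names are hypothetical.

```python
import re
import shlex


def parse_bootstrap(output: str) -> dict[str, str]:
    """Hypothetical helper: collect the values that the bootstrap command prints."""
    values: dict[str, str] = {}
    # Assumption: the output matches the sample format on this page.
    for line in output.splitlines():
        if line.startswith("export "):
            # shlex removes the shell quotes around the value.
            name, _, value = shlex.split(line)[1].partition("=")
            values[name] = value
        elif match := re.match(r"# key id: '([^']*)'\s+expires: '([^']*)'", line):
            values["key_id"], values["expires"] = match.groups()
    return values
```

Send the result straight to your secret manager, and don’t log it, because it holds the environment key.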

Keep the server API key off the machines that run workers. Run workers in a container or VM that holds nothing you need to protect. For your other security duties, see [Your security responsibilities](https://platform.claude.com/docs/en/managed-agents/self-hosted#your-security-responsibilities).

### Run a local experiment

The agent’s commands can read everything that you can. On the machine that runs the quickstart stack, that includes the keys in `.env`, so prefer a disposable machine.

To keep the server API key out of the worker’s environment variables, open a new shell where `ANTHROPIC_API_KEY` isn’t set. Run the three `export` lines there. Then, start the worker with the following commands instead of the printed one, which doesn’t set `INPUTRC`. The first command creates the worker’s working directory, because the worker doesn’t create it:

```bash
mkdir -p "$HOME/cma-workspace" "$HOME/.config/cma"
cat > "$HOME/.config/cma/worker.inputrc" <<'EOF'
$include /etc/inputrc
set disable-completion on
EOF
histchars= HISTFILE=/dev/null INPUTRC="$HOME/.config/cma/worker.inputrc" \
  ant beta:worker poll --workdir "$HOME/cma-workspace"
```

`histchars`, `INPUTRC`, and `HISTFILE` set up the shell behind the worker’s `bash` tool, so that it runs each command as the agent wrote it:

* **`histchars=`:** The shell doesn’t treat `!` as a reference to its command history.
* **`INPUTRC`:** The file turns off completion, which would otherwise consume each tab character in a command. Keep the file out of the working directory, where the agent’s file tools could rewrite it.
* **`HISTFILE=/dev/null`:** The shell neither reads nor writes a history file.

Use this worker for local experiments only. It holds the environment key and runs every session’s tools in one process. It also doesn’t clone a session’s repositories: the session runs without them, and your client gets no error.
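
A shell profile can set `ANTHROPIC_API_KEY` in every new shell, so you might want to check the shell before you start the worker. The following sketch fails if the server API key is set or if one of the three exported values is missing. `check_worker_shell` is a hypothetical name, and the check doesn’t contact the server.

```bash
# Hypothetical preflight check: returns 0 only if this shell is ready for a worker.
check_worker_shell() {
  # Fail if the server API key is set at all, even to an empty value.
  if [ -n "${ANTHROPIC_API_KEY+set}" ]; then
    echo "ANTHROPIC_API_KEY is set; unset it or open a new shell" >&2
    return 1
  fi
  # printenv sees exported variables only, which are the ones the worker inherits.
  for name in ANTHROPIC_BASE_URL ANTHROPIC_ENVIRONMENT_ID ANTHROPIC_ENVIRONMENT_KEY; do
    if [ -z "$(printenv "$name")" ]; then
      echo "$name is not exported" >&2
      return 1
    fi
  done
}

# Usage: check_worker_shell && echo "ready to start the worker"
```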

### Run workers in production

For anything but a local experiment, start one container for each session and run `ant beta:worker run` in it. [Launch sandboxes with a spawn script](https://platform.claude.com/docs/en/managed-agents/self-hosted-sandboxes-per-session#launch-sandboxes-with-a-spawn-script) shows how. Make sure that the container’s image has everything that [Build your own sandbox image](https://platform.claude.com/docs/en/managed-agents/self-hosted/call-the-api#build-your-own-sandbox-image) lists, and change three things in the spawn script setup:

* **Environment key:** Don’t pass `ANTHROPIC_ENVIRONMENT_KEY` into a session’s container. The server accepts that key for every session in the environment, and the container needs access to one session only.
* **Work item’s secret:** Pass this secret in place of the key, because the server accepts it for that one session only. [Forward the work item’s secret](https://platform.claude.com/docs/en/managed-agents/self-hosted-sandboxes-per-session#forward-the-work-items-secret) shows where your code receives it. Where that section sets `ANTHROPIC_WORK_SECRET`, put the secret in a file that only the container’s user can read. For example, pipe the secret to the container’s standard input, and have the container write the file before it starts the worker. Then, set `ANTHROPIC_WORK_SECRET_FILE` to the file’s path.
* **Server address:** Set `ANTHROPIC_BASE_URL` to an address that the container can reach. `http://127.0.0.1:8400` isn’t one, because inside a container with its own network, `127.0.0.1` refers to the container itself.
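
The standard input approach for the work item’s secret could look like the following sketch, which would run as the container’s entrypoint. The function name `run_with_work_secret`, the temporary directory, the image name, the server address, and the use of Docker are assumptions for illustration.

```bash
# Hypothetical entrypoint helper: saves stdin to a private file, then starts the worker.
run_with_work_secret() {
  # mktemp -d creates a directory that only the current user can access.
  secret_dir=$(mktemp -d) || return 1
  secret_file="$secret_dir/work-secret"
  # umask 077 makes the new file readable and writable by its owner only.
  (umask 077; cat > "$secret_file") || return 1
  if [ ! -s "$secret_file" ]; then
    echo "no secret received on standard input" >&2
    return 1
  fi
  export ANTHROPIC_WORK_SECRET_FILE="$secret_file"
  # Replace this shell with the command passed as arguments.
  exec "$@"
}

# In the container: run_with_work_secret cma-with-egress cma-with-repositories ant beta:worker run ...
# On the host (hypothetical variable, address, and image name):
#   printf '%s' "$work_secret" | docker run --rm -i \
#     -e ANTHROPIC_SESSION_ID -e ANTHROPIC_WORK_ID -e ANTHROPIC_ENVIRONMENT_ID \
#     -e ANTHROPIC_BASE_URL=https://cma.example.com my-sandbox-image
```

`docker run -i` keeps standard input open, so the secret reaches the container without appearing in the container’s environment variables or on its command line.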

For an SDK worker, two more points apply:

* **Version:** Build the worker on the latest version of the SDK, as [SDKs, CLI, and libraries](https://platform.claude.com/docs/en/cli-sdks-libraries/overview) describes. That version’s worker waits for approval before it runs a tool call that needs it, and never runs a call that a policy denies. A worker built on an earlier version runs every tool call as soon as it arrives.
* **Samples:** The samples in [Run the SDK worker inside the sandbox](https://platform.claude.com/docs/en/managed-agents/self-hosted-sandboxes-per-session#run-the-sdk-worker-inside-the-sandbox) read the environment key, which a session’s container doesn’t receive in this setup, so they don’t work unchanged.

### Build your own sandbox image

An image of your own needs these packages and settings:

* **Packages:** Git 2.38 or later, `curl`, `jq`, and ripgrep, which the worker’s `grep` tool uses to search.

* **An extra package on Kubernetes:** An `nc` that supports `-z`, `-w`, and IPv6. The sandbox’s [startup checks](https://platform.claude.com/docs/en/managed-agents/self-hosted/kubernetes#startup-checks) use it.

* **Shell settings:** `histchars`, `HISTFILE`, and `INPUTRC`, as in the local experiment, and `TERMINFO`. Put these lines in the Dockerfile, before any `USER` line:

  ```dockerfile
  ENV histchars=
  RUN printf '\nset disable-completion on\n' >> /etc/inputrc
  ENV INPUTRC=/etc/inputrc TERMINFO=/etc/terminfo HISTFILE=/dev/null
  RUN test -r /etc/terminfo/d/dumb
  ```

  `TERMINFO` must name the directory that holds `d/dumb`, the terminal description that the worker’s `bash` reads. On Alpine with `bash` installed, that’s `/etc/terminfo`, as shown. On another base, such as Debian or Ubuntu, it’s `/lib/terminfo` or `/usr/share/terminfo`, whichever holds `d/dumb`. Write that directory in the `TERMINFO` setting and in the `RUN test` line, which stops the build if the file is missing.
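
To check an image against these requirements, you could run something like the following sketch inside it. It looks for the packages, compares the Git version, and prints a directory to use for `TERMINFO`. The function names are hypothetical, the search covers only the three directories named on this page, and it doesn’t check `nc`.

```bash
# Hypothetical helper: prints the first directory that holds d/dumb.
# The optional argument is a root prefix, such as a mounted image.
find_terminfo_dir() {
  for dir in /etc/terminfo /lib/terminfo /usr/share/terminfo; do
    if [ -r "${1:-}$dir/d/dumb" ]; then
      echo "$dir"
      return 0
    fi
  done
  echo "no d/dumb terminal description found" >&2
  return 1
}

# Hypothetical helper: takes the output of `git --version` and succeeds for 2.38 or later.
git_is_recent() {
  version=${1#git version }
  major=${version%%.*}
  rest=${version#*.}
  minor=${rest%%.*}
  [ "$major" -gt 2 ] || { [ "$major" -eq 2 ] && [ "$minor" -ge 38 ]; }
}

# Hypothetical helper: runs every check. ripgrep installs its binary as rg.
check_image() {
  for tool in git curl jq rg; do
    command -v "$tool" >/dev/null || { echo "missing: $tool" >&2; return 1; }
  done
  git_is_recent "$(git --version)" || { echo "Git is older than 2.38" >&2; return 1; }
  find_terminfo_dir
}

# Usage, inside the image: check_image
```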

The image also needs two scripts from the release archive, which run before the worker starts. To add them:

1. Copy `image-build/with-repositories.sh` to `/usr/local/bin/cma-with-repositories`. It clones one session’s repositories.
2. Copy `image-build/with-egress.sh` to `/usr/local/bin/cma-with-egress`. It points the session’s tools at the [egress gateway](https://platform.claude.com/docs/en/managed-agents/self-hosted/agent-identity#environment-variable-credentials), if your server runs one.
3. Make both files executable.
4. Put both in front of the worker’s command, as in `cma-with-egress cma-with-repositories ant beta:worker run ...`. Skip this step if your image runs the archive’s `kubernetes/sandbox/worker.sh`, because that script starts the worker this way.

A worker that starts without `cma-with-repositories` runs the session with no repository. Your client gets no error.
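
Steps 1 through 3 can be sketched with `install`, which copies a file and sets its mode in one command. The sketch assumes that `image-build` is at the top level of the unpacked archive, and `install_wrappers` is a hypothetical name.

```bash
# Hypothetical helper: copies both scripts and makes them executable.
# $1: the unpacked release archive (assumed to contain image-build/)
# $2: the destination directory, /usr/local/bin by default
install_wrappers() {
  archive=$1
  dest=${2:-/usr/local/bin}
  install -m 0755 "$archive/image-build/with-repositories.sh" "$dest/cma-with-repositories" &&
    install -m 0755 "$archive/image-build/with-egress.sh" "$dest/cma-with-egress"
}

# Usage, as root during the image build, from the archive's directory:
#   install_wrappers .
# Step 4, the worker's command:
#   cma-with-egress cma-with-repositories ant beta:worker run ...
```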

### Move workers from the hosted service

If you already run workers for Anthropic’s hosted service, the same workers can serve your server instead. Make three changes:

* Give the process that polls for work the three `export` values that the admin CLI printed.
* Start that process with `histchars`, `HISTFILE`, and `INPUTRC` set, as in the local experiment.
* Make the changes that [Run workers in production](https://platform.claude.com/docs/en/managed-agents/self-hosted/call-the-api#run-workers-in-production) describes, and check each session’s image against [Build your own sandbox image](https://platform.claude.com/docs/en/managed-agents/self-hosted/call-the-api#build-your-own-sandbox-image).
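
The first two items can be sketched as a small launcher around your existing polling command. It assumes that the three `export` lines are in a file that only the poller’s user can read, and that `worker.inputrc` exists at the path from the local experiment. `start_poller` and the file path are hypothetical.

```bash
# Hypothetical launcher. The parentheses run the body in a subshell,
# so the exported values don't leak into the calling shell.
start_poller() (
  # Assumption: $1 is the full path of a file with the three export lines.
  settings=$1
  shift
  . "$settings" || exit 1
  # Remove any API key, add the shell settings, and run the remaining arguments.
  exec env -u ANTHROPIC_API_KEY \
    histchars= HISTFILE=/dev/null INPUTRC="$HOME/.config/cma/worker.inputrc" \
    "$@"
)

# Usage (hypothetical path and command):
#   start_poller /run/secrets/cma-worker.env your-polling-command
```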

## Next steps

* [Let developers log in from a terminal](https://platform.claude.com/docs/en/managed-agents/self-hosted/configure#let-developers-log-in-from-a-terminal): Set up single sign-on, so that developers use the `ant` CLI under their own identity, in a terminal without `ANTHROPIC_API_KEY`.
* [Agent identity and credentials](https://platform.claude.com/docs/en/managed-agents/self-hosted/agent-identity): Let outside systems trust your agents, and keep vault credentials in your secret manager.
* [Inference provider](https://platform.claude.com/docs/en/managed-agents/self-hosted/inference-provider): Send model calls to a cloud provider or your own model gateway.