---
title: Deploy on Kubernetes
url: https://platform.claude.com/docs/en/managed-agents/self-hosted/kubernetes
description: Install the self-hosted Claude Managed Agents server and its sandboxes on a Kubernetes cluster with the two Helm charts in the release archive, then run a first session in a sandbox pod.
---

<Note>
  To request access to self-hosted Claude Managed Agents, contact your Anthropic account team. If you belong to a Claude Console organization that already has access, [sign in to the Claude Console](https://platform.claude.com) and switch to that organization. Then reload this page.
</Note>

This page takes an empty Google Kubernetes Engine (GKE) cluster to a session that runs a tool in a sandbox pod. It uses the two Helm charts in the release archive, which run the whole stack on the cluster:

* **`cma-server`:** Applies the database schema and runs two servers behind a Service, in the namespace `cma-server`.
* **`cma-sandboxes`:** Runs a dispatcher and the sandbox pods in the namespace `cma`. The dispatcher polls the server for work and gives each session its own sandbox pod, where a worker runs the agent’s shell and file tools.

Neither chart runs your PostgreSQL database. On another kind of cluster, the steps are the same, but the cluster prerequisites and a few chart values differ. See [Other clusters](https://platform.claude.com/docs/en/managed-agents/self-hosted/kubernetes#other-clusters).

## Prerequisites

* **A cluster:** Kubernetes 1.30 or later, with:

  * The Agent Sandbox controller (on GKE, the [Agent Sandbox add-on](https://platform.claude.com/docs/en/managed-agents/self-hosted/kubernetes#set-up-the-add-on-on-gke))
  * Nodes that run gVisor (on GKE, a [GKE Sandbox node pool](https://docs.cloud.google.com/kubernetes-engine/docs/how-to/sandbox-pods))
  * A network plugin that enforces NetworkPolicy (on GKE, Dataplane V2 or Calico)

* **A database:** PostgreSQL 16 or later that the cluster can reach.

* **A registry:** One that the cluster can pull from. You build the images yourself.

* **A Claude API key:** The server uses it for model calls. To use another provider, see [Inference provider](https://platform.claude.com/docs/en/managed-agents/self-hosted/inference-provider).

* **Permissions:** Cluster-admin rights or the equivalent. The install creates namespaces, Roles, and a ClusterRoleBinding.

* **Tools on your machine:** `helm`, `kubectl`, `docker buildx`, `openssl`, and the [`ant` CLI](https://platform.claude.com/docs/en/cli-sdks-libraries/cli/quickstart#installation).

* **The release archive:** To request access to the download, contact your Anthropic account team. If your organization already has access, follow the note at the top of this page. After you download the archive, extract it. Run every command on this page from its top directory.
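
To check for the tools before you start, you can use a minimal sketch like this one. The function name `missing_tools` is made up for this example. It only checks that a command with each name is on your `PATH`, not which version you have.

```bash
# Hypothetical helper: prints each named command that isn't on PATH.
missing_tools() {
  for tool in "$@"; do
    command -v "$tool" >/dev/null 2>&1 || echo "$tool"
  done
}

missing_tools helm kubectl docker openssl ant

# buildx is a Docker plugin, so check it through docker itself.
docker buildx version >/dev/null 2>&1 || echo "docker buildx"
```

No output means that every name was found. Apache Ant also installs a command named `ant`, so confirm that yours is the CLI linked in the list.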

## Install the stack

<Steps>
  <Step title="Build and push the images">
    Set these variables to your own values. `PLATFORM` is your nodes’ architecture. `TAG` is the release’s version, which is in the archive’s name after the `v`. Both charts expect images that have this version as their tag.

    ```bash
    REGISTRY=us-docker.pkg.dev/my-project/cma
    TAG=1.2.3
    PLATFORM=linux/amd64
    ```

    Then build and push the three images:

    ```bash
    docker buildx build --platform "$PLATFORM" -f kubernetes/server/Dockerfile -t "$REGISTRY/cma-server-image:$TAG" --push .
    docker buildx build --platform "$PLATFORM" -f kubernetes/dispatcher/Dockerfile -t "$REGISTRY/cma-dispatcher:$TAG" --push .
    docker buildx build --platform "$PLATFORM" -t "$REGISTRY/cma-sandbox:$TAG" --push kubernetes/sandbox
    ```
  </Step>

  <Step title="Create a secrets file and the database">
    Create a file with a generated database password and a placeholder for your Claude API key:

    ```bash
    cat > secrets.env <<EOF
    PG_PASSWORD=$(openssl rand -hex 32)
    UPSTREAM_KEY=sk-ant-...
    EOF
    chmod 600 secrets.env
    ```

    Open `secrets.env` in an editor and replace `sk-ant-...` with your Claude API key. Then connect to your database server as an administrator, for example, with `psql`. Run this SQL, with the value of `PG_PASSWORD` in place of `...`:

    ```sql
    CREATE ROLE cma_server LOGIN PASSWORD '...';
    GRANT cma_server TO CURRENT_USER;
    CREATE DATABASE cma_server OWNER cma_server;
    ```
  </Step>

  <Step title="Create the server’s namespace and Secrets">
    Create the server’s namespace and its Secrets:

    ```bash
    source secrets.env
    ENCRYPTION_KEY=$(openssl rand -base64 32)
    kubectl create namespace cma-server
    kubectl label namespace cma-server pod-security.kubernetes.io/enforce=restricted pod-security.kubernetes.io/enforce-version=latest
    kubectl -n cma-server create secret generic cma-server-db --from-env-file=/dev/stdin <<EOF
    PGPASSWORD=$PG_PASSWORD
    EOF
    kubectl -n cma-server create secret generic cma-server-keys --from-env-file=/dev/stdin <<EOF
    CMA_SERVER__API_KEY=$(openssl rand -hex 32)
    CMA_STORE__CREDENTIALS_ENCRYPTION_KEY=$ENCRYPTION_KEY
    EOF
    kubectl -n cma-server create secret generic cma-server-upstream --from-env-file=/dev/stdin <<EOF
    ANTHROPIC_API_KEY=$UPSTREAM_KEY
    EOF
    ```

    Print the encryption key with `echo "$ENCRYPTION_KEY"`, and keep a copy outside the cluster. The server uses this key to encrypt the credentials that it stores, and a restored database needs it. Then delete `secrets.env`. The `cma-server-db` Secret keeps the database password.
  </Step>

  <Step title="Create the sandboxes’ namespace and certificate">
    Create the sandboxes’ namespace, and a certificate that the dispatcher serves and the sandboxes trust:

    ```bash
    kubectl create namespace cma
    kubectl label namespace cma pod-security.kubernetes.io/enforce=restricted pod-security.kubernetes.io/enforce-version=latest
    (umask 077 && openssl req -x509 -newkey ec -pkeyopt ec_paramgen_curve:P-384 -pkeyopt ec_param_enc:named_curve -nodes -days 825 \
      -subj "/CN=cma-dispatcher.cma.svc" \
      -addext "subjectAltName=DNS:cma-dispatcher.cma.svc,DNS:cma-dispatcher.cma.svc.cluster.local" \
      -keyout tls.key -out tls.crt)
    kubectl -n cma create secret tls cma-dispatcher-tls --cert=tls.crt --key=tls.key --dry-run=client -o yaml | kubectl apply -f - &&
    kubectl -n cma create configmap cma-dispatcher-ca --from-file=ca.crt=tls.crt --dry-run=client -o yaml | kubectl apply -f - && rm -f tls.key
    ```
  </Step>

  <Step title="Install the server">
    Save this as `cma-server-values.yaml`, with your registry and your database’s address:

    ```yaml
    earlierNames: false   # a new install
    image:
      registry: us-docker.pkg.dev/my-project/cma   # REGISTRY in the build commands
    database:
      # If the database doesn't store passwords as SCRAM, leave out require_auth.
      url: host=10.20.0.5 port=5432 user=cma_server dbname=cma_server sslmode=require require_auth=scram-sha-256   # your database's address
    environments:
      - name: default
        namespace: cma
    ```

    Add this line at the top level of the file. Replace `1.2.3` with the version that you set as `TAG` in the first step:

    ```yaml
    release: 1.2.3
    ```

    Without `release`, the install works, but the chart refuses any later `helm upgrade`, even one that only changes a setting.

    Then, install the chart:

    ```bash
    helm install cma-server kubernetes/server/chart --namespace cma-server -f cma-server-values.yaml --wait
    kubectl -n cma-server logs job/cma-server-environment-default
    ```

    The install creates the environment `default` and stores its key in the Secret `cma-environment` in the namespace `cma`. The second command prints one line that starts with `filled Secret cma/cma-environment`. If the first `helm install` of a release fails, run `helm uninstall` for that release before you install again.
  </Step>

  <Step title="Find the cluster addresses to block">
    This install lets sandboxes reach the public internet. A cluster’s API endpoint usually has a public address, so sandboxes could reach it too. To block it, list its address under `egress.clusterCIDRs` in the next step.

    To print the address, run `gcloud container clusters describe my-cluster --format 'value(endpoint)'` with your cluster’s name.

    The chart itself blocks the private ranges `10.0.0.0/8`, `172.16.0.0/12`, `192.168.0.0/16`, and `100.64.0.0/10`. If your cluster has a pod, service, or node range outside those four, list that range as well.
  </Step>

  <Step title="Install the sandboxes">
    <Warning>
      With `egress.mode: publicInternet`, code in a sandbox can send any data that it can read to the public internet. If your agents handle sensitive data or untrusted content, [choose a narrower mode](https://platform.claude.com/docs/en/managed-agents/self-hosted/kubernetes#what-sandboxes-can-reach) before you install.
    </Warning>

    Save this as `cma-values.yaml`, with your registry and the addresses from the previous step:

    ```yaml
    platform: gke
    image:
      registry: us-docker.pkg.dev/my-project/cma   # REGISTRY in the build commands
    egress:
      mode: publicInternet
      clusterCIDRs:
        - 203.0.113.10/32                          # the cluster's API endpoint
      cmaServer:
        pods:
          namespace: cma-server
          matchLabels:
            anthropic.com/role: server
        port: 8400
    ```

    Copy the `release` line from `cma-server-values.yaml` into this file, because this chart also refuses `helm upgrade` without it.

    `egress.cmaServer` lets sandboxes reach your server pods, selected by namespace and label, on port 8400.

    If your cluster uses one of these DNS setups, add a line to the file:

    * **Cloud DNS for GKE, which Autopilot clusters use:** `gke: {dns: cloudDns}`
    * **NodeLocal DNSCache:** `gke: {dns: nodeLocalCache, kubeDnsUpstreamIP: <address>}`. To print the address, run `kubectl -n kube-system get svc kube-dns-upstream -o jsonpath='{.spec.clusterIP}'`.

    By default, sandboxes can’t start while your registry is down. To use images already on the nodes, set `image.pullPolicy` to `IfNotPresent`. With that policy, never reuse a tag, or nodes keep running the old image.

    Then, install the chart:

    ```bash
    helm install cma kubernetes/chart --namespace cma -f cma-values.yaml --wait
    ```
  </Step>
</Steps>
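
The step “Find the cluster addresses to block” asks which of your ranges fall outside the four that the chart blocks. This minimal sketch shows one way to sort them. It assumes IPv4 ranges written in CIDR notation. The function name `uncovered_cidrs` and the example ranges are placeholders.

```bash
# Hypothetical helper: prints each IPv4 CIDR that is NOT fully inside
# 10.0.0.0/8, 172.16.0.0/12, 192.168.0.0/16, or 100.64.0.0/10.
uncovered_cidrs() {
  # Split on dots and the slash: fields 1-4 are octets, field 5 is the prefix length.
  printf '%s\n' "$@" | awk -F'[./]' '
    $1 == 10  && $5 >= 8                           { next }
    $1 == 172 && $2 >= 16 && $2 <= 31  && $5 >= 12 { next }
    $1 == 192 && $2 == 168             && $5 >= 16 { next }
    $1 == 100 && $2 >= 64 && $2 <= 127 && $5 >= 10 { next }
    { print }'
}

# Placeholder pod range, service range, and API endpoint.
uncovered_cidrs 10.4.0.0/14 198.51.100.0/24 203.0.113.10/32
```

The example prints `198.51.100.0/24` and `203.0.113.10/32`, the entries that would go under `egress.clusterCIDRs`. The prefix-length test matters because a range can start inside a blocked block and still extend past it.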

## Run a session

These steps use a new install’s names. If your server values file has `earlierNames: true`, find the names to use instead in [Earlier object and command names](https://platform.claude.com/docs/en/managed-agents/self-hosted/upgrade/special-cases#object-names).

<Steps>
  <Step title="Forward the server’s port">
    In one terminal, forward the server’s port to your machine:

    ```bash
    kubectl -n cma-server port-forward --address 127.0.0.1 svc/cma-server 8400:8400
    ```

    With `--address 127.0.0.1`, the command fails if another program already holds the port. In that case, free the port and run the command again before you continue, because that program could read the keys that you send there. Use `127.0.0.1`, not `localhost`, to reach the server.
  </Step>

  <Step title="Point the CLI at your server">
    In a second terminal, point the `ant` CLI at the forwarded port and read the server API key from the `cma-server-keys` Secret:

    ```bash
    export ANTHROPIC_BASE_URL=http://127.0.0.1:8400
    export ANTHROPIC_API_KEY=$(kubectl -n cma-server get secret cma-server-keys -o jsonpath='{.data.CMA_SERVER__API_KEY}' | base64 -d)
    ```
  </Step>

  <Step title="Create an agent and ask it to run a command">
    Follow three steps of the quickstart’s [Run your first session](https://platform.claude.com/docs/en/managed-agents/self-hosted/quickstart#run-your-first-session): Create an agent, Start a session, and Ask the agent to run a command. In Start a session, replace `compose-sandbox` with `default`, the name of the environment that the charts create.
  </Step>

  <Step title="Find the sandbox pod">
    The agent replies with the hostname of the pod that ran the command. In a third terminal, run `kubectl -n cma get pods`, which lists a pod of that name beside the dispatcher’s pod. By default, the sandbox pod goes away about 5 minutes after the agent’s turn ends. If it isn’t in the list, ask the agent to run `hostname` again.

    To leave the chat, press Ctrl+C.
  </Step>
</Steps>
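
To confirm from a script that the hostname belongs to a sandbox pod and not to the dispatcher, a minimal sketch can filter on the `anthropic.com/role=sandbox` label. The function name `is_sandbox_pod` is made up for this example.

```bash
# Hypothetical helper: succeeds if a sandbox pod has exactly this name.
is_sandbox_pod() {
  # "-o name" prints one "pod/<name>" line per pod.
  # grep -Fx matches the whole line as a fixed string.
  kubectl -n cma get pods -l anthropic.com/role=sandbox -o name | grep -Fqx "pod/$1"
}
```

For example, run `is_sandbox_pod <hostname> && echo found` with the hostname that the agent printed.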

## Put TLS in front of the server

The server speaks plain HTTP on port 8400, and requests from your applications carry the server API key. Before clients outside the cluster connect, put a load balancer or ingress that terminates TLS in front of the `cma-server` Service. It must:

* Pass request paths and headers through unchanged.
* Accept request bodies up to 32 MiB. If you use the Files API, set [higher limits for uploads](https://platform.claude.com/docs/en/managed-agents/self-hosted/files#considerations).
* Pass responses through unbuffered.
* Use a read timeout of 2 minutes by default, and of 10 minutes for Git requests, whose paths match `^/cma-[a-z]+/git/`.
* Send traffic only to servers that are ready. The `cma-server` Service already does this. A load balancer that reaches the pods directly must probe `/cma-server/readyz` on each pod and skip one that returns `503`.
* Never resend a `POST` that a server already accepted.
* Never cache a response.
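
As one illustration of these rules, this minimal sketch prints an nginx `server` block. It assumes that nginx runs inside the cluster and reaches the `cma-server` Service, so the Service handles readiness. The choice of nginx, the hostname `cma.example.com`, the certificate paths, and the function name are assumptions, not part of the release.

```bash
# Hypothetical helper: prints an nginx server block.
# The quoted 'EOF' keeps the shell from expanding $http_host.
print_nginx_config() {
  cat <<'EOF'
server {
    listen 443 ssl;
    server_name cma.example.com;                  # assumption: your hostname
    ssl_certificate     /etc/nginx/tls/tls.crt;   # assumption: your certificate
    ssl_certificate_key /etc/nginx/tls/tls.key;

    underscores_in_headers on;          # keep headers that nginx drops by default
    proxy_set_header Host $http_host;   # keep the client's Host header
    proxy_http_version 1.1;
    proxy_set_header Connection "";

    client_max_body_size 32m;           # raise this if you use the Files API
    proxy_buffering off;                # pass responses through unbuffered
    proxy_cache off;                    # never cache a response
    proxy_next_upstream off;            # never resend a request
    proxy_read_timeout 2m;

    # With no path after the port, nginx forwards the request path as it arrived.
    location / {
        proxy_pass http://cma-server.cma-server.svc:8400;
    }

    location ~ ^/cma-[a-z]+/git/ {
        proxy_read_timeout 10m;
        proxy_pass http://cma-server.cma-server.svc:8400;
    }
}
EOF
}
```

Save the output with `print_nginx_config > cma-server.conf`, include it in the `http` block of your configuration, and validate it with `nginx -t`. Turning off retries for every method is stricter than the `POST` rule requires, but it is simpler to reason about.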

To check the load balancer or ingress from outside the cluster, run `curl -s https://<host>/cma-server/healthz`. A working setup returns `{"status":"ok"}`.

## What sandboxes can reach

In `cma-values.yaml`, `egress.mode` sets what sandboxes can reach:

| `egress.mode` | What sandboxes can reach |
| ----- | ----- |
| `closed`, the default | Your servers and the dispatcher, and no DNS server |
| `publicInternet` | Your servers, the dispatcher, a DNS server, and the public internet |
| `gateway` | Your servers, the dispatcher, and, through the egress gateway, the hosts that you list. See [Turn on the gateway on Kubernetes](https://platform.claude.com/docs/en/managed-agents/self-hosted/agent-identity#turn-on-the-gateway-on-kubernetes). |

A prompt injection can make an agent send data to any address that its sandbox can reach. Use the narrowest mode in which your agents’ commands work:

* **`closed`, if commands need no network:** Commands such as `pip install` and `curl` to a website fail in this mode. See [Block internet access](https://platform.claude.com/docs/en/managed-agents/self-hosted/kubernetes#closed-mode).
* **`gateway`, if commands need only certain hosts:** List only those hosts. Code in a sandbox can send data to any host on the list that accepts uploads, such as a Git host. Leave out `api.anthropic.com`. These sandboxes don’t need it, and code that brings a Developer API key of its own can send data out through it. If you haven’t installed the sandboxes yet, replace `upgrade` with `install` in the last `helm` command of the [gateway’s steps](https://platform.claude.com/docs/en/managed-agents/self-hosted/agent-identity#install-the-gateway).
* **`publicInternet`, if commands need the whole internet:** Use it only for agents that handle neither sensitive data nor untrusted content.

Choose a mode before you run real sessions. After a change to or from `closed` or `gateway`, existing sandboxes stop working, and replacing them deletes their `/workspace` files.

The mode limits only the sandbox’s own traffic. Your server makes the model calls and connects to MCP servers, so they work in every mode. An agent can still send data through them.

### Block internet access

On AKS, first meet the [requirements for `closed` mode](https://platform.claude.com/docs/en/managed-agents/self-hosted/kubernetes#other-clusters). On any cluster, a sandbox doesn’t start in this mode if it can reach a DNS server on its node, such as NodeLocal DNSCache. See [Startup checks](https://platform.claude.com/docs/en/managed-agents/self-hosted/kubernetes#startup-checks).

A `closed` sandbox has no DNS, so it needs your server’s IP address. Print the address after you install the server:

```bash
kubectl -n cma-server get svc cma-server -o jsonpath='{.spec.clusterIP}'
```

If your server values file has `earlierNames: true`, the Service is named `cma-onprem`. Use that name in this command and in the next block’s `name` value.

In `cma-values.yaml`, replace the whole `egress` block with this one and set your server’s address:

```yaml
egress:
  mode: closed
  closed:
    hosts:
      - name: cma-server.cma-server.svc
        address: 10.96.0.20   # your server's address
  cmaServer:
    pods:
      namespace: cma-server
      matchLabels:
        anthropic.com/role: server
    port: 8400
```
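
To avoid copying the address by hand, a minimal sketch can look it up and print the same block. The function name `print_closed_egress` is made up for this example, and it assumes that the Service is in the namespace `cma-server` under either name.

```bash
# Hypothetical helper: prints the closed-mode egress block with the Service's address.
# Pass cma-onprem as the argument if your server values file has earlierNames: true.
print_closed_egress() {
  service=${1:-cma-server}
  address=$(kubectl -n cma-server get svc "$service" -o jsonpath='{.spec.clusterIP}') || return 1
  cat <<EOF
egress:
  mode: closed
  closed:
    hosts:
      - name: $service.cma-server.svc
        address: $address
  cmaServer:
    pods:
      namespace: cma-server
      matchLabels:
        anthropic.com/role: server
    port: 8400
EOF
}
```

Paste the output over the existing `egress` block. Don’t append it, because the file would then have two `egress` keys.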

Then, apply the file:

* **On a first install:** Install the sandboxes as in the last step of [Install the stack](https://platform.claude.com/docs/en/managed-agents/self-hosted/kubernetes#install-the-stack).
* **On an existing install:** These steps permanently delete every session’s `/workspace` files, even for sessions that have finished. First, let running sessions finish and [copy the files that you need](https://platform.claude.com/docs/en/managed-agents/self-hosted/restore-a-backup#copy-files). Next, follow the step “Remove the sandboxes of earlier sessions” in [Install the egress gateway](https://platform.claude.com/docs/en/managed-agents/self-hosted/agent-identity#install-the-gateway). Then, run `helm upgrade cma kubernetes/chart --namespace cma -f cma-values.yaml --wait`.

Data can still leave a `closed` sandbox. For example, code that brings its own key or token for your server can store data there. Before agents do real work, [check that pings are blocked](https://platform.claude.com/docs/en/managed-agents/self-hosted/kubernetes#check-pings) and [keep sandboxes off cluster DNS](https://platform.claude.com/docs/en/managed-agents/self-hosted/kubernetes#cluster-dns). Then, review the mode’s other limits in the [documentation in your release’s archive](https://platform.claude.com/docs/en/managed-agents/self-hosted#where-to-start).

### Check that pings are blocked

Some network plugins, such as kube-router in k3s, let pings bypass network policies. Code in a sandbox can then send data to any address in a ping, whichever `egress.mode` you set.

To test your cluster and block pings, follow these steps:

1. List the sandbox pods and their addresses with `kubectl -n cma get pods -l anthropic.com/role=sandbox -o wide`.

2. Pick two running pods in which no session has run a command. If you don’t have two, start two sessions of an agent that has no tools and send each a message.

3. Ping the second pod from the first:

   ```bash
   kubectl -n cma exec <first-pod-name> -c worker -- ping -c 2 -W 2 <second-pod-address>
   ```

   If the command reports `100% packet loss`, pings are blocked, and you’re done. Any other error doesn’t show whether pings are blocked, so fix its cause and repeat the test.

4. If the ping gets an answer, run these commands on each sandbox node and have the node run them at every boot.

   Replace `veth` with the prefix of the pods’ interface names, which `ip link` shows. If `ip link` lists a `master` for those interfaces, such as `cni0` on k3s, write that name in place of all of `veth+`:

   ```bash
   iptables -w -t mangle -I PREROUTING 1 -i veth+ -p icmp --icmp-type echo-request -j DROP
   ip6tables -w -t mangle -I PREROUTING 1 -i veth+ -p ipv6-icmp --icmpv6-type echo-request -j DROP
   ```

5. Repeat the ping and check that it reports `100% packet loss`.
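
The ping test has three outcomes, which a minimal sketch can tell apart. The function name `ping_verdict` is made up for this example. It assumes that `ping` prints `bytes from` for each reply, as the common Linux versions do.

```bash
# Hypothetical helper: prints open, blocked, or inconclusive.
ping_verdict() {
  pod=$1 address=$2
  # ping fails when it gets no reply, so keep the output and ignore the status.
  output=$(kubectl -n cma exec "$pod" -c worker -- ping -c 2 -W 2 "$address" 2>&1) || true
  case $output in
    *"bytes from"*)       echo open ;;          # assumption: marks a reply
    *"100% packet loss"*) echo blocked ;;
    *)                    echo inconclusive ;;  # the test didn't run properly
  esac
}
```

Run `ping_verdict <first-pod-name> <second-pod-address>`. A single reply counts as `open`, because one ping that gets through is enough to carry data.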

### Keep sandboxes off cluster DNS

A network policy that gives all pods cluster DNS also lets sandboxes send data out in lookups. In `closed` and `gateway` modes, exclude pods labeled `anthropic.com/role: sandbox` from any such policy.
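
This minimal sketch prints a DNS policy with that exclusion, to show the `podSelector` to copy into your own policy. The policy name `allow-dns`, the `k8s-app: kube-dns` label on the DNS pods, and the function name are assumptions.

```bash
# Hypothetical helper: prints a DNS policy that skips sandbox pods.
print_dns_policy() {
  cat <<'EOF'
apiVersion: networking.k8s.io/v1
kind: NetworkPolicy
metadata:
  name: allow-dns          # assumption: your policy's name
  namespace: cma
spec:
  podSelector:
    matchExpressions:
      # NotIn also selects pods that don't have this label at all.
      - key: anthropic.com/role
        operator: NotIn
        values: [sandbox]
  policyTypes: [Egress]
  egress:
    - to:
        - namespaceSelector:
            matchLabels:
              kubernetes.io/metadata.name: kube-system
          podSelector:
            matchLabels:
              k8s-app: kube-dns   # assumption: your DNS pods' label
      ports:
        - {protocol: UDP, port: 53}
        - {protocol: TCP, port: 53}
EOF
}
```

Network policies only add to what a pod can reach. Change the selector in the existing policy, because adding this one beside it takes nothing away from sandboxes.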

The [startup checks](https://platform.claude.com/docs/en/managed-agents/self-hosted/kubernetes#startup-checks) can miss that access. Run the DNS checks in the [documentation in your release’s archive](https://platform.claude.com/docs/en/managed-agents/self-hosted#where-to-start) when you install and whenever your policies change.

### Startup checks

A sandbox doesn’t start if it can connect to an address that should be blocked. In every mode, it tests the cluster’s API Service and cloud metadata services. In `closed` and `gateway` modes, it also tests these addresses:

| Destination | Addresses | TCP ports |
| ----- | ----- | ----- |
| Internet | `1.1.1.1`, `2606:4700:4700::1111` | 53, 80, 443 |
| Cluster DNS (`closed` only) | The servers in the pod’s `/etc/resolv.conf` | 53 |
| NodeLocal DNSCache | `169.254.20.10` | 53 |
| Google Cloud’s DNS | `169.254.169.254` | 53 |
| Amazon VPC’s DNS | `169.254.169.253`, `fd00:ec2::253` | 53 |
| LocalDNS on Azure Kubernetes Service (AKS) | `169.254.10.10`, `169.254.10.11` | 53 |
| Azure’s DNS | `168.63.129.16` | 53 |

When a check fails, the sandbox’s `worker` container logs `refusing to start: this pod can still reach`, followed by an address. Common causes include the following:

* **Policies aren’t enforced:** Your network plugin must enforce network policies for the address’s IP version, whether that is IPv4 or IPv6.
* **Your own rule opens the address:** Exclude sandboxes from that network policy or host firewall rule.
* **The address is a node’s DNS server:** Turn off [LocalDNS on AKS](https://platform.claude.com/docs/en/managed-agents/self-hosted/kubernetes#aks-localdns) or [NodeLocal DNSCache](https://docs.cloud.google.com/kubernetes-engine/docs/how-to/nodelocal-dns-cache), which can also answer at the cluster DNS address. Update any `gke.dns` value in `cma-values.yaml` to match.

#### Run the checks yourself

Before you upgrade in `closed` or `gateway` mode, test the table’s addresses for your mode. Pick a sandbox pod as in steps 1 and 2 of the [ping check](https://platform.claude.com/docs/en/managed-agents/self-hosted/kubernetes#check-pings). While the pod is running, use this command for each address and port:

```bash
kubectl -n cma exec <pod-name> -c worker -- nc -z -w 3 <address> <port> && echo reachable
```

If the command prints `reachable`, the startup check would fail. For a blocked address, `kubectl` reports only the exit code. An error about the pod or `nc` itself means that the test didn’t run.
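
To cover the whole table in one run, a minimal sketch can loop over its addresses and ports. Both function names are made up for this example, and it assumes that the `worker` container has `cat` to read `/etc/resolv.conf`.

```bash
# Hypothetical helper: prints one "address port" pair per line, from the table.
startup_targets() {
  for address in 1.1.1.1 2606:4700:4700::1111; do
    for port in 53 80 443; do echo "$address $port"; done
  done
  for address in 169.254.20.10 169.254.169.254 169.254.169.253 fd00:ec2::253 \
      169.254.10.10 169.254.10.11 168.63.129.16; do
    echo "$address 53"
  done
}

# Hypothetical helper: prints each target that the pod can reach.
# The second argument is closed or gateway.
check_startup_targets() {
  pod=$1 mode=$2
  {
    startup_targets
    if [ "$mode" = closed ]; then
      # closed mode also tests the pod's own DNS servers (assumes cat exists).
      kubectl -n cma exec "$pod" -c worker -- cat /etc/resolv.conf |
        awk '$1 == "nameserver" { print $2, 53 }'
    fi
  } | while read -r address port; do
    # </dev/null keeps the command from reading the list of targets.
    if kubectl -n cma exec "$pod" -c worker -- nc -z -w 3 "$address" "$port" </dev/null; then
      echo "reachable: $address $port"
    fi
  done
}
```

Run `check_startup_targets <pod-name> closed`. The sketch leaves standard error visible so that you can still see when a test didn’t run.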

## Set up the add-on on GKE

The Agent Sandbox add-on needs GKE 1.35.2-gke.1269000 or later. On versions before 1.36.3-gke.1767000, an install uses the add-on’s `v1alpha1` API, and an automatic GKE upgrade can break your sandboxes.

If you’re installing release 0.16.0, stay on GKE 1.35 and [hold automatic upgrades](https://platform.claude.com/docs/en/managed-agents/self-hosted/kubernetes#hold-upgrades), because GKE can’t move a cluster back to an earlier minor version.

To set up the add-on for a new install of the latest release, follow these steps:

1. If you can, upgrade the cluster to 1.36.3-gke.1767000 or later.
2. Turn on the add-on with `gcloud beta container clusters update <cluster> --enable-agent-sandbox`. If it was already on, [check whether you need to migrate](https://platform.claude.com/docs/en/managed-agents/self-hosted/kubernetes#choose-your-path), even if you have no sandboxes.
3. If the cluster is still on an earlier version, [hold automatic upgrades](https://platform.claude.com/docs/en/managed-agents/self-hosted/kubernetes#hold-upgrades). After you install, [migrate your sandboxes](https://platform.claude.com/docs/en/managed-agents/self-hosted/kubernetes#upgrade-gke) before the hold ends.
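
To see which side of these version limits your cluster is on, a minimal sketch can compare the four numbers in a GKE version. It assumes versions in the form `1.36.3-gke.1767000`, with no leading `v`. The function names and the messages are made up for this example.

```bash
# Hypothetical helper: succeeds if GKE version $1 is the same as or later than $2.
gke_at_least() {
  awk -v have="$1" -v need="$2" 'BEGIN {
    # "1.36.3-gke.1767000" splits into 1, 36, 3, and 1767000.
    split(have, a, /[^0-9]+/)
    split(need, b, /[^0-9]+/)
    for (i = 1; i <= 4; i++) {
      if (a[i] + 0 > b[i] + 0) exit 0
      if (a[i] + 0 < b[i] + 0) exit 1
    }
    exit 0
  }'
}

# Hypothetical helper: says what a version means for a new install of the latest release.
addon_advice() {
  if ! gke_at_least "$1" 1.35.2-gke.1269000; then
    echo "too old for the add-on"
  elif ! gke_at_least "$1" 1.36.3-gke.1767000; then
    echo "hold automatic upgrades"
  else
    echo "if the add-on was already on, check whether you need to migrate"
  fi
}
```

To print the control plane’s version, run `gcloud container clusters describe my-cluster --format 'value(currentMasterVersion)'` with your cluster’s name, and pass the result to `addon_advice`.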

On GKE 1.36.3-gke.1767000 or later, avoid Helm 4.0.0 through 4.1.0. With those versions, the sandbox chart installs but can refuse a later `helm upgrade`.

## Other clusters

Set `platform` in `cma-values.yaml` to `eks` for Amazon EKS, to `aks` for Azure Kubernetes Service (AKS), or to `generic` for any other cluster. All three need the upstream Agent Sandbox controller with its extensions, and a network plugin that enforces NetworkPolicy. They also need:

* **Amazon EKS:** A node group with gVisor’s `runsc` registered as a containerd handler named `runsc`. Label the nodes `cma.anthropic.com/sandbox-node=true`, and taint them `cma.anthropic.com/sandbox-node=true:NoSchedule`. The chart registers the `gvisor` RuntimeClass against that handler.
* **AKS:** A node pool with Pod Sandboxing, with the same label and taint as on Amazon EKS. Put the name of the cluster’s network policy engine (`cilium`, `calico`, or `azure`) in `aks.networkPolicy`. Test the chart on your cluster before agents do real work on it.
* **Any other cluster:** A RuntimeClass for gVisor or another sandboxed runtime. Put its name in `runtimeClass.name`.
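
On Amazon EKS and AKS, a node with the label but no taint also accepts pods that aren’t sandboxes. This minimal sketch lists such nodes. The function name `untainted_sandbox_nodes` is made up for this example, and it checks only the taint’s key, not its value or effect.

```bash
# Hypothetical helper: prints labeled sandbox nodes that lack the matching taint key.
untainted_sandbox_nodes() {
  key=cma.anthropic.com/sandbox-node
  # One line per node: the node's name, then its taint keys separated by spaces.
  kubectl get nodes -l "$key=true" \
    -o jsonpath='{range .items[*]}{.metadata.name}{" "}{.spec.taints[*].key}{"\n"}{end}' |
    awk -v key="$key" '{
      found = 0
      for (i = 2; i <= NF; i++) if ($i == key) found = 1
      if (!found) print $1
    }'
}
```

No output means either that every labeled node has the taint key or that no node has the label, so also check that `kubectl get nodes -l cma.anthropic.com/sandbox-node=true` lists your nodes.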

On AKS, the `closed` and `gateway` modes need the `cilium` engine, [LocalDNS turned off](https://platform.claude.com/docs/en/managed-agents/self-hosted/kubernetes#aks-localdns), and extra setup from the [documentation in your release’s archive](https://platform.claude.com/docs/en/managed-agents/self-hosted#where-to-start). With another engine, keep `egress.mode: publicInternet`.

If the nodes of one of these clusters can’t run gVisor or Kata, you can [run sandboxes under `runc`](https://platform.claude.com/docs/en/managed-agents/self-hosted/kubernetes/runc). Sandboxes then share their node’s kernel, which isolates them less.

The folder `kubernetes/chart/examples/` in the archive has a complete values file for each kind of cluster. The Amazon EKS example [deletes a session’s files after 7 idle days](https://platform.claude.com/docs/en/managed-agents/self-hosted/kubernetes#free-a-sessions-volume).

### Turn off LocalDNS on AKS

LocalDNS is a DNS proxy on each node, and AKS might turn it on automatically. In the `closed` and `gateway` [egress modes](https://platform.claude.com/docs/en/managed-agents/self-hosted/kubernetes#what-sandboxes-can-reach), a sandbox that can reach it doesn’t start. For those modes, turn it off in every pool that can run sandboxes or the egress gateway.

Save Microsoft’s [LocalDNS configuration template](https://learn.microsoft.com/azure/aks/localdns-custom) as `localdns.json` and set its top-level `mode` to `Disabled`. For a new pool, pass `--localdns-config ./localdns.json` to `az aks nodepool add`.

Updating an existing pool reimages its nodes, which stops running commands but keeps `/workspace` files. If the test in the [documentation in your release’s archive](https://platform.claude.com/docs/en/managed-agents/self-hosted#where-to-start) shows that LocalDNS is on, update the pool:

```bash
az aks nodepool update --resource-group my-group --cluster-name my-cluster --name mypool \
  --localdns-config ./localdns.json
```

## Free a session’s volume

By default, the chart gives each session a 10 GiB volume for `/workspace`. The volume stays after the session’s pod goes away, so the files are still there for the session’s next message. If an error ends a session, the dispatcher usually deletes that session’s volume within about 5 minutes.

With `dispatcher.retentionDays` set, the dispatcher can delete a volume once its session’s sandbox has been stopped for that many days. The session’s next sandbox then starts without the session’s files in `/workspace`, apart from new clones of its repositories. Choose more days than a session’s longest wait for a message plus your longest outage. The dispatcher can keep a volume longer, so archive a session whose files must go.
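
As a worked example of that rule, this minimal sketch prints the smallest value that is more than the two periods added together. The function name and the 14-day and 3-day figures are assumptions for illustration.

```bash
# Hypothetical helper: prints the values block for the smallest whole number of days
# that is greater than the longest wait ($1) plus the longest outage ($2).
print_retention_values() {
  printf 'dispatcher:\n  retentionDays: %d\n' "$(($1 + $2 + 1))"
}

# Assumed figures: a 14-day wait for a message and a 3-day outage.
print_retention_values 14 3
```

The example prints `retentionDays: 18` under `dispatcher`. If `cma-values.yaml` already has a `dispatcher` key, add only the second line under it.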

| To free | Do this |
| ----- | ----- |
| One session’s volume | Archive the session after its turn ends. The dispatcher usually deletes the volume within about 5 minutes. |
| The volumes of sessions that nobody archives | Set `dispatcher.retentionDays` in `cma-values.yaml`. Days that a sandbox was stopped before you set the value also count, so deletion can start within about 5 minutes after you apply it. The chart’s default, `0`, turns this off. |

Deleting a session also frees its volume, usually within 20 minutes. The dispatcher frees no volumes while it can’t reach your server or while the server refuses its environment key.

If your storage class’s reclaim policy is `Retain`, a volume’s disk and its files outlast any deletion, even an uninstall.

Some earlier releases keep the [volumes of deleted sessions](https://platform.claude.com/docs/en/managed-agents/self-hosted/upgrade/special-cases#deleted-sessions-volumes). Upgrading from one of them permanently deletes those volumes, so first copy out any files that you need.

The commands in this section are for GKE. On another cluster, use `sandboxclaims` in place of `sandboxes`.

If you deleted a session without archiving it and its volume stays, free the volume yourself:

1. Find the session’s ID in the dispatcher’s log. This command looks for the log lines about sessions that appear to be deleted and still have a volume. Each line has the ID after `session_id`:

   ```bash
   kubectl -n cma logs deployment/cma-dispatcher --since=6m \
     | grep "could not check the claim's session" | grep "403 Forbidden"
   ```

   The dispatcher writes these lines every 5 minutes. If the session isn’t listed, wait 5 minutes and run the command again. If it still isn’t listed, run `kubectl -n cma get sandboxes -l anthropic.com/session-id=<session-id>`. If that lists nothing, the volume is gone. If it lists a sandbox, go on to step 2 with that ID.

2. Confirm that the session is deleted. With the port forwarded and `ANTHROPIC_API_KEY` set as in [Run a session](https://platform.claude.com/docs/en/managed-agents/self-hosted/kubernetes#run-a-session), run `ant --base-url http://127.0.0.1:8400 beta:sessions retrieve --session-id <session-id>`. Go on only if the answer is `404 Not Found` with `Session not found`. If the command prints a session, stop: that session isn’t deleted.

3. Delete the Kubernetes object that owns the volume. Unless the reclaim policy is `Retain`, the session’s files go with it:

   ```bash
   kubectl -n cma delete sandboxes -l anthropic.com/session-id=<session-id>
   ```
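
Steps 2 and 3 can be sketched as one function that deletes nothing unless the confirmation succeeds. The function name is made up for this example. It assumes that `ant` exits with an error status on a `404` and prints both phrases from step 2. If either assumption is wrong, the function stops without deleting.

```bash
# Hypothetical helper: deletes a session's sandbox only if the session is deleted.
free_deleted_session_volume() {
  id=$1
  [ -n "$id" ] || { echo "pass a session ID" >&2; return 2; }

  # Assumption: ant succeeds only when it finds the session.
  if answer=$(ant --base-url http://127.0.0.1:8400 beta:sessions retrieve --session-id "$id" 2>&1); then
    echo "stop: session $id isn't deleted" >&2
    return 1
  fi

  # Any other failure, such as a closed port-forward, must not lead to a delete.
  if printf '%s\n' "$answer" | grep -q '404 Not Found' &&
     printf '%s\n' "$answer" | grep -q 'Session not found'; then
    # On a cluster other than GKE, use sandboxclaims here.
    kubectl -n cma delete sandboxes -l "anthropic.com/session-id=$id"
  else
    echo "stop: unexpected answer: $answer" >&2
    return 1
  fi
}
```

Run `free_deleted_session_volume <session-id>` in the terminal where `ANTHROPIC_API_KEY` is set.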

## Renew keys and certificates

An environment key is valid for 365 days, and the dispatcher’s certificate is valid for 825 days. Renew each before it expires.

In an environment key’s last 30 days, the server logs a warning on each request that uses the key. The warning starts with `environment key is within 30 days of expiry`.

### Renew the environment key that the charts created

To see when the key expires, run `kubectl -n cma describe secret cma-environment`.

Run these two commands at least once in the key’s last 60 days, from the top directory of the installed release’s archive:

```bash
helm upgrade cma-server kubernetes/server/chart --namespace cma-server -f cma-server-values.yaml --wait
kubectl -n cma rollout restart deployment/cma-dispatcher
```

Each time the server chart’s `helm upgrade` command runs, it stores a new key in the Secret if the key expires within 60 days. Nothing else renews the key. The second command restarts the dispatcher so that it reads the new key.

### Renew the dispatcher’s certificate

Go back to the step “Create the sandboxes’ namespace and certificate.” Repeat its `openssl` command and the two `kubectl` commands after it. Then restart the dispatcher with `kubectl -n cma rollout restart deployment/cma-dispatcher`.
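
To find out whether the certificate is due, a minimal sketch can read it from the `cma-dispatcher-tls` Secret and ask `openssl` whether it expires within a number of days. The function name and the 30-day margin in the usage line are assumptions.

```bash
# Hypothetical helper: prints "renew" if the certificate expires within $1 days, else "ok".
dispatcher_cert_status() {
  # The backslash escapes the dot in the Secret's key, tls.crt.
  cert=$(kubectl -n cma get secret cma-dispatcher-tls -o jsonpath='{.data.tls\.crt}' | base64 -d)
  [ -n "$cert" ] || { echo "could not read the certificate" >&2; return 2; }

  # -checkend takes seconds and fails if the certificate expires within them.
  if printf '%s\n' "$cert" | openssl x509 -noout -checkend "$(($1 * 86400))" >/dev/null; then
    echo ok
  else
    echo renew
  fi
}
```

For example, run `dispatcher_cert_status 30`.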

### Replace an environment key for your own workers

The charts renew only their own key. If you created a key yourself, as in [Create an environment and its key](https://platform.claude.com/docs/en/managed-agents/self-hosted/call-the-api#create-an-environment-and-its-key), replace it with the admin CLI. The CLI is at the top of the release archive.

Run the commands in the second terminal from [Run a session](https://platform.claude.com/docs/en/managed-agents/self-hosted/kubernetes#run-a-session), where `ANTHROPIC_API_KEY` holds the server API key. Keep the port-forward running in the first terminal. If you reach your server at another address, pass that address as `-base-url`, and you need no port-forward.

<Steps>
  <Step title="Create a new key for the same environment">
    For `-env`, pass the environment’s ID:

    ```bash
    echo "$ANTHROPIC_API_KEY" | ./cma-server-admin mint-key \
      -base-url http://127.0.0.1:8400 -env env_01595EKxaaTTGwwY3kyXdtbs -key-file -
    ```

    The command prints the new key on standard output. It prints the key’s ID and expiry on standard error.
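
    Because the ID and expiry go to standard error, you can send the key to a file and still see them in the terminal. The function name `mint_key_to_file` is hypothetical.

    ```bash
    # Hypothetical helper: $1 is the environment ID, and $2 is a file that doesn't exist yet.
    mint_key_to_file() {
      # The subshell keeps the umask change local. A new file is readable only by you.
      (umask 077 && echo "$ANTHROPIC_API_KEY" | ./cma-server-admin mint-key \
        -base-url http://127.0.0.1:8400 -env "$1" -key-file - > "$2")
    }
    ```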
  </Step>

  <Step title="Move your workers to the new key">
    For each process that polls the server for work, set `ANTHROPIC_ENVIRONMENT_KEY` to the new key, and then restart the process.
  </Step>

  <Step title="Revoke the old key">
    A worker that still uses a revoked key gets a `401` error and gives up the session it was serving. To find the old key’s ID, run `list-keys` with the same `-base-url`, `-env`, and `-key-file` flags. When no worker uses the old key anymore, revoke it by that ID:

    ```bash
    echo "$ANTHROPIC_API_KEY" | ./cma-server-admin revoke-key \
      -base-url http://127.0.0.1:8400 -env env_01595EKxaaTTGwwY3kyXdtbs \
      -key-id etok_01AbCdEfGhIjKlMnOpQrStUv -key-file -
    ```
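
    The `list-keys` lookup that gives you the `-key-id` value could look like this minimal sketch, which reuses the same three flags. The function name `list_environment_keys` is hypothetical.

    ```bash
    # Hypothetical helper: $1 is the environment ID.
    list_environment_keys() {
      # -key-file - reads the server API key from standard input.
      echo "$ANTHROPIC_API_KEY" | ./cma-server-admin list-keys \
        -base-url http://127.0.0.1:8400 -env "$1" -key-file -
    }
    ```

    For example, run `list_environment_keys env_01595EKxaaTTGwwY3kyXdtbs`.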
  </Step>
</Steps>

## Migrate sandboxes for a GKE upgrade

GKE’s automatic upgrades replace the Agent Sandbox add-on’s `v1alpha1` API with `v1beta1`, so your sandboxes need to move too.

### Who needs to migrate

Migrate if your cluster or any install of the sandbox chart still uses `v1alpha1`. To check the cluster, print its stored versions:

```bash
kubectl get crd sandboxes.agents.x-k8s.io -o jsonpath='{.status.storedVersions}'
```

Repeat for `sandboxclaims`, `sandboxtemplates`, and `sandboxwarmpools`, each followed by `.extensions.agents.x-k8s.io`.
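
To check all four resource types at once, you could use a minimal sketch like this one. The function name `stored_versions` is hypothetical.

```bash
# Hypothetical helper: print each resource type with its stored versions, one per line.
stored_versions() {
  for crd in sandboxes.agents.x-k8s.io sandboxclaims.extensions.agents.x-k8s.io \
    sandboxtemplates.extensions.agents.x-k8s.io \
    sandboxwarmpools.extensions.agents.x-k8s.io; do
    printf '%s %s\n' "$crd" \
      "$(kubectl get crd "$crd" -o jsonpath='{.status.storedVersions}')"
  done
}
```

Running `stored_versions | grep v1alpha1` shows only the types that still record the old version.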

To check each environment’s install, run `helm get manifest cma --namespace cma` with its own Helm release and namespace. Then, read the API version of the `SandboxTemplate` object.
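
This minimal sketch pulls that one value out of the manifest. It assumes that `apiVersion` and `kind` are unindented, unquoted lines in each YAML document. The function name `sandbox_template_api` is hypothetical.

```bash
# Hypothetical helper: $1 is the Helm release, and $2 is its namespace.
sandbox_template_api() {
  # Assumption: top-level keys are unindented and their values are unquoted.
  # At each document boundary, print the API version if the document was a SandboxTemplate.
  helm get manifest "$1" --namespace "$2" | awk '
    function emit() { if (kind == "SandboxTemplate") print api; api = ""; kind = "" }
    /^---/ { emit() }
    /^apiVersion:/ { api = $2 }
    /^kind:/ { kind = $2 }
    END { emit() }'
}
```

For the default install, run `sandbox_template_api cma cma`.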

If either check shows `v1alpha1`, your path depends on your GKE version:

| GKE version | APIs | What to do |
| ----- | ----- | ----- |
| Before 1.36.3-gke.1767000 | GKE serves `v1alpha1`. | [Hold upgrades](https://platform.claude.com/docs/en/managed-agents/self-hosted/kubernetes#hold-upgrades) and then [move to `v1beta1`](https://platform.claude.com/docs/en/managed-agents/self-hosted/kubernetes#move-to-v1beta1). |
| 1.36.3-gke.1767000 or later, but before 1.37.2-gke.1325000 | GKE serves both, and [unmoved sandboxes can break](https://docs.cloud.google.com/kubernetes-engine/docs/troubleshooting/known-issues#agentsandbox-v1alpha1-workload-failures). | Hold upgrades and move immediately. |
| 1.37.2-gke.1325000 or later | GKE removes `v1alpha1`. Without the move, no sandbox starts. | [Recover the cluster](https://platform.claude.com/docs/en/managed-agents/self-hosted/kubernetes#recover). Don’t start with the move. |

If an earlier move stopped partway and neither check shows `v1alpha1`, run [step 6 of the move](https://platform.claude.com/docs/en/managed-agents/self-hosted/kubernetes#move-to-v1beta1), which is safe to repeat.
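
The version ranges in the table are easy to misread, so this minimal sketch maps a GKE version to its row. It assumes a `sort` that supports `-V`, such as GNU `sort`. The function names `version_lt` and `migration_path` are hypothetical.

```bash
# Hypothetical helper: succeed if version $1 is earlier than version $2.
# Assumption: sort supports -V (version order).
version_lt() {
  [ "$1" != "$2" ] &&
    [ "$(printf '%s\n%s\n' "$1" "$2" | sort -V | head -n 1)" = "$1" ]
}

# Hypothetical helper: print the path for GKE version $1.
migration_path() {
  if version_lt "$1" 1.36.3-gke.1767000; then
    echo "hold upgrades, then move"
  elif version_lt "$1" 1.37.2-gke.1325000; then
    echo "hold upgrades and move immediately"
  else
    echo "recover the cluster"
  fi
}
```

To get the version to pass, run `gcloud container clusters describe CLUSTER --location LOCATION --format='value(currentMasterVersion)'` with your own values for the two placeholders.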

### Hold automatic upgrades

[Configure a maintenance exclusion](https://docs.cloud.google.com/kubernetes-engine/docs/how-to/maintenance-windows-and-exclusions#configuring_a_maintenance_exclusion) for your version and finish the move before it ends:

| GKE version | Exclusion |
| ----- | ----- |
| 1.35, or a 1.36 patch that is 1.36.3-gke.1767000 or later | `no_minor_upgrades` |
| A 1.36 patch before 1.36.3-gke.1767000, or 1.37 | `no_upgrades`, whose length GKE limits |
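
With the `gcloud` CLI, adding the exclusion could look like this minimal sketch. The function name `hold_upgrades` and the exclusion name `sandbox-migration` are hypothetical. Check the linked GKE page for the limits that apply to your cluster.

```bash
# Hypothetical helper: $1 cluster, $2 location, $3 scope from the table, $4 end time.
hold_upgrades() {
  # sandbox-migration is an example name. With no start flag, the exclusion starts now.
  gcloud container clusters update "$1" --location "$2" \
    --add-maintenance-exclusion-name sandbox-migration \
    --add-maintenance-exclusion-scope "$3" \
    --add-maintenance-exclusion-end "$4"
}
```

For example, run `hold_upgrades CLUSTER LOCATION no_minor_upgrades END_TIME` with your own values for the uppercase placeholders.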

### Move to `v1beta1`

You need the following:

* A server that already runs the [latest release](https://platform.claude.com/docs/en/managed-agents/self-hosted/upgrade)
* That release’s archive, with its images pushed
* Helm 3, or Helm 4.1.1 or later
* Cluster administrator rights
* Any automated sync, such as Argo CD’s, turned off until its source matches your changes

If you’re also upgrading self-hosted Claude Managed Agents, the order depends on your GKE version:

* **Before 1.36.3-gke.1767000:** Finish that upgrade first and move once you’re sure that you’ll keep the new release.
* **1.36.3-gke.1767000 or later:** Upgrade the server chart and then follow [your GKE version’s path](https://platform.claude.com/docs/en/managed-agents/self-hosted/kubernetes#choose-your-path) instead of the upgrade guide’s `helm upgrade` for the sandbox chart.

Sandboxes can stop working between the cluster upgrade and the end of the move. Rehearse on a staging cluster, and then move while few sessions are running.

<Steps>
  <Step title="Get GKE to serve both APIs">
    <Warning>
      After this upgrade, GKE can’t return the cluster to 1.35. Rolling back to release 0.16.0 or earlier requires 1.35.
    </Warning>

    If your cluster is earlier than 1.36.3-gke.1767000, upgrade it to that version or a later 1.36 version. Continue as soon as this command returns no error:

    ```bash
    kubectl -n cma get sandboxes.v1beta1.agents.x-k8s.io,sandboxclaims.v1beta1.extensions.agents.x-k8s.io,sandboxtemplates.v1beta1.extensions.agents.x-k8s.io,sandboxwarmpools.v1beta1.extensions.agents.x-k8s.io
    ```

    If you get a `conversion webhook` error in the first few minutes, retry.
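
    To retry automatically, you could wrap the check in a minimal sketch like this one. The function name `wait_for_v1beta1`, the 30 attempts, and the 10-second pause are assumptions.

    ```bash
    # Hypothetical helper: retry the v1beta1 check, and fail after 30 attempts.
    wait_for_v1beta1() {
      attempt=1
      # Errors still reach the terminal, so you can see why an attempt failed.
      until kubectl -n cma get sandboxes.v1beta1.agents.x-k8s.io,sandboxclaims.v1beta1.extensions.agents.x-k8s.io,sandboxtemplates.v1beta1.extensions.agents.x-k8s.io,sandboxwarmpools.v1beta1.extensions.agents.x-k8s.io > /dev/null; do
        if [ "$attempt" -ge 30 ]; then return 1; fi # Assumed limit
        attempt=$((attempt + 1))
        sleep 10 # Assumed pause
      done
    }
    ```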
  </Step>

  <Step title="Edit each sandbox values file">
    In each environment’s sandbox values file (`cma-values.yaml`), remove `gke.sandboxAPIVersion` if you set it. Check that any `image.tag` or `image.references` matches your server’s release.
  </Step>

  <Step title="Switch each environment">
    From the top directory of your server’s release archive, delete the warm pools, upgrade the chart, and restart the dispatcher and any egress gateway. Use each environment’s own namespace, Helm release, values files, and `--set` options:

    ```bash
    kubectl -n cma delete sandboxwarmpools --all
    helm upgrade cma kubernetes/chart --namespace cma -f cma-values.yaml --wait
    kubectl -n cma rollout restart deployment
    ```

    Continue only after the upgrade succeeds. If it fails with only a [conflict on `.spec.replicas`](https://platform.claude.com/docs/en/managed-agents/self-hosted/troubleshooting#replicas-conflict), repeat this step with `--force-conflicts` added to `helm upgrade`.
  </Step>

  <Step title="Store every object as v1beta1">
    If other applications use Agent Sandbox, [migrate their objects](https://agent-sandbox.sigs.k8s.io/docs/getting_started/api-migration-guide/) first. Then, run this loop, which covers the whole cluster:

    ```bash
    for type in sandboxes.agents.x-k8s.io sandboxclaims.extensions.agents.x-k8s.io \
      sandboxtemplates.extensions.agents.x-k8s.io \
      sandboxwarmpools.extensions.agents.x-k8s.io; do
      kubectl get "$type" -A \
        -o jsonpath='{range .items[*]}{.metadata.namespace} {.metadata.name}{"\n"}{end}' |
        while read -r namespace name; do
          kubectl -n "$namespace" patch "$type" "$name" --type=merge -p '{}'
        done
    done
    ```

    Fix the cause of any refused patch, and repeat the loop until every line ends in `patched (no change)`.
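
    On a cluster with many objects, a filter makes the remaining lines easier to find. This minimal sketch prints only the lines that need attention. The function name `needs_attention` is hypothetical.

    ```bash
    # Hypothetical filter: read the loop's output and drop every finished line.
    needs_attention() {
      sed '/patched (no change)$/d'
    }
    ```

    Append `2>&1 | needs_attention` to the loop’s final `done`. The `2>&1` matters because `kubectl` prints refused patches on standard error. When the filter prints nothing, the step is complete.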
  </Step>

  <Step title="Record v1beta1 as the only stored version">
    <Warning>
      Finish step 4 first, because Kubernetes doesn’t check that you did. After `v1alpha1` is gone, you can’t read or delete an object that you missed.
    </Warning>

    Run these commands once for the cluster, or later GKE versions refuse new sandboxes:

    ```bash
    kubectl patch crd sandboxes.agents.x-k8s.io --subresource=status \
      --type=merge -p '{"status":{"storedVersions":["v1beta1"]}}'
    kubectl patch crd sandboxclaims.extensions.agents.x-k8s.io --subresource=status \
      --type=merge -p '{"status":{"storedVersions":["v1beta1"]}}'
    kubectl patch crd sandboxtemplates.extensions.agents.x-k8s.io --subresource=status \
      --type=merge -p '{"status":{"storedVersions":["v1beta1"]}}'
    kubectl patch crd sandboxwarmpools.extensions.agents.x-k8s.io --subresource=status \
      --type=merge -p '{"status":{"storedVersions":["v1beta1"]}}'
    ```
  </Step>

  <Step title="Update owner references">
    Run this loop for each environment’s namespace, so that deleted sandboxes don’t leave volumes and Secrets behind:

    ```bash
    for object in $(kubectl -n cma get pvc,secrets,pods,services -o jsonpath='{range .items[?(@.metadata.ownerReferences[0].apiVersion=="agents.x-k8s.io/v1alpha1")]}{.kind}/{.metadata.name} {end}'); do
      kubectl -n cma patch "$object" --type=json -p '[{"op":"replace","path":"/metadata/ownerReferences/0/apiVersion","value":"agents.x-k8s.io/v1beta1"}]'
    done
    ```

    If an admission policy refuses the Secret edits, [leave Secrets out of the loop](https://platform.claude.com/docs/en/managed-agents/self-hosted/kubernetes#secrets-refused).
  </Step>
</Steps>

Then, [check the migration](https://platform.claude.com/docs/en/managed-agents/self-hosted/kubernetes#check-the-result).

#### If an admission policy refuses Secret edits

Omit `secrets,` from the loop in step 6. Then, whenever a sandbox from before the move is deleted, delete the Secrets whose names start with `<sandbox-name>-nonce`. Otherwise, its session can’t get a new sandbox.
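
This minimal sketch deletes those Secrets for one sandbox. The function name `delete_nonce_secrets` is hypothetical. Run it only for a sandbox that’s already deleted.

```bash
# Hypothetical helper: $1 is the namespace, and $2 is the deleted sandbox's name.
delete_nonce_secrets() {
  # -o name prints each Secret as secret/<name>.
  kubectl -n "$1" get secrets -o name | while read -r secret; do
    case "$secret" in
      "secret/$2-nonce"*) kubectl -n "$1" delete "$secret" ;;
    esac
  done
}
```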

### Recover a cluster that upgraded first

If your cluster reached 1.37.2-gke.1325000 before you finished the move, list its API versions:

```bash
kubectl api-versions | grep agents.x-k8s.io
```

The fix depends on which versions appear:

* **Both versions:** [Fix the stored versions](https://platform.claude.com/docs/en/managed-agents/self-hosted/kubernetes#failed-to-convert).
* **Only `v1beta1`:** [Reinstall the sandbox chart](https://platform.claude.com/docs/en/managed-agents/self-hosted/kubernetes#no-matches-for-kind) for each environment whose [install still uses `v1alpha1`](https://platform.claude.com/docs/en/managed-agents/self-hosted/kubernetes#choose-your-path). For the others, run [step 6 of the move](https://platform.claude.com/docs/en/managed-agents/self-hosted/kubernetes#move-to-v1beta1).

Then, [check the migration](https://platform.claude.com/docs/en/managed-agents/self-hosted/kubernetes#check-the-result).

#### Fix the stored versions

While a resource type still records `v1alpha1`, no sandbox starts or resumes, and the dispatcher logs `failed to convert object version`.

<Warning>
  This fix could make every object of a type unreadable. Ask Google Cloud support first, unless step 4 of the move patched every object while the cluster ran 1.36.3-gke.1767000 or a later 1.36 version.
</Warning>

To fix the record, follow these steps:

1. Run [step 5 of the move](https://platform.claude.com/docs/en/managed-agents/self-hosted/kubernetes#move-to-v1beta1).
2. [List the API versions](https://platform.claude.com/docs/en/managed-agents/self-hosted/kubernetes#recover) again until only `v1beta1` appears.
3. Follow the fix for **Only `v1beta1`** in that section.
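
The wait in step 2 can be sketched as a loop. The function name `wait_for_v1alpha1_removal`, the 30 attempts, and the 10-second pause are assumptions.

```bash
# Hypothetical helper: succeed once no Agent Sandbox API group lists v1alpha1.
wait_for_v1alpha1_removal() {
  attempt=1
  while :; do
    # Stop if kubectl fails, so that an error isn't mistaken for success.
    versions=$(kubectl api-versions) || return 1
    printf '%s\n' "$versions" | grep -q 'agents\.x-k8s\.io/v1alpha1$' || return 0
    if [ "$attempt" -ge 30 ]; then return 1; fi # Assumed limit
    attempt=$((attempt + 1))
    sleep 10 # Assumed pause
  done
}
```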

#### Reinstall the sandbox chart

If GKE removed `v1alpha1` before you switched an environment, `helm upgrade` fails with `no matches for kind "SandboxTemplate"`. Reinstall only after the cluster stops listing `v1alpha1`. Meet the [move’s requirements](https://platform.claude.com/docs/en/managed-agents/self-hosted/kubernetes#move-to-v1beta1) and, if you can, rehearse on a staging cluster.

Reinstalling erases Helm’s history but keeps sandboxes, volumes, and network policies. No session gets a sandbox until it’s done.

<Steps>
  <Step title="Edit the sandbox values file">
    Remove `gke.sandboxAPIVersion` if you set it. Check that any `image.tag` or `image.references` matches your server’s release. Change no other `egress` or `gke` value, because reinstalling doesn’t remove old policies.
  </Step>

  <Step title="Reinstall the chart">
    If you use Helm 4 and first installed from the archive’s Kustomize overlay, add `--server-side=false` to `helm install` in this step.

    These commands delete Helm’s history and the objects that Helm can’t update. Then, they reinstall the chart. Run them from the top directory of your server’s release archive. Use the environment’s own namespace, Helm release (also in `name=cma`), values files, and `--set` options:

    ```bash
    kubectl -n cma delete sandboxtemplates,sandboxwarmpools --all
    kubectl -n cma delete secret -l owner=helm,name=cma
    helm install cma kubernetes/chart --namespace cma -f cma-values.yaml --wait
    kubectl -n cma rollout restart deployment
    ```

    If the install fails, don’t run `helm uninstall`, which deletes the sandboxes’ network policies. Fix the cause and repeat this step, adding `--force-conflicts` to `helm install` if only `.spec.replicas` conflicts.
  </Step>

  <Step title="Update the owner references">
    Run [step 6 of the move](https://platform.claude.com/docs/en/managed-agents/self-hosted/kubernetes#move-to-v1beta1).
  </Step>

  <Step title="Delete leftover volumes">
    <Warning>
      Deleting a volume permanently deletes its files.
    </Warning>

    A sandbox that was deleted before step 3 leaves its volume behind. Compare `kubectl -n cma get pvc` with `kubectl -n cma get sandboxes`. Delete only the `workspace-<sandbox-name>` volumes whose sandbox isn’t listed.
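
    This minimal sketch makes that comparison and only prints the candidates, so you can review them before you delete anything. The function name `orphan_volumes` is hypothetical.

    ```bash
    # Hypothetical helper: $1 is the namespace. It prints names and deletes nothing.
    orphan_volumes() {
      # Stop if the list fails. Otherwise, every volume would look like a leftover.
      sandboxes=$(kubectl -n "$1" get sandboxes -o name) || return 1
      kubectl -n "$1" get pvc -o name | while read -r pvc; do
        volume=${pvc#*/} # Drop the resource type prefix
        case "$volume" in workspace-*) ;; *) continue ;; esac
        printf '%s\n' "$sandboxes" | sed 's|.*/||' |
          grep -qxF "${volume#workspace-}" || echo "$volume"
      done
    }
    ```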
  </Step>
</Steps>

### Check the migration

If you’re partway through upgrading self-hosted Claude Managed Agents, first finish [Start the new release](https://platform.claude.com/docs/en/managed-agents/self-hosted/upgrade#start-the-new-release). Run its `helm upgrade` for any sandbox chart that you didn’t switch or reinstall.

Check that a [new session](https://platform.claude.com/docs/en/managed-agents/self-hosted/kubernetes#run-a-session) and an older one can each run a command. If not, read the dispatcher’s log with `kubectl -n cma logs deployment/cma-dispatcher`. Remove any maintenance exclusion only when both work and [neither version check](https://platform.claude.com/docs/en/managed-agents/self-hosted/kubernetes#choose-your-path) shows `v1alpha1`.

## Uninstall the stack

These steps delete the `cma` and `cma-server` namespaces and everything in them, including Secrets, the sessions’ `/workspace` volumes, and any database. They don’t touch a database outside those namespaces. Before you start, save what you need:

* [Copy the files that you need](https://platform.claude.com/docs/en/managed-agents/self-hosted/restore-a-backup#copy-files), and then return to this page. Every session loses its files, however old it is.
* To use an outside database again, copy its password, the encryption key, and any earlier keys in `CMA_STORE__CREDENTIALS_ENCRYPTION_KEYS_RETIRING`. They’re in the `cma-server-db` and `cma-server-keys` Secrets. If your server values file has `earlierNames: true`, find those Secrets’ names in [Earlier object and command names](https://platform.claude.com/docs/en/managed-agents/self-hosted/upgrade/special-cases#object-names).
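
One way to copy those values is to save both Secrets to a file, as in this minimal sketch. It assumes that the Secrets are in the `cma-server` namespace under the names given earlier. The function name `save_server_secrets` is hypothetical.

```bash
# Hypothetical helper: $1 is a file that doesn't exist yet.
save_server_secrets() {
  # Assumption: both Secrets are in the cma-server namespace.
  # The umask makes a new file readable only by you.
  (umask 077 && kubectl -n cma-server get secret cma-server-db cma-server-keys -o yaml > "$1")
}
```

The values in the file are base64-encoded, not encrypted, so protect the file as you would the keys themselves.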

If a tool such as Argo CD manages your deployment, turn off its automated sync permanently.

Delete the sandboxes before you uninstall the charts. `helm uninstall` doesn’t stop the sandboxes that the dispatcher made for sessions, and those sandboxes lose their network access.

If your storage class’s reclaim policy is `Retain`, the disks behind the deleted volumes stay until you delete them.
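
To see which volumes would stay, you could list them with a minimal sketch like this one. The function name `retained_volumes` is hypothetical.

```bash
# Hypothetical helper: print the PersistentVolumes that are claimed from cma or
# cma-server and whose reclaim policy is Retain.
retained_volumes() {
  kubectl get pv --no-headers \
    -o custom-columns=NAME:.metadata.name,NAMESPACE:.spec.claimRef.namespace,POLICY:.spec.persistentVolumeReclaimPolicy |
    awk '($2 == "cma" || $2 == "cma-server") && $3 == "Retain" { print $1 }'
}
```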

<Steps>
  <Step title="Stop the dispatcher and delete the sandboxes">
    ```bash
    kubectl -n cma scale deployment/cma-dispatcher --replicas=0
    kubectl -n cma delete sandboxwarmpools --all
    kubectl -n cma delete sandboxclaims --all
    ```

    On GKE, also run this command:

    ```bash
    kubectl -n cma delete sandboxes --all
    ```
  </Step>

  <Step title="Wait until the sandboxes are gone">
    Repeat this command until the sandboxes, their pods, and their volumes are gone:

    ```bash
    kubectl -n cma get sandboxes,pods,pvc
    ```

    Any `cma-egress` pods stay until the next step.
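
    This minimal sketch hides those pods, so an empty result means that you can continue. It assumes that their names start with `cma-egress`. The function name `remaining_sandbox_objects` is hypothetical.

    ```bash
    # Hypothetical helper: print what still has to go before the next step.
    remaining_sandbox_objects() {
      # Assumption: egress pod names start with cma-egress.
      objects=$(kubectl -n cma get sandboxes,pods,pvc -o name) || return 1
      printf '%s' "$objects" | sed '\|^pod/cma-egress|d'
    }
    ```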
  </Step>

  <Step title="Uninstall the charts and delete the namespaces">
    ```bash
    helm uninstall cma --namespace cma
    helm uninstall cma-server --namespace cma-server
    kubectl delete namespace cma cma-server
    ```
  </Step>
</Steps>

## Next steps

* **Upgrade:** [Upgrade self-hosted Claude Managed Agents](https://platform.claude.com/docs/en/managed-agents/self-hosted/upgrade) has the `helm upgrade` commands.
* **Change other chart values:** See the comments in `kubernetes/server/chart/values.yaml` for the server and `kubernetes/chart/values.yaml` for the sandboxes.
* **Call the API from your code:** See [Call the API on a self-hosted server](https://platform.claude.com/docs/en/managed-agents/self-hosted/call-the-api).
* **Work in a browser:** See [Use the console on your server](https://platform.claude.com/docs/en/managed-agents/self-hosted/console).