---
title: Differences from the hosted service
url: https://platform.claude.com/docs/en/managed-agents/self-hosted/differences
description: See which features only self-hosted Claude Managed Agents has, which hosted features it doesn't have, which behave differently, and which need a server setting first.
---

<Note>
  To request access to self-hosted Claude Managed Agents, contact your Anthropic account team. If you belong to a Claude Console organization that already has access, [sign in to the Claude Console](https://platform.claude.com) and switch to that organization. Then reload this page.
</Note>

A self-hosted Claude Managed Agents server uses the same routes, event stream, and error format as the [hosted service](https://platform.claude.com/docs/en/managed-agents/overview), so the SDK works with both. Before you move an application to your server, check it against the main differences on this page.

Features such as web tools and fast mode also [depend on your inference provider](https://platform.claude.com/docs/en/managed-agents/self-hosted/inference-provider/feature-support).

## Features that aren’t available

| Feature | On your server | What to do instead |
| ----- | ----- | ----- |
| [Cloud environments](https://platform.claude.com/docs/en/managed-agents/environments) | Creating one returns a `400` error. | Create a `self_hosted` environment and [deploy workers](https://platform.claude.com/docs/en/managed-agents/self-hosted-sandboxes-workers) for it. |
| The [Messages API](https://platform.claude.com/docs/en/build-with-claude/working-with-messages) and other APIs outside Managed Agents | Requests return a `404` error. | Use a second SDK client that calls the Claude API or your inference provider. |
| [Webhook notifications](https://platform.claude.com/docs/en/managed-agents/webhooks) | No webhooks are sent. | Follow sessions on the [event stream](https://platform.claude.com/docs/en/managed-agents/events-and-streaming) and have workers poll for work. |
| [Session outcomes](https://platform.claude.com/docs/en/managed-agents/define-outcomes) | Defining one returns a `400` error. | Describe the task in a `user.message` event. |
| [Prebuilt skills](https://platform.claude.com/docs/en/managed-agents/skills) (`docx`, `pdf`, `pptx`, and `xlsx`) | An agent that names one is refused. | Upload the [skill’s source](https://github.com/anthropics/skills) as a [custom skill](https://platform.claude.com/docs/en/managed-agents/skills#create-a-custom-skill). |
| [Workload authorization grants](https://platform.claude.com/docs/en/managed-agents/workload-authorization-grants) that Anthropic signs | Your server is its own token issuer. | Have your server [sign a token for each agent](https://platform.claude.com/docs/en/managed-agents/self-hosted/agent-identity#agent-identity). |
| [Dreams](https://platform.claude.com/docs/en/managed-agents/dreams) | Requests return a `404` error. | Remove these calls from your client. |
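
You can turn this table into a migration checklist. The following is a minimal sketch, assuming you describe your application by hand. The `migration_tasks` function, its parameters, and the feature labels such as `webhooks` are hypothetical and aren’t part of the SDK.

```python
from collections.abc import Iterable

# Prebuilt skills that a self-hosted server refuses.
PREBUILT_SKILLS = {"docx", "pdf", "pptx", "xlsx"}

# Hypothetical feature labels, mapped to the workarounds in the table.
WORKAROUNDS = {
    "messages_api": "use a second SDK client",
    "webhooks": "follow sessions on the event stream",
    "outcomes": "describe the task in a user.message event",
    "authorization_grants": "have your server sign a token for each agent",
    "dreams": "remove these calls from your client",
}


def migration_tasks(
    environment_type: str, skills: Iterable[str], features: Iterable[str]
) -> list[str]:
    """Hypothetical helper: list the changes to make before you migrate."""
    tasks = []
    if environment_type != "self_hosted":
        tasks.append("environment: create a self_hosted environment and deploy workers")
    # Custom skills aren't in PREBUILT_SKILLS, so they produce no task here.
    for skill in sorted(PREBUILT_SKILLS.intersection(skills)):
        tasks.append(f"skill {skill}: upload its source as a custom skill")
    for feature in sorted(WORKAROUNDS.keys() & set(features)):
        tasks.append(f"{feature}: {WORKAROUNDS[feature]}")
    return tasks


# "cloud" and "my-skill" are placeholder values.
for task in migration_tasks("cloud", ["pdf", "my-skill"], ["webhooks"]):
    print(task)
```

An empty result means only that the application avoids the features in this table.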

## Features that need a server setting

These features are off on a newly installed server. Set up the ones that your application uses before you create its agents.

| Feature | Until you set it up |
| ----- | ----- |
| [MCP servers](https://platform.claude.com/docs/en/managed-agents/self-hosted/mcp-servers) | You can’t save an agent that names an MCP server. |
| [Git repositories](https://platform.claude.com/docs/en/managed-agents/self-hosted/git-repositories) | You can’t create a session with a `github_repository` resource. |
| [Web tools](https://platform.claude.com/docs/en/managed-agents/self-hosted/web-tools) | Agents with the default toolset run without web tools, and you get no error. You can’t save an agent that names a web tool and leaves that tool on. |
| [Environment variable credentials](https://platform.claude.com/docs/en/managed-agents/self-hosted/agent-identity#environment-variable-credentials) | You can’t create an `environment_variable` credential. |
| [Files API](https://platform.claude.com/docs/en/managed-agents/self-hosted/files) | You can’t upload files. Even after setup, clients can’t download uploads, and [workers that you start yourself don’t get files](https://platform.claude.com/docs/en/managed-agents/self-hosted/files#what-works). On Kubernetes, sandboxes get files only after you also [turn on copying](https://platform.claude.com/docs/en/managed-agents/self-hosted/files#copy-on-kubernetes). |
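
Most of these gaps surface as failed requests, but missing web tools in the default toolset produce no error. One way to catch every gap early is to compare what your application uses with what you have set up. In this sketch, `missing_settings` and all of the setting labels are hypothetical.

```python
# Hypothetical labels: what the application uses -> the setup it needs.
REQUIRED_SETTING = {
    "mcp_server": "mcp_servers",
    "github_repository": "git_repositories",
    "web_tool": "web_tools",
    "environment_variable": "env_credentials",
    "file_upload": "files_api",
    # Assumption: agents on the default toolset rely on its web tools.
    # The server gives no error in this case, so check for it explicitly.
    "default_toolset": "web_tools",
}


def missing_settings(
    uses: set[str], configured: set[str], kubernetes: bool = False
) -> list[str]:
    """Hypothetical helper: return the setup steps that aren't done yet."""
    needed = {REQUIRED_SETTING[use] for use in uses if use in REQUIRED_SETTING}
    # On Kubernetes, sandboxes get files only after copying is also turned on.
    if kubernetes and "file_upload" in uses:
        needed.add("file_copying")
    return sorted(needed - configured)


print(missing_settings({"default_toolset", "file_upload"}, {"files_api"}, kubernetes=True))
# ['file_copying', 'web_tools']
```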

## Features that behave differently

### Resources and workers

Your server has its own database and workers:

* **Your server starts empty:** You can’t import resources or past sessions from the hosted service. Re-create your agents, skills, vault credentials, and memory stores, and then update their IDs in your client.
* **Resources don’t appear in the Claude Console:** View them in the [console on your server](https://platform.claude.com/docs/en/managed-agents/self-hosted/console).
* **Existing workers need reconfiguring:** If you already run self-hosted sandboxes with the hosted service, you can [point the same workers at your server](https://platform.claude.com/docs/en/managed-agents/self-hosted/call-the-api#move-workers-from-the-hosted-service).
* **Sessions start even without a worker:** The [session stalls](https://platform.claude.com/docs/en/managed-agents/self-hosted/troubleshooting#session-stalls) with no error at the first call that needs a worker, so keep a worker polling each environment. MCP and web tools don’t need a worker.
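
Because the server starts empty, the resource IDs in your client configuration need new values. This sketch assumes that your configuration is plain JSON-style data and that you record each new ID as you create the resource again. The `remap_ids` function, the configuration keys, and the ID strings are hypothetical.

```python
from typing import Any, Optional


def remap_ids(value: Any, id_map: dict[str, Optional[str]]) -> Any:
    """Hypothetical helper: return a copy of value with hosted IDs replaced.

    id_map maps each hosted ID to its new ID, or to None if the resource
    hasn't been created on your server yet.
    """
    if isinstance(value, dict):
        return {key: remap_ids(item, id_map) for key, item in value.items()}
    if isinstance(value, list):
        return [remap_ids(item, id_map) for item in value]
    if isinstance(value, str) and value in id_map:
        new_id = id_map[value]
        if new_id is None:
            # Fail now instead of sending an ID that your server doesn't have.
            raise ValueError(f"{value} hasn't been created on your server yet")
        return new_id
    return value


# Placeholder IDs and keys.
config = {"agent": "old-agent", "memory_stores": ["old-store"], "timeout": 30}
print(remap_ids(config, {"old-agent": "new-agent", "old-store": "new-store"}))
# {'agent': 'new-agent', 'memory_stores': ['new-store'], 'timeout': 30}
```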

### Sessions and events

Check the code that sends events and monitors sessions for these differences:

* **Each tool confirmation needs its own request:** Your server returns a `400` error if you send a `user.tool_confirmation` event in the same request as another confirmation, a message, or a tool result. This limit doesn’t apply to sessions with async tools.
* **Sessions stay `running` during retries:** The `rescheduling` status never appears, so filtering on it returns nothing. Instead, watch for `session.error` events whose `retry_status` (Java and PHP: `retryStatus`; C# and Go: `RetryStatus`) has the type `retrying`.
* **An agent can be paused:** While an [agent is paused](https://platform.claude.com/docs/en/managed-agents/self-hosted/pause-an-agent), the `status` (C# and Go: `Status`) of its open sessions is an object instead of a string. Requests that create sessions, send messages, or confirm tools return a `400` error.
* **List requests can time out under load:** Your server holds a list request for up to 60 seconds and then returns a `529` error. Retry after the delay in the `retry-after-ms` header. To reduce the load, request smaller pages or send fewer requests at once.
* **Forwarded session metadata can’t change:** If your server forwards metadata keys to get [short-lived gateway tokens](https://platform.claude.com/docs/en/managed-agents/self-hosted/configuration-reference#short-lived-gateway-tokens), set those keys when you create the session. An update that adds, changes, or removes one returns a `400` error.
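
The following minimal sketch handles four of these differences on the client side. It assumes that events and sessions are decoded JSON dictionaries and that header names are lowercase. All function names, the `send` callback, and the one-second fallback delay are hypothetical.

```python
import time
from typing import Any, Callable


def split_events(events: list[dict]) -> list[list[dict]]:
    """Group events into requests, with each tool confirmation on its own."""
    batches: list[list[dict]] = []
    pending: list[dict] = []
    for event in events:
        if event["type"] == "user.tool_confirmation":
            if pending:  # Flush earlier events first to keep the order.
                batches.append(pending)
                pending = []
            batches.append([event])
        else:
            pending.append(event)
    if pending:
        batches.append(pending)
    return batches


def is_paused(session: dict) -> bool:
    """Assumption: an object-valued status means that the agent is paused."""
    return isinstance(session["status"], dict)


def list_with_retry(
    send: Callable[[], tuple[int, dict, Any]],
    max_attempts: int = 5,
    sleep: Callable[[float], None] = time.sleep,
) -> tuple[int, Any]:
    """Call send(), which returns (status, headers, body), and retry on 529."""
    for attempt in range(1, max_attempts + 1):
        status, headers, body = send()
        if status != 529 or attempt == max_attempts:
            return status, body
        # The header is in milliseconds. The 1000 ms fallback is an assumption.
        sleep(float(headers.get("retry-after-ms", 1000)) / 1000)
    raise ValueError("max_attempts must be at least 1")


def changed_forwarded_keys(
    current: dict, desired: dict, forwarded: set[str]
) -> list[str]:
    """Return forwarded keys that desired would add, change, or remove.

    desired is the full metadata that you want after the update.
    """
    return sorted(key for key in forwarded if current.get(key) != desired.get(key))
```

Send one request for each batch that `split_events` returns, and skip any metadata update for which `changed_forwarded_keys` returns keys. If your client already retries `529` errors, you might not need `list_with_retry`.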

### Session budgets

[Session budgets](https://platform.claude.com/docs/en/managed-agents/budgets) use your server’s prices, which default to Anthropic’s list prices as of your server’s release. To count running time against a budget, or to use a budget with your own model ID, [set your own prices](https://platform.claude.com/docs/en/managed-agents/self-hosted/configuration-reference#prices).
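
To see how the prices you set could affect spend, consider this rough estimate. It assumes per-million-token prices and an optional hourly rate. The price structure, the numbers, the `my-model` ID, and `estimate_cost` are all hypothetical, and the server’s own calculation might differ.

```python
from decimal import Decimal

# Hypothetical prices: per million tokens and per hour of running time.
PRICES = {
    "my-model": {
        "input": Decimal("2.00"),
        "output": Decimal("10.00"),
        "hour": Decimal("0.50"),
    },
}


def estimate_cost(
    model: str, input_tokens: int, output_tokens: int, hours: Decimal = Decimal(0)
) -> Decimal:
    """Hypothetical helper: estimate what a session counts against its budget."""
    if model not in PRICES:
        raise KeyError(f"no price set for {model}")
    price = PRICES[model]
    tokens = (input_tokens * price["input"] + output_tokens * price["output"]) / 1_000_000
    # Without an hourly price, running time adds nothing to the estimate.
    return tokens + hours * price.get("hour", Decimal(0))


# 1.00 for input + 1.00 for output + 1.00 for two hours of running time.
print(f"{estimate_cost('my-model', 500_000, 100_000, Decimal(2)):.2f}")  # 3.00
```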

### Messages and tool results

Images, documents, and long tool results work differently in these ways:

* **Images and documents sent by URL might not load:** A `url` source in a user message loads only if your server calls the Claude API with no model gateway. Otherwise, the model gets only the URL. Use a `base64` source or, for a document, a `text` source instead.
* **Your server’s web and MCP settings don’t cover images and documents sent by URL:** The Claude API can load them from any site, even with web tools off. Because a URL can carry data to the site that it names, check the URLs in messages from untrusted sources before you send them to a session. An organization admin can also [turn off images and PDFs by URL](https://platform.claude.com/docs/en/build-with-claude/vision#turn-off-images-and-pdfs-by-url) in the Claude Console, in the organization that your server’s Developer API key belongs to. The setting applies to every application in that organization.
* **Workers can’t return images or documents by URL:** Your server returns a `400` error for a worker’s tool result that has a `url` source.
* **Long text in a custom tool result is truncated without warning:** Return only what the agent needs.
* **Large documents and search results can end the session:** Keep them small enough to fit the model’s context window.
* **Large MCP tool results are refused:** If a result exceeds the [8 MiB limit](https://platform.claude.com/docs/en/managed-agents/self-hosted/mcp-servers#considerations), the model receives an error instead of the result.
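
This sketch shows one way to inline content, screen URLs from untrusted messages, and shorten tool output visibly. It assumes that content blocks carry a `source` object with `type`, `media_type`, `data`, and `url` fields, as in the Messages API. The function names, the example hosts, and the length limit are hypothetical.

```python
import base64
from urllib.parse import urlsplit


def image_block(data: bytes, media_type: str) -> dict:
    """Inline an image so that it doesn't depend on URL loading."""
    encoded = base64.b64encode(data).decode("ascii")
    # Assumption: the block shape matches the Messages API.
    return {
        "type": "image",
        "source": {"type": "base64", "media_type": media_type, "data": encoded},
    }


def text_document_block(text: str) -> dict:
    """Send a plain-text document with a text source."""
    return {
        "type": "document",
        "source": {"type": "text", "media_type": "text/plain", "data": text},
    }


def disallowed_urls(blocks: list[dict], allowed_hosts: set[str]) -> list[str]:
    """Return url sources that aren't HTTPS links to an allowed host."""
    rejected = []
    for block in blocks:
        source = block.get("source")
        if isinstance(source, dict) and source.get("type") == "url":
            parts = urlsplit(source["url"])
            # Match the exact host so that look-alike domains don't pass.
            if parts.scheme != "https" or parts.hostname not in allowed_hosts:
                rejected.append(source["url"])
    return rejected


def cap_text(text: str, limit: int) -> str:
    """Keep the first limit characters and tell the agent what was dropped."""
    if len(text) <= limit:
        return text
    return f"{text[:limit]}\n[truncated {len(text) - limit} characters]"
```

Shortening a tool result yourself lets the agent see that text is missing, which a silent cut doesn’t. List allowed hosts in lowercase, because `urlsplit` lowercases the host name.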

### Vault credentials

On the hosted service, [archiving a vault or credential](https://platform.claude.com/docs/en/managed-agents/vaults#other-operations) purges its secrets. On your server, a secret can remain in these cases:

* **You use a [secret manager](https://platform.claude.com/docs/en/managed-agents/self-hosted/agent-identity#secret-manager), and deletion there fails:** The request to archive or delete still succeeds. Search your server’s log for a failed removal that names the credential’s ID, and then delete that secret yourself.
* **Your secret manager keeps deleted secrets:** In AWS Secrets Manager and Azure Key Vault, you can recover a deleted secret until its recovery period ends.
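
To cover both cases, you could periodically compare the credentials you removed with what your secret manager still holds. This sketch assumes that you can map each stored secret to a credential ID and a state. The `leftover_secrets` function and the `active` and `recoverable` states are hypothetical labels, not values from any secret manager’s API.

```python
def leftover_secrets(
    removed_ids: set[str], stored: dict[str, str]
) -> tuple[list[str], list[str]]:
    """Hypothetical helper: find secrets that outlived their credentials.

    stored maps a credential ID to an assumed state: "active" or "recoverable".
    Returns (secrets to delete yourself, secrets still in a recovery period).
    """
    to_delete = sorted(i for i in removed_ids if stored.get(i) == "active")
    recoverable = sorted(i for i in removed_ids if stored.get(i) == "recoverable")
    return to_delete, recoverable


# Placeholder IDs: cred-3 is fully gone, and cred-4 is still in use.
print(leftover_secrets(
    {"cred-1", "cred-2", "cred-3"},
    {"cred-1": "active", "cred-2": "recoverable", "cred-4": "active"},
))
# (['cred-1'], ['cred-2'])
```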

### Agent features

Check the differences for each feature that your agents use:

* **Your workers sync memory stores:** Prepare the workers as you would for [memory stores in self-hosted sandboxes](https://platform.claude.com/docs/en/managed-agents/self-hosted-sandboxes-memory).
* **Some failed MCP connections aren’t retried:** You might need a new session to [get missing MCP tools back](https://platform.claude.com/docs/en/managed-agents/self-hosted/troubleshooting#mcp-tools-missing).
* **OAuth token refresh needs an allowed host:** [Allow the token endpoint’s host](https://platform.claude.com/docs/en/managed-agents/self-hosted/mcp-servers#oauth), or the agent loses access when its token expires.
* **Dynamic workflows run agents’ scripts inside your server:** This beta feature is on by default, so decide whether to [keep dynamic workflows on](https://platform.claude.com/docs/en/managed-agents/self-hosted/dynamic-workflows).
* **Scheduled deployments have extra limits:** Check [what a scheduled deployment can use](https://platform.claude.com/docs/en/managed-agents/self-hosted/scheduled-deployments#create) and when [runs are late or skipped](https://platform.claude.com/docs/en/managed-agents/self-hosted/scheduled-deployments#late-and-skipped-runs).
* **Agents call async tools directly:** On your server, an agent with [async tools](https://platform.claude.com/docs/en/managed-agents/async-tools) makes each call itself instead of writing a script. With a model gateway or Amazon Bedrock in AWS GovCloud, create sessions without async tools.
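
You can check two of these differences, OAuth token refresh and async tools, before you create a session. This is a sketch that assumes you know your credentials’ token endpoints and your server’s allowed hosts. The function names, provider labels, and URLs are hypothetical.

```python
from urllib.parse import urlsplit

# Hypothetical labels for the setups that need sessions without async tools.
NO_ASYNC_TOOLS = {"model_gateway", "bedrock_govcloud"}


def hosts_to_allow(token_endpoints: list[str], allowed_hosts: set[str]) -> list[str]:
    """Return token endpoint hosts that aren't allowed yet.

    Add each token endpoint's exact hostname to mcp.allowed_hostnames.
    """
    hosts = {urlsplit(url).hostname for url in token_endpoints}
    hosts.discard(None)  # Skip values that have no host.
    return sorted(hosts - allowed_hosts)


def use_async_tools(provider: str) -> bool:
    """Return False for the setups that need sessions without async tools."""
    return provider not in NO_ASYNC_TOOLS


print(hosts_to_allow(["https://auth.example.com/oauth/token"], {"mcp.example.com"}))
# ['auth.example.com']
```

A token endpoint can be on a different host from the MCP server, so allowing the MCP server’s host might not be enough.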

## Features that only your server has

| Optional feature | What you can do |
| ----- | ----- |
| [Choice of inference provider](https://platform.claude.com/docs/en/managed-agents/self-hosted/inference-provider) | Send model calls to the Claude API, a cloud provider, or your own model gateway. |
| [Single sign-on](https://platform.claude.com/docs/en/managed-agents/self-hosted/configure#single-sign-on) | Accept tokens from your OpenID Connect identity provider and assign roles by group. The server API key keeps working. |
| [Secret manager](https://platform.claude.com/docs/en/managed-agents/self-hosted/agent-identity#secret-manager) | Store the secrets of new vault credentials in your own secret manager instead of the database. |
| [Agent tokens](https://platform.claude.com/docs/en/managed-agents/self-hosted/agent-identity#agent-identity) | Send a short-lived, signed token with an agent’s MCP calls so that the receiver can verify which agent is calling. |

## Next steps

<CardGroup cols={2}>
  <Card title="Call the API on a self-hosted server" icon="code-brackets" href="https://platform.claude.com/docs/en/managed-agents/self-hosted/call-the-api">
    Point your client at your server and start a session.
  </Card>
</CardGroup>