---
title: Keep a pause through a database restore
url: https://platform.claude.com/docs/en/managed-agents/self-hosted/keep-a-pause-through-a-database-restore
description: Learn how to keep agents paused when you restore the database of a self-hosted Claude Managed Agents server.
---

<Note>
  To request access to self-hosted Claude Managed Agents, contact your Anthropic account team. If you belong to a Claude Console organization that already has access, [sign in to the Claude Console](https://platform.claude.com) and switch to that organization. Then reload this page.
</Note>

A restore undoes each pause, forced stop, archive, and delete that came after the backup. Keep sandboxes from starting until you repeat those actions.

## Before you begin

You need an administrator’s credential and a terminal, set up as for [pausing an agent](https://platform.claude.com/docs/en/managed-agents/self-hosted/pause-an-agent#before-you-begin).

## Keep the pause

These steps restore your backup and pause the agents again before any sandbox starts:

<Steps>
  <Step title="Stop what starts work, and list the paused agents">
    If a tool such as Argo CD manages your deployment, turn off its automated sync. Otherwise, the tool can undo your changes and restart what you stop. Leave the sync off until everything runs again and the tool’s source matches what you deployed.
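
    As a minimal sketch, assuming that you use Argo CD and are signed in to its CLI, this function turns off automated sync for one application. The function name is hypothetical, and you supply the application name.

    ```shell
    # Hypothetical helper. Assumption: the argocd CLI is installed and signed in.
    # $1 is the name of your Argo CD application.
    turn_off_auto_sync() {
      # With the "none" policy, the application syncs only when someone starts a sync.
      argocd app set "$1" --sync-policy none
    }
    ```

    If a parent application or an ApplicationSet manages the application, it can put the policy back, so check there too.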

    Before the restore, stop your own workers, the applications that call the server, and the component that starts sandboxes. On Docker Compose, stop the `sandbox` service. On Kubernetes, scale each `cma-dispatcher` Deployment to 0. Pods that already exist keep running, so [stop each sandbox](https://platform.claude.com/docs/en/managed-agents/self-hosted/stop-a-sandbox) that you suspect.
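
    The following sketch shows one way to stop what starts sandboxes on each platform. The function names are hypothetical, and the Kubernetes function assumes that each dispatcher Deployment has `cma-dispatcher` in its name.

    ```shell
    # Docker Compose (hypothetical helper): run from the stack's Compose directory.
    stop_compose_sandboxes() {
      docker compose stop sandbox
    }

    # Kubernetes (hypothetical helper): $1 is a namespace that holds dispatchers.
    # Assumption: each dispatcher Deployment has "cma-dispatcher" in its name.
    stop_dispatchers() {
      kubectl get deployments --namespace "$1" --output name |
        grep 'cma-dispatcher' |
        while read -r deployment; do
          kubectl scale "$deployment" --namespace "$1" --replicas=0
        done
    }
    ```

    If your dispatchers are in more than one namespace, run `stop_dispatchers` once for each namespace.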

    Last, read every page of [`GET /v1/agents?include_archived=true`](https://platform.claude.com/docs/en/api/beta/agents/list) on your server as an administrator, and note each agent whose `status.type` is `pausing` or `paused`. If no server is running, first start the new release’s servers as in step 4. If they can’t start, wait until step 5 to read the list.
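
    This sketch reads every page and prints the ID of each matching agent. The function name is hypothetical. `ANTHROPIC_BASE_URL` and `ANTHROPIC_API_KEY` are set as for pausing an agent.

    ```shell
    # ANTHROPIC_BASE_URL is your server's base URL, and
    # ANTHROPIC_API_KEY holds an administrator's credential.
    # Needs curl and jq.
    list_paused_agents() (
      page=''
      while :; do
        url="$ANTHROPIC_BASE_URL/v1/agents?include_archived=true${page:+&page=$page}"
        body=$(curl --fail --silent --show-error \
          --header "x-api-key: $ANTHROPIC_API_KEY" \
          --header "anthropic-version: 2026-10-21" \
          --header "anthropic-beta: managed-agents-2026-04-01" \
          "$url") || exit 1

        # Print the agents on this page that are pausing or paused.
        printf '%s\n' "$body" |
          jq -r '.data[] | select(.status.type == "pausing" or .status.type == "paused") | .id' || exit 1

        # Stop when the response has no cursor for another page.
        page=$(printf '%s\n' "$body" | jq -r '.next_page // empty | @uri') || exit 1
        [ -n "$page" ] || break
      done
    )
    ```

    For example, `list_paused_agents > noted-agents.txt` saves the IDs for step 5. If the function exits with an error, treat the file as incomplete.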
  </Step>

  <Step title="Revoke credentials that can’t wait">
    If an agent must not use a vault credential even for a few minutes, revoke the credential at the service that issued it. [Unfinished turns](https://platform.claude.com/docs/en/managed-agents/self-hosted/pause-an-agent#end-unfinished-turns), including their model and MCP calls, can restart as soon as the servers start.
  </Step>

  <Step title="Restore the backup">
    Follow [Restore a database backup](https://platform.claude.com/docs/en/managed-agents/self-hosted/restore-a-backup), but stop before its “Start the old server” step. On Kubernetes, read the list of agents again just before you stop the servers.
  </Step>

  <Step title="Start only the servers">
    If you’ve rotated the encryption key since the backup, [give your server both keys](https://platform.claude.com/docs/en/managed-agents/self-hosted/troubleshooting#encryption-key). Then, start only the servers:

    * **Docker Compose:** If you replaced the server API key, first set `CMA_SERVER__API_KEY` to the new key in the `.env` file of the release that you’re starting. Otherwise, the old key works again.

      Then, start the `cma-server` service, not the whole stack. Compose passes `ANTHROPIC_API_KEY`, `ANTHROPIC_AUTH_TOKEN`, and `ANTHROPIC_BASE_URL` to that service, so use a terminal where they aren’t set. If you exported `COMPOSE_FILE` for the stack, export it there too. If you use `docker-compose.scale.yml`, start its load balancer, `lb`, too.

    * **Kubernetes:** Don’t upgrade the sandbox chart until step 8, because that upgrade starts sandboxes.

      If you use autoscaling, the usual `helm upgrade` doesn’t start stopped servers. To start them, follow the two steps in [Autoscaled servers](https://platform.claude.com/docs/en/managed-agents/self-hosted/upgrade/special-cases#autoscaling).

      Run `helm upgrade` on the server chart. If [`helm upgrade` fails although the servers are ready](https://platform.claude.com/docs/en/managed-agents/self-hosted/troubleshooting#if-the-key-check-fails), fix that before you continue.
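
    A minimal sketch of both cases follows. The function names are hypothetical, the `--build -d` flags are borrowed from step 8 as an assumption, and you supply the release, chart, namespace, and values file.

    ```shell
    # Docker Compose (hypothetical helper): run from the Compose directory of the
    # release that you're starting. Pass "lb" if you use docker-compose.scale.yml.
    start_compose_servers() {
      # Clear these in the current terminal so that Compose can't pass them on.
      unset ANTHROPIC_API_KEY ANTHROPIC_AUTH_TOKEN ANTHROPIC_BASE_URL
      # Assumption: the flags from step 8 also suit this service.
      docker compose up --build -d cma-server "$@"
    }

    # Kubernetes (hypothetical helper): $1 release, $2 server chart,
    # $3 namespace, $4 values file.
    upgrade_server_chart() {
      helm upgrade "$1" "$2" --namespace "$3" --values "$4"
    }
    ```

    `docker compose up` also starts the services that a named service depends on, so run `docker compose ps` afterward to confirm that `sandbox` isn’t running.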
  </Step>

  <Step title="Pause agents again">
    As an administrator, [pause agents again](https://platform.claude.com/docs/en/managed-agents/self-hosted/pause-an-agent#pause-the-agent).

    * **You read the list in step 1:** Pause each agent that you noted.
    * **You couldn’t read it:** Read it now, and note each agent whose `status.type` is `pausing` or `paused`. The list lacks the pauses that came after the backup, so pause every agent, including archived agents. Later, [unpause an agent](https://platform.claude.com/docs/en/managed-agents/self-hosted/pause-an-agent#unpause-the-agent) that you didn’t note only if you’re sure that it wasn’t paused before the restore.
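
    Both cases can be sketched with files that hold one agent ID per line. All function names are hypothetical, and `pause_agent` is a placeholder that you replace with the request from the pause page.

    ```shell
    # Placeholder: replace the body with the pause request for the agent in $1.
    pause_agent() {
      echo "pause_agent isn't set up yet" >&2
      return 1
    }

    # Hypothetical helper: pause each ID in the file $1, keep going after a
    # failure, and exit with an error if any pause failed.
    pause_each() (
      failed=0
      while read -r id; do
        if ! pause_agent "$id" </dev/null; then
          echo "not paused: $id" >&2
          failed=1
        fi
      done <"$1"
      exit "$failed"
    )

    # Hypothetical helper: print the IDs in $1 (every agent) that are missing
    # from $2 (the agents that you noted).
    unnoted_agents() {
      awk 'FILENAME == ARGV[1] { noted[$0] = 1; next } !($0 in noted)' "$2" "$1"
    }
    ```

    Pass `pause_each` the noted IDs in the first case and every ID in the second. The output of `unnoted_agents` is only a list to review, because some of those agents might have been paused after the backup.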

    Then, in both cases, [repeat each forced stop](https://platform.claude.com/docs/en/managed-agents/self-hosted/stop-a-sandbox#stop-a-sandbox) and [redo your other later changes](https://platform.claude.com/docs/en/managed-agents/self-hosted/restore-a-backup#after-a-restore), such as revoking keys. Archive each session that ended after the backup, and delete each session that you had deleted.

    A `running` session refuses both the archive and the delete, and an `idle` session with a queued message can refuse the archive. If a session refuses, pause its agent, and try again when the agent is `paused`. If you interrupt the session instead, the agent can answer a queued message again. If you read the list in step 1 and didn’t note or archive that agent, [unpause the agent](https://platform.claude.com/docs/en/managed-agents/self-hosted/pause-an-agent#unpause-the-agent) after the last archive and delete.
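
    To wait for the `paused` state before you retry, you can poll the agent as in this sketch. The function names are hypothetical, and the polling limits are arbitrary. `ANTHROPIC_BASE_URL` and `ANTHROPIC_API_KEY` are set as for pausing an agent.

    ```shell
    # ANTHROPIC_BASE_URL is your server's base URL, and
    # ANTHROPIC_API_KEY holds an administrator's credential.
    agent_status() {
      curl --fail --silent --show-error \
        --header "x-api-key: $ANTHROPIC_API_KEY" \
        --header "anthropic-version: 2026-10-21" \
        --header "anthropic-beta: managed-agents-2026-04-01" \
        "$ANTHROPIC_BASE_URL/v1/agents/$1" | jq -r '.status.type'
    }

    # Hypothetical helper: check the agent in $1 up to 30 times, 10 seconds
    # apart (arbitrary limits), and succeed once it is paused.
    wait_until_paused() (
      tries=0
      while [ "$tries" -lt 30 ]; do
        if [ "$(agent_status "$1")" = paused ]; then
          exit 0
        fi
        tries=$((tries + 1))
        sleep 10
      done
      echo "agent $1 is still not paused" >&2
      exit 1
    )
    ```

    The function doesn’t accept `pausing`, because the retry needs the agent to be `paused`.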

    Keep your workers stopped until step 8 and your applications stopped until step 9.
  </Step>

  <Step title="Copy files">
    [Copy the `/workspace` files](https://platform.claude.com/docs/en/managed-agents/self-hosted/pause-an-agent#files-in-workspace) of the sessions that you just archived and of sessions that are newer than the backup. These sessions lose the files after sandboxes start.
  </Step>

  <Step title="Protect the volumes">
    Note your usual value of `CMA_SANDBOX_WORKSPACE_KEEP` in `.env` or of `dispatcher.retentionDays` in each sandbox values file, if you set one. These cases change what you note:

    * If you’re rolling back, the old release’s files can lack the setting or hold an older value. Read the value in the newer release’s `.env` instead, or run `helm get values <release> --namespace <namespace>` for each release of the sandbox chart.
    * If you read a temporary `0`, such as one for a pause, a rollback, or a restore, note the value from before that.
    * If you can’t find the value, note `0`, unless you’re sure that nobody set one.
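
    This sketch reads the value on each platform. The function names are hypothetical, and it assumes that `.env` holds plain `NAME=value` lines and that `jq` is installed.

    ```shell
    # Docker Compose (hypothetical helper): print the value from the .env file in $1.
    # Assumption: the file uses plain NAME=value lines. The last match is printed.
    read_env_keep() {
      sed -n 's/^CMA_SANDBOX_WORKSPACE_KEEP=//p' "$1" | tail -n 1
    }

    # Kubernetes (hypothetical helper): $1 is a sandbox chart release, and $2 is
    # its namespace. Without --all, Helm prints only user-supplied values.
    read_helm_keep() {
      helm get values "$1" --namespace "$2" --output json |
        jq -r '.dispatcher.retentionDays // empty'
    }
    ```

    Empty output means only that the function found no value in that place. Neither function can tell a temporary `0` from your usual value.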

    Then, set the value to `0` in the files of the release that you’re starting, and add the line if they lack it. Otherwise, idle sessions can lose `/workspace` when sandboxes start.

    If you export `CMA_SANDBOX_WORKSPACE_KEEP` in a terminal, the exported value overrides `.env`. Note that value instead, and unset the variable in the terminal of step 4.
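
    On Docker Compose, these changes can be sketched as one function that you run in the terminal of step 4, after you note the value in `.env`. The function name is hypothetical, and it assumes that `.env` holds plain `NAME=value` lines.

    ```shell
    # Hypothetical helper: $1 is the .env file of the release that you're starting.
    # Assumption: the file uses plain NAME=value lines.
    protect_workspaces() {
      # A value in the terminal overrides .env, so print it and then clear it.
      if [ -n "${CMA_SANDBOX_WORKSPACE_KEEP+set}" ]; then
        echo "value to note: $CMA_SANDBOX_WORKSPACE_KEEP"
        unset CMA_SANDBOX_WORKSPACE_KEEP
      fi

      # Drop any existing line, append the 0, and write the file back.
      (
        updated=$(awk '!/^CMA_SANDBOX_WORKSPACE_KEEP=/ { print }
          END { print "CMA_SANDBOX_WORKSPACE_KEEP=0" }' "$1") || exit 1
        printf '%s\n' "$updated" >"$1"
      )
    }
    ```

    On Kubernetes, the matching edit is `retentionDays: 0` under `dispatcher:` in each sandbox values file.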
  </Step>

  <Step title="Start workers and sandboxes">
    Start your workers again. Then, start sandboxes in a way that applies the `0` from step 7:

    * **Docker Compose:** Run `docker compose up --build -d` from the terminal of step 4. `docker compose start` keeps the old value.
    * **Kubernetes:** Run `helm upgrade` on each release of the sandbox chart, which starts its dispatcher. If the command stops on a conflict over `.spec.replicas` alone, run it again with `--force-conflicts`. Don’t scale the dispatcher up first, and don’t use `helm rollback`, which can raise the value again.
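
    The following sketch covers both platforms. The function names and the check of `.env` are additions for illustration, and you supply the release, chart, namespace, and values file.

    ```shell
    # Docker Compose (hypothetical helper): run from the terminal of step 4.
    # It refuses to start unless .env holds the 0 and the terminal doesn't override it.
    start_compose_stack() {
      if [ -n "${CMA_SANDBOX_WORKSPACE_KEEP+set}" ] ||
        ! grep -qx 'CMA_SANDBOX_WORKSPACE_KEEP=0' .env; then
        echo "finish step 7 first" >&2
        return 1
      fi
      docker compose up --build -d
    }

    # Kubernetes (hypothetical helper): $1 release, $2 sandbox chart,
    # $3 namespace, $4 values file. Any further arguments go to Helm unchanged.
    upgrade_sandbox_chart() (
      release=$1 chart=$2 namespace=$3 values=$4
      shift 4
      helm upgrade "$release" "$chart" --namespace "$namespace" --values "$values" "$@"
    )
    ```

    The sketch doesn’t retry on its own. Read the error first, and add `--force-conflicts` as a fifth argument only if `.spec.replicas` is the only conflict.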
  </Step>

  <Step title="Finish the restore">
    Start a session with an agent that isn’t paused. If the session can run a command, start your applications again. Ask the creators of any scheduled deployments that you paused to unpause those that they still want. If you use the Files API, list the files whose contents are gone. To list them, run `cma-server files audit` as the [documentation in the new archive](https://platform.claude.com/docs/en/managed-agents/self-hosted#where-to-start) shows.

    The database whose name ends in `_upgraded` still holds what clients wrote after the backup. Drop it once you no longer need that data.
  </Step>

  <Step title="Set the value back later">
    Set the value from step 7 back only after [your usual limit](https://platform.claude.com/docs/en/managed-agents/self-hosted/pause-an-agent#files-in-workspace) has passed since the restore. On [some older releases](https://platform.claude.com/docs/en/managed-agents/self-hosted/roll-back#turn-idle-cleanup-back-on), also wait until you upgrade again. After you set the value back, sessions that have been idle for longer than the limit lose `/workspace`, so first [reset the idle time](https://platform.claude.com/docs/en/managed-agents/self-hosted/pause-an-agent#files-in-workspace) of those that you unpaused.
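
    To check the wait, you can compare the current time with the time of the restore, as in this sketch. The function name is hypothetical, and it assumes that you recorded the output of `date +%s` at the restore and can state your limit in whole days.

    ```shell
    # Hypothetical helper: succeed if the limit has passed since the restore.
    # Assumptions: $1 is the restore time in seconds since the epoch, and
    # $2 is your usual limit in whole days.
    limit_has_passed() (
      elapsed=$(($(date +%s) - $1))
      [ "$elapsed" -ge $(($2 * 86400)) ]
    )
    ```

    The function checks only the elapsed time. It doesn’t cover the extra wait on older releases.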

    Then, in the files of the release that runs at that time, set each value that you noted in step 7. Where you noted none, remove the setting from `.env`, so that the default applies. On Kubernetes, `0` is the default, so leave it.
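
    For `.env`, a minimal sketch handles both cases. The function name is hypothetical, and it assumes that the file holds plain `NAME=value` lines.

    ```shell
    # Hypothetical helper: $1 is the .env file, and $2 is the value that you noted.
    # Omit $2 to remove the setting so that the default applies.
    # Assumption: the file uses plain NAME=value lines.
    set_keep_value_back() (
      updated=$(awk -v value="${2-}" '!/^CMA_SANDBOX_WORKSPACE_KEEP=/ { print }
        END { if (value != "") print "CMA_SANDBOX_WORKSPACE_KEEP=" value }' "$1") || exit 1
      printf '%s\n' "$updated" >"$1"
    )
    ```

    A noted `0` counts as a value, so the function writes it back instead of removing the line.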

    Apply the change:

    * **Docker Compose:** Applying the value stops the sandboxes that are running. Work in that release’s Compose directory, in a terminal where `ANTHROPIC_API_KEY`, `ANTHROPIC_AUTH_TOKEN`, `ANTHROPIC_BASE_URL`, and `CMA_SANDBOX_WORKSPACE_KEEP` aren’t set. If you exported `COMPOSE_FILE` for the stack, export it there too. Then, run `docker compose up --build -d`.
    * **Kubernetes:** From the top directory of that release’s archive, run `helm upgrade` for the sandbox chart with that release’s values files, as in step 8.
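
    The Docker Compose case can be sketched as follows. The function name is hypothetical, you supply the directory, and it assumes that you’ve already exported `COMPOSE_FILE` if the stack uses it.

    ```shell
    # Hypothetical helper: $1 is the Compose directory of the running release.
    # Assumption: COMPOSE_FILE is already exported if the stack uses it.
    # The body runs in a subshell, so your terminal keeps its directory and variables.
    apply_compose_change() (
      cd "$1" || exit 1
      unset ANTHROPIC_API_KEY ANTHROPIC_AUTH_TOKEN ANTHROPIC_BASE_URL CMA_SANDBOX_WORKSPACE_KEEP
      # This stops the sandboxes that are running.
      docker compose up --build -d
    )
    ```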
  </Step>
</Steps>