---
title: Run sandboxes under runc
url: https://platform.claude.com/docs/en/managed-agents/self-hosted/kubernetes/runc
description: Set up sandboxes as ordinary containers on Kubernetes nodes that can't run gVisor or Kata.
---

<Note>
  To request access to self-hosted Claude Managed Agents, contact your Anthropic account team. If you belong to a Claude Console organization that already has access, [sign in to the Claude Console](https://platform.claude.com) and switch to that organization. Then reload this page.
</Note>

On Kubernetes, self-hosted Claude Managed Agents uses a sandboxed runtime, gVisor or Kata, to separate agents’ commands from the node’s kernel. Anthropic recommends that you use one. If your nodes can run neither, you can run sandboxes under `runc`, the standard container runtime.

## Before you begin

<Warning>
  Under `runc`, agents’ commands share the node’s kernel. A flaw in that kernel can give an agent control of the node and every pod on it.
</Warning>
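
One way to see this sharing on a running sandbox is to compare the kernel version inside the pod with the version its node reports. This is a minimal sketch. The function name `compare_kernels` is hypothetical, and it assumes that the pod is in the `cma` namespace and that its image includes `uname`.

```bash
# Hypothetical helper: compare the kernel a pod sees with the kernel of its node.
# Assumes the pod is in the cma namespace and its image includes uname.
compare_kernels() {
  pod="$1"

  # Find the node that runs the pod, then the kernel version that node reports.
  node=$(kubectl -n cma get pod "$pod" -o jsonpath='{.spec.nodeName}') || return 1
  node_kernel=$(kubectl get node "$node" \
    -o jsonpath='{.status.nodeInfo.kernelVersion}') || return 1

  # Ask the kernel that serves the processes in the pod for its version.
  pod_kernel=$(kubectl -n cma exec "$pod" -- uname -r) || return 1

  if [ "$pod_kernel" = "$node_kernel" ]; then
    echo "same kernel version: $node_kernel"
  else
    echo "different kernel versions: pod $pod_kernel, node $node_kernel"
  fi
}
```

Call it with a sandbox pod’s name. A match is what you would expect under `runc`, although matching version strings alone don’t prove that the kernel is shared.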

To run sandboxes under `runc`, you need the following:

* **A cluster outside Google Kubernetes Engine (GKE):** It must meet all the [requirements for other clusters](https://platform.claude.com/docs/en/managed-agents/self-hosted/kubernetes#other-clusters) except the sandboxed runtime.
* **Nodes for sandboxes alone:** Run no other workloads on them.
* **Your sandbox values file:** Its `platform` must be `eks`, `aks`, or `generic`. For a first install, follow [Install the stack](https://platform.claude.com/docs/en/managed-agents/self-hosted/kubernetes#install-the-stack) until you save `cma-values.yaml`. Stop before the last `helm install`.
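
You can check the last two requirements from a shell. In this sketch, the function names `check_platform` and `list_node_pods` are hypothetical, and it assumes that `platform` is a top-level key on its own line in the values file.

```bash
# Hypothetical helper: succeed only if the values file names a supported platform.
# Assumes platform is a top-level key on its own line.
check_platform() {
  platform=$(awk '/^platform:/ { print $2 }' "$1" | tr -d "\"'")
  case "$platform" in
    eks | aks | generic)
      echo "ok: $platform"
      ;;
    *)
      echo "unsupported platform: ${platform:-unset}" >&2
      return 1
      ;;
  esac
}

# Hypothetical helper: list the pods on one node, across all namespaces.
list_node_pods() {
  kubectl get pods --all-namespaces --field-selector "spec.nodeName=$1"
}
```

Run `check_platform cma-values.yaml`, and then run `list_node_pods` with the name of each node that you plan to reserve. System DaemonSet pods, such as those of the network plugin, typically appear in the list. Look for pods from your own workloads.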

## Set up `runc`

A Kubernetes RuntimeClass selects both the runtime and the nodes for sandbox pods. To create one for `runc` and use it, follow these steps:

<Steps>
  <Step title="Reserve the sandbox nodes">
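    Give each sandbox node the label `cma.anthropic.com/sandbox-node=true` and the taint `cma.anthropic.com/sandbox-node=true:NoSchedule`. The taint stops the scheduler from placing pods on the node unless they tolerate it. It doesn’t evict pods that already run there, so move those workloads off the node.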
  </Step>

  <Step title="Create the RuntimeClass">
    Save this definition as `runc.yaml` and run `kubectl apply -f runc.yaml`. Keep the `scheduling` block. Kubernetes merges its node selector and tolerations into each pod that uses the class, and without them sandboxes can run beside your other workloads.

    ```yaml
    apiVersion: node.k8s.io/v1
    kind: RuntimeClass
    metadata:
      name: runc
    handler: runc
    scheduling:
      nodeSelector:
        cma.anthropic.com/sandbox-node: "true"
      tolerations:
        - key: cma.anthropic.com/sandbox-node
          operator: Equal
          value: "true"
          effect: NoSchedule
    ```
  </Step>

  <Step title="Name the class in the sandbox values file">
    Add these values to `cma-values.yaml`. On Amazon EKS, `create: false` stops the chart from creating a class of its own.

    ```yaml
    runtimeClass:
      name: runc
      create: false
    ```
  </Step>

  <Step title="Install or update the sandbox chart">
    On an existing Amazon EKS install, this step removes the `gvisor` class, so wait until you’re finished with the sessions that use it. Run this command from the top directory of the archive for your server’s release. For a first install, replace `upgrade` with `install`.

    ```bash
    helm upgrade cma kubernetes/chart --namespace cma -f cma-values.yaml --wait
    ```
  </Step>
</Steps>
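
The first step, reserving the sandbox nodes, can be sketched with `kubectl label` and `kubectl taint`. The function name `reserve_sandbox_nodes` is hypothetical, and the sketch assumes that you already know the names of the nodes to reserve.

```bash
# Hypothetical helper: label and taint each node named on the command line.
# Assumes the caller passes the names of existing nodes.
reserve_sandbox_nodes() {
  key=cma.anthropic.com/sandbox-node
  for node in "$@"; do
    # The label is what the nodeSelector of the RuntimeClass matches.
    kubectl label nodes "$node" "$key=true" --overwrite || return 1
    # The taint blocks scheduling of pods that lack the matching toleration.
    kubectl taint nodes "$node" "$key=true:NoSchedule" --overwrite || return 1
  done
}
```

For example, `reserve_sandbox_nodes node-a node-b` reserves two nodes with those placeholder names. The `--overwrite` flag makes the function safe to run again. These commands change only the nodes that exist now, so if an autoscaler adds or replaces nodes, you likely want the same label and taint in the node group’s own configuration.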

## Check the result

[Run a session](https://platform.claude.com/docs/en/managed-agents/self-hosted/kubernetes#run-a-session) so that a sandbox starts. Then, list the RuntimeClass and the sandbox pods:

```bash
kubectl get runtimeclass runc
kubectl -n cma get pods -l anthropic.com/role=sandbox \
  -o custom-columns=NAME:.metadata.name,RUNTIME:.spec.runtimeClassName,NODE:.spec.nodeName
```

The first command shows `runc` as the handler. The second shows the session’s pod with `runc` under `RUNTIME` and one of your sandbox nodes under `NODE`.
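
With many pods, you might prefer a script to reading the table. This sketch applies the same two checks to every sandbox pod and fails if any pod misses one. The function name `check_sandbox_pods` is hypothetical, and it assumes that only your sandbox nodes carry the `cma.anthropic.com/sandbox-node=true` label.

```bash
# Hypothetical helper: fail if any sandbox pod uses another runtime or node.
# Assumes only the reserved nodes carry the sandbox-node label.
check_sandbox_pods() {
  # Space-separated names of the labeled nodes.
  nodes=$(kubectl get nodes -l cma.anthropic.com/sandbox-node=true \
    -o jsonpath='{.items[*].metadata.name}') || return 1

  kubectl -n cma get pods -l anthropic.com/role=sandbox --no-headers \
    -o custom-columns=NAME:.metadata.name,RUNTIME:.spec.runtimeClassName,NODE:.spec.nodeName |
    awk -v nodes="$nodes" '
      # Build a set of the allowed node names.
      BEGIN { n = split(nodes, list, " "); for (i = 1; i <= n; i++) allowed[list[i]] = 1 }
      # Print each pod with the wrong runtime or an unreserved node.
      $2 != "runc" || !($3 in allowed) { print "check: " $0; bad = 1 }
      # Fail on any mismatch, or when there are no pods to check.
      END { exit (bad || NR == 0) }'
}
```

An empty pod list counts as a failure, so the check can’t pass before a sandbox has started. A pod that is still waiting for a node is also reported.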

## Archive sessions after you move off `runc`

After you move to gVisor or Kata, sessions that started before the move still run under `runc`. To end them, first copy out any files that you need. Then archive the sessions, which [deletes their `/workspace` volumes](https://platform.claude.com/docs/en/managed-agents/self-hosted/kubernetes#free-a-sessions-volume).
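
One possible way to find those sandboxes and save their files is sketched here. The function names `list_runc_sandboxes` and `copy_workspace` are hypothetical. The sketch assumes that each session’s pod is running and that its image includes `tar`, which `kubectl cp` requires.

```bash
# Hypothetical helper: print the names of sandbox pods that still use runc.
list_runc_sandboxes() {
  kubectl -n cma get pods -l anthropic.com/role=sandbox --no-headers \
    -o custom-columns=NAME:.metadata.name,RUNTIME:.spec.runtimeClassName |
    awk '$2 == "runc" { print $1 }'
}

# Hypothetical helper: copy /workspace from a pod's worker container to a local path.
# Assumes the pod is running and its image includes tar.
copy_workspace() {
  kubectl -n cma cp -c worker "$1:/workspace" "$2"
}
```

For example, `for pod in $(list_runc_sandboxes); do copy_workspace "$pod" "./$pod"; done` saves each workspace under a directory named after its pod. The list covers only pods that exist when you run it, so it can miss any session that has no pod at that moment.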

## Next steps

<CardGroup cols={2}>
  <Card title="Deploy on Kubernetes" icon="cube" href="https://platform.claude.com/docs/en/managed-agents/self-hosted/kubernetes#put-tls-in-front-of-the-server">
    Put TLS in front of the server and limit what sandboxes can reach.
  </Card>
</CardGroup>