---
title: Sandbox files and time limit in self-hosted Claude Managed Agents
url: https://platform.claude.com/docs/en/managed-agents/self-hosted/sandbox-files
description: Move files in and out of a session, see how long they last, and prepare for the 1-hour limit on a sandbox.
---

<Note>
  To request access to self-hosted Claude Managed Agents, contact your Anthropic account team. If you belong to a Claude Console organization that already has access, [sign in to the Claude Console](https://platform.claude.com) and switch to that organization. Then reload this page.
</Note>

An agent keeps its files in its sandbox’s working directory. On Kubernetes and Docker Compose, that directory is `/workspace`.

## Moving data in and out

No API gives direct access to the working directory, so how you move files depends on what runs your sandboxes.

| Sandboxes | Files in | Files out |
| ----- | ----- | ----- |
| Kubernetes or Docker Compose | Attach [Git repositories](https://platform.claude.com/docs/en/managed-agents/self-hosted/git-repositories) to the session. | Have the agent upload the files or run `git push`. |
| A worker that you start | Put files in the working directory before you send the message. | Read them from that directory afterward. |
| A container that you start for each session | [Stage the session’s files](https://platform.claude.com/docs/en/managed-agents/self-hosted-sandboxes-per-session#stage-files-for-a-session) in a directory and mount it as the working directory. | Collect them after the container exits. |

On Kubernetes and Docker Compose, you can also [use the Files API](https://platform.claude.com/docs/en/managed-agents/self-hosted/files#what-works) to attach files to a session and download its outputs.
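
For a worker or container that you start yourself, moving data comes down to copying files before and after the work. The following is a minimal sketch. The `stage_inputs` and `collect_outputs` functions are hypothetical, and it assumes that you tell the agent to write its results to an `outputs` subdirectory.

```shell
# Hypothetical helper: copy everything in a source directory into the working directory.
# Usage: stage_inputs SOURCE_DIR WORK_DIR
stage_inputs() {
  # "$1"/. copies the directory's contents, including hidden files.
  mkdir -p "$2" && cp -R "$1"/. "$2"/
}

# Hypothetical helper: copy the agent's results out of the working directory.
# Assumption: the agent writes its results to WORK_DIR/outputs.
# Usage: collect_outputs WORK_DIR DEST_DIR
collect_outputs() {
  mkdir -p "$2" && cp -R "$1"/outputs/. "$2"/
}
```

Run `stage_inputs` before you send the message or start the container. Run `collect_outputs` after the turn ends or the container exits.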

## How long files last

On Kubernetes and Docker Compose, each session has its own `/workspace` volume. A sandbox stops when its session is idle, and the session’s next sandbox finds the same files in that volume.

<Tabs>
  <Tab title="Docker Compose">
    The stack removes a volume, with every file in it, in these cases:

    | Session | Volume removed |
    | ----- | ----- |
    | Archived | Within about 1 hour |
    | Deleted | Within about 2 hours |
    | Idle with no tool call waiting | 7 days after its last turn |
    | Ended by a failure, even if you archive it | 7 days after its last turn |

    A session that’s [waiting for your client or a worker](https://platform.claude.com/docs/en/managed-agents/self-hosted/call-the-api#send-a-message-and-read-the-reply) to answer a tool call keeps its volume for as long as it waits.

    A session that continues after its volume is removed gets new clones of its repositories and none of its other files.

    Two variables in `.env` control idle time:

    * **`CMA_SANDBOX_WORKSPACE_KEEP`:** Sets how long an idle session keeps its volume. Use days or hours, such as `30d` or `12h`.
    * **`CMA_SANDBOX_MAX_IDLE`:** Sets how long a sandbox keeps running after a turn ends. The default is 1 minute.
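
    For example, a `.env` entry like the following sketch would keep an idle session’s volume for 30 days. It assumes the usual `NAME=value` format, and the value is only an illustration.

    ```shell
    # Illustrative value: keep an idle session's volume for 30 days.
    CMA_SANDBOX_WORKSPACE_KEEP=30d

    # CMA_SANDBOX_MAX_IDLE is left unset here, so the 1-minute default applies.
    ```

    A longer value keeps more volumes on disk at once, so weigh it against the space on the Docker host.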
  </Tab>

  <Tab title="Kubernetes">
    A volume stays until its session ends or passes an idle limit that you set. To remove a volume or set that limit, follow [Free a session’s volume](https://platform.claude.com/docs/en/managed-agents/self-hosted/kubernetes#free-a-sessions-volume).
  </Tab>
</Tabs>

Deleting a session discards any [changes to memory stores](https://platform.claude.com/docs/en/managed-agents/self-hosted-sandboxes-memory#how-the-worker-handles-memory) that its sandbox hasn’t saved yet. [Archiving the session first](https://platform.claude.com/docs/en/managed-agents/self-hosted/troubleshooting#archive-before-deleting) gives the sandbox time to save them.

## Disk space on Docker Compose

Session volumes share the database’s disk and have no size limit, so they can fill that disk and stop the database. Monitor the disk and [free space when it runs low](https://platform.claude.com/docs/en/managed-agents/self-hosted/troubleshooting#low-disk-space). The `docker system df -v` command shows each volume’s size.
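
One way to watch the disk is a threshold check that you run on a schedule. This is a minimal sketch: the `disk_used_percent` and `check_disk` functions are hypothetical, and you choose the path and the threshold.

```shell
# Hypothetical helper: print the percentage of space used on the filesystem that holds a path.
disk_used_percent() {
  # In POSIX output (-P), the fifth field of the second line is the capacity, such as "42%".
  # Assumption: the filesystem name has no spaces.
  df -P "$1" | awk 'NR == 2 { sub(/%/, "", $5); print $5 }'
}

# Hypothetical helper: return 1 if usage is at or above the limit, or 2 if it can't be read.
# Usage: check_disk PATH LIMIT_PERCENT
check_disk() {
  used=$(disk_used_percent "$1")
  [ -n "$used" ] || return 2
  if [ "$used" -ge "$2" ]; then
    echo "Low disk space: ${used}% used on $1" >&2
    return 1
  fi
}
```

Assuming the volumes are stored under Docker’s data directory, `check_disk "$(docker info --format '{{.DockerRootDir}}')" 80 || docker system df -v` lists the volume sizes when the check fails. The 80% threshold is only an example.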

<Warning>
  Never run `docker volume prune --all` on the Docker host. It deletes the files of live sessions that are between turns.
</Warning>

## The 1-hour limit

On Kubernetes and Docker Compose, a sandbox stops after about 1 hour, even in the middle of a turn. No setting changes this limit. The turn continues in a new sandbox, and your client gets no event when the switch happens.

The new sandbox usually starts within about 2 minutes on Docker Compose and 6 minutes on Kubernetes. Only some of the agent’s work carries over:

| Work | In the new sandbox |
| ----- | ----- |
| Files in `/workspace` | Kept, including any that the interrupted tool call left behind |
| Files in `/tmp` | Lost |
| Unsaved changes to memory stores | Lost |
| Background commands | Not restarted |
| The interrupted tool call | Runs again from the start, or returns an error if your client approved it |
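
Because `/workspace` keeps whatever the interrupted call wrote, a repeated call can find a half-written file. The following sketch shows one way around that: write to a temporary name, rename the file on success, and skip the command if the finished file exists. The `produce_once` function and the `.partial` suffix are hypothetical.

```shell
# Hypothetical helper: save a command's output to a file, unless an earlier run already finished.
# Usage: produce_once OUTPUT_FILE COMMAND [ARG...]
produce_once() {
  out=$1
  shift
  # The final name exists only after a successful run, so the command can be skipped.
  if [ -f "$out" ]; then
    return 0
  fi
  # The redirect overwrites any partial file that an interrupted run left.
  "$@" > "$out.partial" || return 1
  # A rename within one directory publishes the finished file in a single step.
  mv "$out.partial" "$out"
}
```

Point the output file at a path in `/workspace`, because files in `/tmp` are lost. The helper protects only the output file. If the sandbox stops before the rename, the command runs again, along with any other effects it has.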

In a long turn, have the agent upload or push its work as it goes. Because an interrupted tool call can run again from the start, avoid commands that cause harm if they run twice.
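
For work in a Git repository, a checkpoint step might look like the following sketch. The `checkpoint` function is hypothetical. It assumes that a branch is checked out, that Git has an author identity, and that the sandbox can push to a remote named `origin`.

```shell
# Hypothetical helper: commit any changes and push the current branch.
# Assumptions: a branch is checked out and the remote is named "origin".
# Usage: checkpoint REPO_DIR MESSAGE
checkpoint() {
  git -C "$1" add -A || return 1
  # With --quiet, diff exits nonzero when there are staged changes.
  if ! git -C "$1" diff --cached --quiet; then
    git -C "$1" commit -q -m "$2" || return 1
  fi
  # Push even without a new commit, in case an earlier run stopped before its push.
  git -C "$1" push -q origin HEAD
}
```

Running `checkpoint` a second time with no new changes creates no extra commit, so a repeated tool call does no harm.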