---
title: Set up Keycloak for workload authorization grants
url: https://platform.claude.com/docs/en/managed-agents/self-hosted/accept-workload-authorization-grants-keycloak
description: Set up a Keycloak realm as the authorization server for the grants that a self-hosted Claude Managed Agents deployment signs.
---

[Keycloak](https://www.keycloak.org) is an open-source identity and access management server that you can run as an authorization server. It can [accept workload authorization grants](https://platform.claude.com/docs/en/managed-agents/self-hosted/accept-workload-authorization-grants) from a [self-hosted Claude Managed Agents](https://platform.claude.com/docs/en/managed-agents/self-hosted) deployment, but it doesn’t check `typ`, `agent_id`, or `resource`. The steps on this page make up for those missing checks, so don’t skip any of them.

As a Keycloak administrator, set up the realm once, and then add its scopes and agents. Repeat the scope or agent steps for each new scope or agent. Keep every default that the steps on this page don’t change.

## Before you begin

Make sure that you have the following:

* Keycloak at an `https` URL with no redirect
* Clocks on Keycloak and the deployment’s servers that differ by less than 30 seconds
* The deployment’s issuer URL and key set file
* The MCP server’s exact URL and scope names
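
You can check the first two requirements with a short script. The following is a minimal sketch with hypothetical helper names. It assumes that you read a Unix timestamp on the Keycloak host and on each of the deployment’s servers at about the same moment.

```python
import http.client
from urllib.parse import urlsplit

MAX_SKEW_SECONDS = 30  # The clocks must differ by less than this.


def fetch_status(url: str) -> int:
    """Hypothetical helper: return the HTTP status. http.client doesn't follow redirects."""
    parts = urlsplit(url)
    connection = http.client.HTTPSConnection(parts.netloc, timeout=10)
    try:
        connection.request("GET", parts.path or "/")
        return connection.getresponse().status
    finally:
        connection.close()


def url_problems(url: str, status: int) -> list[str]:
    """Hypothetical helper: list the ways that a URL fails the requirement."""
    problems = []
    if urlsplit(url).scheme != "https":
        problems.append("URL is not https")
    if 300 <= status < 400:
        problems.append("URL redirects")
    return problems


def clocks_agree(keycloak_time: float, server_times: list[float]) -> bool:
    """Hypothetical helper: assumes that all timestamps were read at about the same moment."""
    return all(abs(keycloak_time - t) < MAX_SKEW_SECONDS for t in server_times)
```

Keycloak’s root path can redirect to the admin console, so a realm’s `.well-known/openid-configuration` URL is likely a better target for `fetch_status`.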

## Set up the realm

Do these steps once for each MCP server. Each additional MCP server or deployment needs its own realm.

<Warning>
  In a shared realm, one MCP server can get a token that another accepts.
</Warning>

<Steps>
  <Step title="Create the realm">
    In place of the `resource` check, create a realm that serves only one deployment’s agents and one MCP server with one tenant.
  </Step>

  <Step title="Add the identity provider">
    Add the deployment as a **JWT Authorization Grant** identity provider, with its issuer URL. Turn off **Use JWKS URL**, and paste the key set into **Validating public key**.
  </Step>

  <Step title="Add the deployment’s client">
    Add a client whose ID isn’t the deployment’s issuer URL, with **Client authentication** on and **JWT Authorization Grant** as its only flow. Allow the provider that you added, and change these tabs:

    * **Credentials:** Select **Signed JWT**.
    * **Keys:** Import the key set as a **JSON Web Key Set**.
    * **Client scopes:** Remove all but `basic`. The list’s second page has two more to remove, `roles` and `web-origins`. In the dedicated scope, turn off **Full scope allowed**.
    * **Advanced:** Add a **Custom audience mapping** from the provider to the realm’s issuer URL, such as `https://keycloak.example.com/realms/tickets`.
  </Step>

  <Step title="Require the platform claim">
    In place of the `typ` check, require the `platform` claim, which only grants carry. Add a client profile whose `jwt-claim-enforcer` executor limits the claim’s value to `managed_agents`. Apply the profile with a client policy whose `identity-provider-alias` condition lists the provider.
  </Step>

  <Step title="Add an introspection client, if you need one">
    If the MCP server introspects tokens, add a second client with **Client authentication** on and **Standard Token Exchange** off.
  </Step>

  <Step title="Brief the deployment’s operator">
    Follow step 7 of [Trust the deployment](https://platform.claude.com/docs/en/managed-agents/self-hosted/accept-workload-authorization-grants#trust-the-deployment). Have the operator list only this MCP server’s full URL for the realm, with no other server under its path.
  </Step>

  <Step title="Have the owner set up the MCP server">
    Have the MCP server’s owner follow [Set up the MCP server](https://platform.claude.com/docs/en/managed-agents/self-hosted/accept-workload-authorization-grants#set-up-the-mcp-server). An agent that lacks a role still gets a token, and only the MCP server’s audience and scope checks stop it.
  </Step>
</Steps>
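
Because Keycloak still issues a token to an agent that lacks a role, the MCP server’s audience and scope checks matter. The following minimal sketch shows only those two checks. It assumes that the server has already verified the token’s signature, issuer, and expiry, or has introspected it. The function name, URL, and scope names are hypothetical.

```python
MCP_URL = "https://mcp.example.com/tickets"  # Hypothetical MCP server URL.


def accepts(claims: dict, mcp_url: str, required_scope: str) -> bool:
    """Hypothetical check. Assumes that the claims come from a verified token."""
    audience = claims.get("aud", [])
    if isinstance(audience, str):  # A JWT's aud can be one string or a list.
        audience = [audience]
    scopes = claims.get("scope", "").split()  # Scopes are space-separated.
    # Compare whole values so that a prefix of the URL or scope never matches.
    return mcp_url in audience and required_scope in scopes


# Hypothetical claims for an agent that has only the role for tickets.read.
claims = {"aud": [MCP_URL], "scope": "tickets.read"}
print(accepts(claims, MCP_URL, "tickets.read"))   # True
print(accepts(claims, MCP_URL, "tickets.write"))  # False
```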

## Add a scope

Do these steps for each of the MCP server’s scopes, and again for each new scope.

<Steps>
  <Step title="Add a role">
    Add a realm role that holds no other role. Keep it out of the default roles and out of every group.
  </Step>

  <Step title="Add a client scope">
    Add a client scope with the scope’s name, and change these tabs:

    * **Settings:** Turn on **Include in token scope**.
    * **Mappers:** Add an **Audience** mapper with the MCP server’s URL in **Included Custom Audience**. If you have an introspection client, add a second **Audience** mapper with that client in **Included Client Audience**.
    * **Scope:** Assign the role. A scope with no role goes to every agent.
  </Step>

  <Step title="Add the scope to the deployment’s client">
    Add the client scope to the deployment’s client as optional.
  </Step>

  <Step title="Give a new scope to its agents">
    Skip this step during the first setup. For each scope that you add later, assign its role to the existing users of the agents that need the scope. Then, run the [role removal test](https://platform.claude.com/docs/en/managed-agents/self-hosted/accept-workload-authorization-grants-keycloak#check-the-result).
  </Step>
</Steps>
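
If you script these steps, the **Settings** and **Mappers** tabs can be expressed as a client scope’s JSON representation. The following is a sketch that assumes Keycloak’s usual field and mapper names, so compare it with a scope exported from your version. The function names, mapper names, URL, and scope name are hypothetical.

```python
import json
from typing import Optional


def audience_mapper(name: str, key: str, value: str) -> dict:
    """Hypothetical helper. Assumes Keycloak's oidc-audience-mapper config keys."""
    return {
        "name": name,
        "protocol": "openid-connect",
        "protocolMapper": "oidc-audience-mapper",
        "config": {
            key: value,
            "access.token.claim": "true",
            "introspection.token.claim": "true",
        },
    }


def client_scope(scope: str, mcp_url: str, introspector: Optional[str] = None) -> dict:
    """Hypothetical helper: build the Settings and Mappers tabs for one scope."""
    # Included Custom Audience holds the MCP server's URL.
    mappers = [audience_mapper("mcp-audience", "included.custom.audience", mcp_url)]
    if introspector:
        # Included Client Audience holds the introspection client's ID.
        mappers.append(
            audience_mapper("introspector-audience", "included.client.audience", introspector)
        )
    return {
        "name": scope,
        "protocol": "openid-connect",
        "attributes": {"include.in.token.scope": "true"},  # Include in token scope.
        "protocolMappers": mappers,
    }


# Hypothetical scope name and MCP server URL.
print(json.dumps(client_scope("tickets.read", "https://mcp.example.com/tickets"), indent=2))
```

This representation doesn’t assign the role, so still do that on the **Scope** tab before you add the scope to the deployment’s client.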

## Add an agent

In place of the `agent_id` check, give each agent and subagent its own user. Do these steps for each existing agent and subagent, with the ID and scopes that the operator gives you. After the operator has [set up their server](https://platform.claude.com/docs/en/managed-agents/self-hosted/workload-authorization-grants#set-up-your-server), repeat the steps for each new one. Until then, the deployment can refuse to save an agent that names the MCP server.

<Steps>
  <Step title="Add a user">
    Add a user with no group.
  </Step>

  <Step title="Assign its roles">
    On the **Role mapping** tab, assign only the roles of that agent’s scopes. The `default-roles-` role that Keycloak adds can stay.
  </Step>

  <Step title="Link the user to the agent">
    On the **Identity provider links** tab, link the provider, with the agent ID as **Username** and the grant’s `sub` as **User ID**. The `sub` is the deployment’s issuer URL with `wimse` in place of `https`, then `/issuers/default/agent/` and the agent ID. If the operator gives you a tenant ID for the agent, use it in place of `default`.
  </Step>
</Steps>
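
The **User ID** must match the grant’s `sub`, so it can help to build it with code. The following minimal sketch applies the rule from the last step. It assumes an issuer URL with no trailing slash, and the function name, issuer URL, agent ID, and tenant ID are hypothetical.

```python
def grant_sub(issuer_url: str, agent_id: str, tenant_id: str = "default") -> str:
    """Hypothetical helper. Assumes that issuer_url has no trailing slash."""
    if not issuer_url.startswith("https://"):
        raise ValueError("The issuer URL must start with https://")
    # Swap only the scheme, and keep the rest of the issuer URL as it is.
    base = "wimse" + issuer_url[len("https"):]
    return f"{base}/issuers/{tenant_id}/agent/{agent_id}"


# Hypothetical issuer URL, agent ID, and tenant ID.
print(grant_sub("https://agents.example.com", "agent_example"))
# wimse://agents.example.com/issuers/default/agent/agent_example
print(grant_sub("https://agents.example.com", "agent_example", "tenant_example"))
# wimse://agents.example.com/issuers/tenant_example/agent/agent_example
```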

## Check the result

Before use, run the [tests for accepting grants](https://platform.claude.com/docs/en/managed-agents/self-hosted/accept-workload-authorization-grants#check-the-result), including the operator’s tests. In the operator’s scope test, add the scope `roles`, which must get `invalid_scope`. The URL change in the following table covers the test with another audience.
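
The scope test relies on `roles` being gone from the deployment’s client. As a rough extra check, you can audit the client’s exported JSON against the realm setup steps. The following sketch assumes Keycloak’s usual client field names, so confirm them against your export. The function name and sample values are hypothetical, and the audit doesn’t replace the tests.

```python
# Assumed names of the flow switches that must be off.
FLOW_FLAGS = (
    "standardFlowEnabled",
    "implicitFlowEnabled",
    "directAccessGrantsEnabled",
    "serviceAccountsEnabled",
)


def client_problems(client: dict, issuer_url: str, mcp_scopes: set[str]) -> list[str]:
    """Hypothetical audit of an exported client. Missing fields count as problems."""
    problems = []
    if client.get("clientId") == issuer_url:
        problems.append("client ID is the issuer URL")
    if client.get("publicClient", True):
        problems.append("Client authentication is off")
    if client.get("clientAuthenticatorType") != "client-jwt":  # Assumed ID for Signed JWT.
        problems.append("credentials aren't Signed JWT")
    if client.get("fullScopeAllowed", True):
        problems.append("Full scope allowed is on")
    problems += [f"{flag} is on" for flag in FLOW_FLAGS if client.get(flag, True)]
    if set(client.get("defaultClientScopes", [])) != {"basic"}:
        problems.append("default scopes aren't only basic")
    if set(client.get("optionalClientScopes", [])) != mcp_scopes:
        problems.append("optional scopes aren't only the MCP server's scopes")
    return problems


# Hypothetical export in which roles was left on the client.
client = {
    "clientId": "managed-agents",
    "publicClient": False,
    "clientAuthenticatorType": "client-jwt",
    "fullScopeAllowed": False,
    **{flag: False for flag in FLOW_FLAGS},
    "defaultClientScopes": ["basic", "roles"],
    "optionalClientScopes": ["tickets.read"],
}
print(client_problems(client, "https://agents.example.com", {"tickets.read"}))
# ["default scopes aren't only basic"]
```

The sketch covers only four flow switches, so check the remaining flows in the admin console.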

To add a test agent, follow [Add an agent](https://platform.claude.com/docs/en/managed-agents/self-hosted/accept-workload-authorization-grants-keycloak#add-an-agent) and assign the role of every scope. Whoever can start the test agent’s sessions has every scope, so delete its user after any testing.

For each row of the table, make the change, have the test agent call a tool, and undo the change. After each undo, the same call must work. Each call needs a new session and a vault credential with every scope.

| Change | The session’s deployment log must have |
| ----- | ----- |
| For each role, remove only it from the user, and call a tool that needs it | `did not accept` |
| Change the MCP server’s URL in every scope’s mapper | `did not accept` |
| Change the **Custom audience mapping** value | An `answer` of `invalid_grant` |
| Replace the executor’s claim name with one that grants lack, such as `platform_test` | An `answer` of `invalid_request` |
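
Each row follows the same change, call, and undo loop, which can be sketched as follows. The callbacks are hypothetical: `call_tool` is assumed to start a new session and return whether the call worked, along with that session’s deployment log. The sketch also assumes that a substring match on the log is enough.

```python
from typing import Callable


def run_row(
    apply_change: Callable[[], None],
    undo_change: Callable[[], None],
    call_tool: Callable[[], tuple[bool, str]],  # Hypothetical: new session per call.
    expected: str,
) -> bool:
    """Pass only if the change blocks the call and the undo restores it."""
    apply_change()
    try:
        worked, log = call_tool()
    finally:
        undo_change()  # Undo even if the call raises an exception.
    worked_after_undo, _ = call_tool()
    # Assumption: a substring match on the log is enough.
    return not worked and expected in log and worked_after_undo


# In-memory stand-in for the role removal row, with a hypothetical role name.
roles = {"tickets.read"}


def fake_call() -> tuple[bool, str]:
    return (True, "") if "tickets.read" in roles else (False, "did not accept")


passed = run_row(
    lambda: roles.discard("tickets.read"),
    lambda: roles.add("tickets.read"),
    fake_call,
    "did not accept",
)
print(passed)  # True
```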

If a call that must work gets an `answer` of `invalid_client` or `invalid_grant`, a clock difference might be the cause. If a test fails, fix that check and repeat every test. Also repeat the tests after any upgrade, at a time when no agent is working, because every change except the role removal can stop any agent.

## Handle other changes

Handle each change as follows:

* **A change to roles:** Repeat the role removal test.
* **A new key set:** Immediately replace the set in both the provider and the deployment’s client. Then, click **Save** on that client’s **Settings** tab. Otherwise, a removed key can keep working.
* **A new `sub` or `platform`:** Grants fail until you update the user links or the client profile, so have the operator tell you [before an upgrade](https://platform.claude.com/docs/en/managed-agents/self-hosted/workload-authorization-grants#if-you-upgrade).
* **An agent must stop:** Disable each user that the operator names. A token that was already issued can work for 5 more minutes, unless the MCP server introspects it on each use.
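
After a key set change, you can compare the new set with the copies in the provider and the deployment’s client. The following minimal sketch assumes that every key has a unique `kid` and that you copy each installed set out of Keycloak yourself. The function names and key IDs are hypothetical.

```python
import json


def key_ids(jwks_text: str) -> set[str]:
    """Hypothetical helper. Assumes that every key has a unique kid."""
    return {key["kid"] for key in json.loads(jwks_text)["keys"]}


def key_drift(new_jwks: str, installed_jwks: str) -> dict[str, list[str]]:
    """Hypothetical helper: compare the new key set with one installed copy."""
    new, installed = key_ids(new_jwks), key_ids(installed_jwks)
    return {
        "stale": sorted(installed - new),    # Removed keys that are still installed.
        "missing": sorted(new - installed),  # New keys that aren't installed yet.
    }


# Hypothetical sets, reduced to their key IDs.
new_set = json.dumps({"keys": [{"kid": "key-2"}]})
client_set = json.dumps({"keys": [{"kid": "key-1"}]})
print(key_drift(new_set, client_set))
# {'stale': ['key-1'], 'missing': ['key-2']}
```

Matching sets don’t show that you clicked **Save** on the client’s **Settings** tab, so don’t skip that step.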