---
title: Stop a sandbox on your server
url: https://platform.claude.com/docs/en/managed-agents/self-hosted/stop-a-sandbox
description: Learn how to stop a sandbox by hand on a self-hosted Claude Managed Agents server when a pause doesn't stop it.
---

<Note>
  To request access to self-hosted Claude Managed Agents, contact your Anthropic account team. If you belong to a Claude Console organization that already has access, [sign in to the Claude Console](https://platform.claude.com) and switch to that organization. Then reload this page.
</Note>

Compromised code can freeze its worker and keep running with the sandbox’s network access. Stop a sandbox yourself if you suspect that it’s compromised or if its session is still `pausing` after a minute.

## Before you begin

You need an administrator’s credential and a terminal, set up as for [pausing an agent](https://platform.claude.com/docs/en/managed-agents/self-hosted/pause-an-agent#before-you-begin).

## Stop a sandbox

First, [pause the session’s own agent](https://platform.claude.com/docs/en/managed-agents/self-hosted/pause-an-agent#pause-the-agent), which can be a coordinator. If you don’t, a new sandbox can repeat the tool call.

If the session has ended, stopping its sandbox can delete its files, so first decide whether to [copy the session’s files](https://platform.claude.com/docs/en/managed-agents/self-hosted/pause-an-agent#files-in-workspace). The sandbox’s code keeps running while you copy. These steps also lose any memory edits that the worker hasn’t uploaded.

<Steps>
  <Step title="Stop the sandbox">
    Follow the tab for your setup, and replace the example session ID with your session’s ID. If nothing matches, check the ID and the Docker host or Kubernetes namespace. On Kubernetes, also [stop any `Terminating` pod](https://platform.claude.com/docs/en/managed-agents/self-hosted/stop-a-sandbox#stop-a-terminating-pod) that belongs to the session.

    <Tabs>
      <Tab title="Docker Compose">
        ```bash
        docker kill $(docker ps -q \
          --filter label=cma-server.session=sesn_local_011CZkZAtmR3yMPDzynEDxu7)
        ```
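
        When no container matches, `docker kill` gets no arguments and prints only a usage error. As a minimal sketch, the hypothetical `stop_session_containers` function runs the same two commands but reports an empty match plainly:

        ```bash
        # Hypothetical helper: kill the running containers labeled with a session's ID.
        stop_session_containers() {
          local ids
          ids=$(docker ps -q --filter "label=cma-server.session=$1") || return 1
          if [ -z "$ids" ]; then
            echo "No running container for $1. Check the ID and the Docker host." >&2
            return 1
          fi
          # Unquoted on purpose, so that each ID becomes its own argument.
          docker kill $ids
        }
        ```

        For example, run `stop_session_containers sesn_local_011CZkZAtmR3yMPDzynEDxu7`.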
      </Tab>

      <Tab title="GKE">
        Delete only the pod, because deleting the `sandbox` object also deletes the `/workspace` volume. The second command finds the pod’s name in case it differs from the sandbox’s:

        ```bash
        SANDBOX=$(kubectl -n cma get sandboxes \
          -l anthropic.com/session-id=sesn_local_011CZkZAtmR3yMPDzynEDxu7 \
          -o jsonpath='{.items[*].metadata.name}')
        POD=$(kubectl -n cma get sandbox "${SANDBOX:?}" \
          -o jsonpath='{.metadata.annotations.agents\.x-k8s\.io/pod-name}')
        kubectl -n cma delete pod "${POD:-${SANDBOX:?}}" --grace-period=1
        ```
      </Tab>

      <Tab title="Other Kubernetes">
        Delete only the pod, because the `/workspace` volume is deleted with the `sandboxclaim` and `sandbox` objects. The second command finds the pod’s name in case it differs from the sandbox’s:

        ```bash
        SANDBOX=$(kubectl -n cma get sandboxclaims \
          -l anthropic.com/session-id=sesn_local_011CZkZAtmR3yMPDzynEDxu7 \
          -o jsonpath='{.items[*].status.sandbox.name}')
        POD=$(kubectl -n cma get sandbox "${SANDBOX:?}" \
          -o jsonpath='{.metadata.annotations.agents\.x-k8s\.io/pod-name}')
        kubectl -n cma delete pod "${POD:-${SANDBOX:?}}" --grace-period=1
        ```
      </Tab>

      <Tab title="Your workers">
        Stop the container or VM that runs the session’s tools.
      </Tab>
    </Tabs>

    On Kubernetes, a replacement pod can start. `kubectl` prints `deleted` before the pod has stopped, so the old pod can keep running until the command returns. Don’t add `--force`, which hides the pod without stopping it. If the command hangs after it prints `deleted`, press Ctrl+C, which leaves the delete in effect. Then start at step 3 of [Stop a `Terminating` pod](https://platform.claude.com/docs/en/managed-agents/self-hosted/stop-a-sandbox#stop-a-terminating-pod), and use `${POD:-$SANDBOX}` as the pod’s name.
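
    In a script, where nobody can press Ctrl+C, the `--timeout` flag of `kubectl delete` is one way to limit the wait. This is a sketch: the `delete_pod_with_limit` name is hypothetical, and 60 seconds is an assumed limit:

    ```bash
    # Hypothetical helper: delete a pod, but give up waiting after a time limit.
    delete_pod_with_limit() {
      # Assumption: 60 seconds is long enough for a pod that stops normally.
      if ! kubectl -n cma delete pod "$1" --grace-period=1 --timeout=60s; then
        echo "If kubectl printed deleted, treat $1 as a Terminating pod." >&2
        return 1
      fi
    }
    ```

    For example, run `delete_pod_with_limit "${POD:-$SANDBOX}"`. The function also fails if the delete itself fails, so read the `kubectl` output before you continue.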
  </Step>

  <Step title="Force-stop the work item">
    As an administrator, force-stop the session’s work item, which is its entry in the environment’s queue. This ends the worker’s token for the session. If the session was deleted, the request returns a `404` error. Use the IDs of your session and its environment, and check that the work item’s state is `stopped`:

    <CodeGroup>
      <CodeGroupItem>
        If you use a token instead of an API key, change the header as described in [Pause the agent](https://platform.claude.com/docs/en/managed-agents/self-hosted/pause-an-agent#pause-the-agent):

        ```bash cURL
        curl "$ANTHROPIC_BASE_URL/v1/environments/env_local_01595EKxaaTTGwwY3kyXdtbs/work/sesn_local_011CZkZAtmR3yMPDzynEDxu7/stop" \
          -sS \
          --fail-with-body \
          -H "x-api-key: $ANTHROPIC_API_KEY" \
          -H "anthropic-version: 2026-10-21" \
          -H "anthropic-beta: managed-agents-2026-04-01" \
          -H "content-type: application/json" \
          -d '{"force": true}'
        ```
      </CodeGroupItem>

      ```bash CLI
      ant beta:environments:work stop \
        --environment-id env_local_01595EKxaaTTGwwY3kyXdtbs \
        --work-id sesn_local_011CZkZAtmR3yMPDzynEDxu7 \
        --force
      ```

      ```python Python
      from anthropic import Anthropic

      client = Anthropic()

      work = client.beta.environments.work.stop(
          "sesn_local_011CZkZAtmR3yMPDzynEDxu7",
          environment_id="env_local_01595EKxaaTTGwwY3kyXdtbs",
          force=True,
      )
      print(work.state)
      ```

      ```typescript TypeScript
      import Anthropic from "@anthropic-ai/sdk";

      const client = new Anthropic();

      const work = await client.beta.environments.work.stop("sesn_local_011CZkZAtmR3yMPDzynEDxu7", {
        environment_id: "env_local_01595EKxaaTTGwwY3kyXdtbs",
        force: true
      });
      console.log(work.state);
      ```

      ```csharp C#
      using System;
      using Anthropic;

      AnthropicClient client = new();

      var work = await client.Beta.Environments.Work.Stop(
          "sesn_local_011CZkZAtmR3yMPDzynEDxu7",
          new() { EnvironmentID = "env_local_01595EKxaaTTGwwY3kyXdtbs", Force = true }
      );
      Console.WriteLine(work.State);
      ```

      ```go Go
      package main

      import (
      	"context"
      	"fmt"

      	"github.com/anthropics/anthropic-sdk-go/v2"
      )

      func main() {
      	client := anthropic.NewClient()

      	work, err := client.Beta.Environments.Work.Stop(
      		context.Background(),
      		"sesn_local_011CZkZAtmR3yMPDzynEDxu7",
      		anthropic.BetaEnvironmentWorkStopParams{
      			EnvironmentID: "env_local_01595EKxaaTTGwwY3kyXdtbs",
      			BetaSelfHostedWorkStopRequest: anthropic.BetaSelfHostedWorkStopRequestParam{
      				Force: anthropic.Bool(true),
      			},
      		},
      	)
      	if err != nil {
      		panic(err)
      	}
      	fmt.Println(work.State)
      }
      ```

      ```java Java
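      import com.anthropic.client.AnthropicClient;
      import com.anthropic.client.okhttp.AnthropicOkHttpClient;
      import com.anthropic.models.beta.environments.work.BetaSelfHostedWorkStopRequest;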
      import com.anthropic.models.beta.environments.work.WorkStopParams;

      void main() {
          AnthropicClient client = AnthropicOkHttpClient.fromEnv();

          var work = client.beta().environments().work().stop(
              WorkStopParams.builder()
                  .environmentId("env_local_01595EKxaaTTGwwY3kyXdtbs")
                  .workId("sesn_local_011CZkZAtmR3yMPDzynEDxu7")
                  .betaSelfHostedWorkStopRequest(
                      BetaSelfHostedWorkStopRequest.builder().force(true).build()
                  )
                  .build()
          );
          IO.println(work.state());
      }
      ```

      ```php PHP
      <?php

      require_once __DIR__ . '/vendor/autoload.php';

      use Anthropic\Client;

      $client = new Client();

      $work = $client->beta->environments->work->stop(
          'sesn_local_011CZkZAtmR3yMPDzynEDxu7',
          environmentID: 'env_local_01595EKxaaTTGwwY3kyXdtbs',
          force: true,
      );
      echo $work->state . "\n";
      ```

      ```ruby Ruby
      require "anthropic"

      client = Anthropic::Client.new

      work = client.beta.environments.work.stop(
        "sesn_local_011CZkZAtmR3yMPDzynEDxu7",
        environment_id: "env_local_01595EKxaaTTGwwY3kyXdtbs",
        force: true
      )
      puts work.state
      ```

      ```rust Rust
      let client = Client::from_env()?;

      let params = WorkStopParams::builder()
          .environment_id("env_local_01595EKxaaTTGwwY3kyXdtbs")
          .work_id("sesn_local_011CZkZAtmR3yMPDzynEDxu7")
          .force(true)
          .build();
      let work = client.beta().environments().work().stop(params).await?;
      println!("{}", work.state);
      ```
    </CodeGroup>
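
    To check the result in a script, you can wrap the cURL request, as in this minimal sketch. The `force_stop_work` name is hypothetical. The sketch assumes that the JSON response has one `state` field, the one that the SDK examples print:

    ```bash
    # Hypothetical helper. Arguments: environment ID, session ID.
    force_stop_work() {
      local response code
      # -w appends the HTTP status code as the last line of the output.
      response=$(curl -sS -w '\n%{http_code}' \
        "$ANTHROPIC_BASE_URL/v1/environments/$1/work/$2/stop" \
        -H "x-api-key: $ANTHROPIC_API_KEY" \
        -H "anthropic-version: 2026-10-21" \
        -H "anthropic-beta: managed-agents-2026-04-01" \
        -H "content-type: application/json" \
        -d '{"force": true}') || return 1
      code=$(printf '%s\n' "$response" | tail -n 1)
      if [ "$code" = 404 ]; then
        echo "Not found. The session was deleted, or an ID is wrong." >&2
        return 2
      fi
      # Assumption: the response has a single "state" field.
      if printf '%s\n' "$response" | grep -Eq '"state" *: *"stopped"'; then
        echo "stopped"
      else
        printf 'Not confirmed as stopped:\n%s\n' "$response" >&2
        return 1
      fi
    }
    ```

    The function treats a `404` error as a failure, because a mistyped ID might return the same error as a deleted session.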
  </Step>

  <Step title="Revoke and replace credentials">
    Revoke and replace each credential that the sandbox could read, such as the environment key of a worker that polls for work. Code that has the server API key can unpause agents. Event streams that a leaked key or worker token opened can stay open until you restart the servers, but a restart erases a server that has no database. A stream that a single sign-on token opened ends a minute after the token expires.
  </Step>
</Steps>

## Stop a `Terminating` pod

The dispatcher starts sandboxes on Kubernetes. Minutes after a session ends, it deletes the session’s sandbox, so step 1 of [Stop a sandbox](https://platform.claude.com/docs/en/managed-agents/self-hosted/stop-a-sandbox#stop-a-sandbox) finds nothing. While the pod shows `Terminating`, its code can keep running for up to 6 minutes on a `Ready` node. Deleting the pod again doesn’t always end it sooner, and `--force` only hides it.

`/workspace` can be deleted with the pod, so first decide whether to [copy the session’s files](https://platform.claude.com/docs/en/managed-agents/self-hosted/pause-an-agent#files-in-workspace).

<Steps>
  <Step title="List the pods">
    List the sandbox pods and their nodes:

    ```bash
    kubectl -n cma get pods -l anthropic.com/role=sandbox -o wide
    ```
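
    If the list is long, you can narrow it to pods that are being deleted. This sketch uses the hypothetical name `list_terminating_pods` and treats a set `deletionTimestamp` as the sign of a `Terminating` pod:

    ```bash
    # Hypothetical helper: print the name and node of each sandbox pod being deleted.
    list_terminating_pods() {
      # kubectl prints <none> in a custom column that has no value.
      kubectl -n cma get pods -l anthropic.com/role=sandbox --no-headers \
        -o custom-columns=NAME:.metadata.name,NODE:.spec.nodeName,DELETING:.metadata.deletionTimestamp \
        | awk '$3 != "<none>" { print $1, $2 }'
    }
    ```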
  </Step>

  <Step title="Find the session of each pod">
    Print the session ID of each `Terminating` pod, and replace the example name in the command with the pod’s name. If nothing prints, add `--previous` after `fetch`. If a pod still shows no ID, treat it as your session’s pod:

    ```bash
    kubectl -n cma logs cma-sandbox-x7k2p -c fetch \
      | grep "assigned session"
    ```
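
    As a minimal sketch, the hypothetical `pod_session` function tries both logs in turn and says so when neither has an ID:

    ```bash
    # Hypothetical helper: print the log line that names a pod's session.
    pod_session() {
      # Try the current log, then the previous container's log.
      kubectl -n cma logs "$1" -c fetch | grep "assigned session" \
        || kubectl -n cma logs "$1" -c fetch --previous | grep "assigned session" \
        || echo "No session ID for $1. Treat it as your session's pod."
    }
    ```

    For example, run `pod_session cma-sandbox-x7k2p`.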
  </Step>

  <Step title="End the processes">
    End the processes in each of your session’s pods. Check the pod’s name first, because in another session’s pod this command ends that session’s work:

    ```bash
    kubectl -n cma exec cma-sandbox-x7k2p -c worker -- \
      /bin/sh -c 'kill -KILL -1'
    ```
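
    To lower the risk of ending another session’s work, you can check the log first. This sketch uses the hypothetical name `end_session_processes` and assumes that the `assigned session` line contains the full session ID:

    ```bash
    # Hypothetical helper. Arguments: pod name, session ID.
    end_session_processes() {
      local lines
      lines=$(kubectl -n cma logs "$1" -c fetch | grep "assigned session" \
        || kubectl -n cma logs "$1" -c fetch --previous | grep "assigned session") || true
      # Assumption: the matched line contains the full session ID.
      case "$lines" in
        "" | *"${2:?}"*)
          # The pod shows no ID or shows this session's ID.
          kubectl -n cma exec "$1" -c worker -- /bin/sh -c 'kill -KILL -1'
          ;;
        *)
          echo "Skipped $1, which belongs to another session." >&2
          return 1
          ;;
      esac
    }
    ```

    Like step 2, the function treats a pod with no ID as your session’s, which includes a pod whose logs can’t be read.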
  </Step>

  <Step title="Check the pod">
    Repeat step 1 to check that the pod no longer shows `Terminating`. A new pod can have the same name.
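
    Because the name can be reused, a script can check the pod’s `deletionTimestamp` instead of whether the name exists. This is a sketch, and `check_pod` is a hypothetical name:

    ```bash
    # Hypothetical helper: report whether a pod with this name is still being deleted.
    check_pod() {
      local deleted_at
      # Empty if the pod is gone or if a new pod has taken the name.
      deleted_at=$(kubectl -n cma get pod "$1" --ignore-not-found \
        -o jsonpath='{.metadata.deletionTimestamp}') || return 1
      if [ -n "$deleted_at" ]; then
        echo "still terminating"
      else
        echo "gone or replaced"
      fi
    }
    ```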
  </Step>

  <Step title="Force-stop the work item">
    Force-stop the work item, as in step 2 of [Stop a sandbox](https://platform.claude.com/docs/en/managed-agents/self-hosted/stop-a-sandbox#stop-a-sandbox).
  </Step>

  <Step title="Decide whether to power off the node">
    If the pod still shows `Terminating`, its code can still run, with no time limit if its node isn’t `Ready`. Powering off the node’s machine stops the code, but also ends the node’s other pods. Their commands can run again, and all the node’s sessions wait until the node is repaired or deleted. If you can’t wait for the pod to stop, power off the machine first, and delete the node only after that.
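
    Before you decide, it can help to see whether the node is `Ready` and which pods a power-off would end. As a minimal sketch, the hypothetical `describe_pod_node` function prints both:

    ```bash
    # Hypothetical helper: show the Ready status of a pod's node and every pod on it.
    describe_pod_node() {
      local node ready
      node=$(kubectl -n cma get pod "$1" -o jsonpath='{.spec.nodeName}') || return 1
      # The status is True, False, or Unknown.
      ready=$(kubectl get node "$node" \
        -o jsonpath='{.status.conditions[?(@.type=="Ready")].status}') || return 1
      echo "$node Ready: $ready"
      kubectl get pods --all-namespaces --field-selector "spec.nodeName=$node"
    }
    ```

    For example, run `describe_pod_node cma-sandbox-x7k2p`.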
  </Step>

  <Step title="Revoke and replace credentials">
    Revoke and replace credentials, as in step 3 of [Stop a sandbox](https://platform.claude.com/docs/en/managed-agents/self-hosted/stop-a-sandbox#stop-a-sandbox).
  </Step>
</Steps>

Steps 5 and 7 cover steps 2 and 3 of [Stop a sandbox](https://platform.claude.com/docs/en/managed-agents/self-hosted/stop-a-sandbox#stop-a-sandbox), so you don’t need to repeat them after step 7.