---
title: Use the console on your server
url: https://platform.claude.com/docs/en/managed-agents/self-hosted/console
description: Set up sign-in for the console on your self-hosted Claude Managed Agents server, then create agents and run sessions in a browser.
---

<Note>
  To request access to self-hosted Claude Managed Agents, contact your Anthropic account team. If you belong to a Claude Console organization that already has access, [sign in to the Claude Console](https://platform.claude.com) and switch to that organization. Then reload this page.
</Note>

The console on your server is a webpage that a self-hosted Claude Managed Agents server serves at the same address as its API. You can use it to create agents, run sessions, and manage environments, credential vaults, memory stores, and skills without an SDK or CLI.

This console is separate from the Claude Console at platform.claude.com, and it shows only what is on your server.

## Set up sign-in

An administrator sets up sign-in once. To try the console on one machine instead, follow [Try the console on your server](https://platform.claude.com/docs/en/managed-agents/self-hosted/quickstart#try-the-console-on-your-server), which uses the release’s mock sign-in provider.

<Steps>
  <Step title="Set up single sign-on and the terminal login">
    Follow [Single sign-on](https://platform.claude.com/docs/en/managed-agents/self-hosted/configure#single-sign-on), including [Let developers log in from a terminal](https://platform.claude.com/docs/en/managed-agents/self-hosted/configure#let-developers-log-in-from-a-terminal). The console signs people in through the application that you registered for the terminal login. The console checks each token against the first value of `audiences` in the issuer entry, so list that application’s audience first.
  </Step>

  <Step title="Serve the console over HTTPS">
    Put a proxy that terminates TLS in front of port 8400. [Put TLS in front of the server](https://platform.claude.com/docs/en/managed-agents/self-hosted/kubernetes#put-tls-in-front-of-the-server) lists what the proxy must do. Over plain HTTP, sign-in works only at `localhost` or `127.0.0.1`.
  </Step>

  <Step title="Add the console’s address to the application">
    In your identity provider, open the application that you registered for the terminal login. Add your server’s HTTPS address, with a trailing slash, as a second redirect URI: for example, `https://cma.example.com/`. Also allow the server’s origin, which has no trailing slash, for cross-origin (CORS) requests: for example, `https://cma.example.com`.
  </Step>
</Steps>
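
The redirect URI and the origin differ only by a trailing slash, so they are easy to mix up. This minimal sketch derives both values from a server address and applies the HTTPS rule from the steps above. The helper name `console_registration` is hypothetical, and the sketch assumes that the host is a DNS name or an IPv4 address.

```python
from urllib.parse import urlsplit

# Over plain HTTP, sign-in works only at these hosts.
LOOPBACK_HOSTS = {"localhost", "127.0.0.1"}
DEFAULT_PORTS = {"http": 80, "https": 443}


# Hypothetical helper, not part of the server or any SDK.
# Assumption: the host is a DNS name or an IPv4 address.
def console_registration(server_url: str) -> tuple[str, str]:
    """Return (redirect URI, CORS origin) for a server address."""
    parts = urlsplit(server_url)
    is_local_http = parts.scheme == "http" and parts.hostname in LOOPBACK_HOSTS
    if parts.scheme != "https" and not is_local_http:
        raise ValueError("use HTTPS unless the host is localhost or 127.0.0.1")

    # An origin is scheme, host, and port, and it omits the default port.
    is_default_port = parts.port in (None, DEFAULT_PORTS[parts.scheme])
    port = "" if is_default_port else f":{parts.port}"
    origin = f"{parts.scheme}://{parts.hostname}{port}"

    # The redirect URI is the origin plus a trailing slash.
    return origin + "/", origin


redirect_uri, cors_origin = console_registration("https://cma.example.com")
print(redirect_uri)  # https://cma.example.com/
print(cors_origin)   # https://cma.example.com
```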

To check the setup, [open the console](https://platform.claude.com/docs/en/managed-agents/self-hosted/console#open-the-console) and sign in.
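
If sign-in fails, the order of `audiences` is one thing to check. This minimal sketch compares a token’s audience with the first value in that list, assuming that the token is a JWT with a standard `aud` claim. The helper names and the audience values are hypothetical. The sketch skips signature verification, so treat it as a debugging aid rather than as the console’s own check.

```python
import base64
import json


# Hypothetical helper. Assumption: the token is a JWT (header.payload.signature).
# It doesn't verify the signature, so use it only for debugging.
def token_audiences(token: str) -> list[str]:
    payload = token.split(".")[1]
    payload += "=" * (-len(payload) % 4)  # Restore the base64 padding that JWTs omit.
    claims = json.loads(base64.urlsafe_b64decode(payload))
    aud = claims.get("aud", [])
    # The aud claim is either one string or a list of strings.
    return [aud] if isinstance(aud, str) else list(aud)


# Hypothetical helper: only the first configured audience counts.
def matches_first_audience(token: str, audiences: list[str]) -> bool:
    return bool(audiences) and audiences[0] in token_audiences(token)


# Hypothetical helper: build an unsigned sample token for this example.
def sample_token(claims: dict) -> str:
    def encode(data: dict) -> str:
        raw = base64.urlsafe_b64encode(json.dumps(data).encode())
        return raw.rstrip(b"=").decode()

    return ".".join([encode({"alg": "none"}), encode(claims), ""])


# "terminal-app" and "other-app" are made-up audience values.
token = sample_token({"aud": "terminal-app"})
print(matches_first_audience(token, ["terminal-app", "other-app"]))  # True
print(matches_first_audience(token, ["other-app", "terminal-app"]))  # False
```

The second call returns `False` even though the audience is in the list, because the audience isn’t first.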

## Open the console

In a browser, open the address that your applications use to call the API, and click **Continue with SSO**. For example, if your applications call `https://cma.example.com`, open `https://cma.example.com/`.

You sign in through your identity provider. The console doesn’t accept the server API key. If the console says that logging in isn’t set up on this server, an administrator needs to [set up sign-in](https://platform.claude.com/docs/en/managed-agents/self-hosted/console#set-up-sign-in).

## Run an agent from the console

A blank agent’s built-in tools, such as `bash`, run on a worker, so select an environment that a worker is polling. [What runs where](https://platform.claude.com/docs/en/managed-agents/self-hosted#what-runs-where) explains what a worker is. If no worker is polling the environment, the first tool call waits until a worker runs it. Administrators create environments, and they can see an environment’s workers on its **Workers** tab.
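
One way to picture this behavior is a queue of tool calls that only a polling worker drains. This is a conceptual sketch, not the server’s implementation: the queue, the `ToolCall` and `Environment` classes, and their methods are all hypothetical.

```python
from collections import deque
from dataclasses import dataclass
from typing import Callable, Optional


# Hypothetical model: output stays None until a worker runs the call.
@dataclass
class ToolCall:
    command: str
    output: Optional[str] = None


# Hypothetical model.
class Environment:
    def __init__(self) -> None:
        self.pending: deque[ToolCall] = deque()

    def submit(self, command: str) -> ToolCall:
        """Queue a tool call without running it."""
        call = ToolCall(command)
        self.pending.append(call)
        return call

    def poll(self, run_tool: Callable[[str], str]) -> bool:
        """Run one pending call. Return False if none is waiting."""
        if not self.pending:
            return False
        call = self.pending.popleft()
        call.output = run_tool(call.command)
        return True


env = Environment()
call = env.submit("ls")
print(call.output)  # None, because no worker has polled yet

env.poll(lambda command: f"ran {command}")  # A stand-in worker polls once.
print(call.output)  # ran ls
```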

<Steps>
  <Step title="Create an agent">
    In the sidebar, select **Agents**, and click **Create agent**. Select a starting point, such as **Blank agent**, and enter a name.

    To finish, click **Create agent**. The agent’s page opens.
  </Step>

  <Step title="Start a session">
    On the agent’s page, click **Start session**. Select an environment, and click **Create session**. The session’s page opens.
  </Step>

  <Step title="Send a message">
    Enter a message in the box at the bottom of the page, and send it. The page updates as the agent works. If a tool call needs your approval, its card shows **Approve** and **Deny**.
  </Step>
</Steps>

While a tool call waits for your approval, the session’s badge says **Idle**.

To open any other session, such as one that an application started through the API, select **Sessions** in the sidebar, and then select the session.

## Who sees what

Your role determines what the console shows, just as it determines what you can see through the API:

* **Administrators** see everything on the server.
* **People with the `developer` or `user` role** see every environment, but only the agents, sessions, vaults, memory stores, and skills that they created under their own sign-in.

An agent or session that was created with the server API key, such as one from the quickstart, appears only to administrators. For the full table, see [What each role can do](https://platform.claude.com/docs/en/managed-agents/self-hosted/configure#what-each-role-can-do).
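
These visibility rules can be sketched as one function. The `developer` and `user` roles come from this page. The `Resource` class, its fields, the `is_visible` function, and its `is_administrator` flag are hypothetical, as is the use of `None` for a resource that was created with the server API key.

```python
from dataclasses import dataclass
from typing import Optional


# Hypothetical model of something that the console can list.
@dataclass(frozen=True)
class Resource:
    kind: str                  # For example, "environment", "agent", or "session".
    created_by: Optional[str]  # In this sketch, None means the server API key.


# Hypothetical function.
def is_visible(is_administrator: bool, user_id: str, resource: Resource) -> bool:
    if is_administrator:
        return True  # Administrators see everything on the server.
    # The developer and user roles: every environment, plus whatever this person created.
    return resource.kind == "environment" or resource.created_by == user_id


# An agent created with the server API key has no signed-in creator.
quickstart_agent = Resource("agent", created_by=None)
print(is_visible(True, "ana", quickstart_agent))   # True
print(is_visible(False, "ana", quickstart_agent))  # False
```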

## Turn off the console

The server serves the console by default. To turn it off, add `serve: false` to the `console` section of the [settings file](https://platform.claude.com/docs/en/managed-agents/self-hosted/configuration-reference#where-settings-go). If the file has no `console` section, add one:

```yaml
console:
  serve: false
```
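
If a script generates your settings file, this minimal sketch makes the same change and keeps any other keys in the `console` section. It assumes that the YAML is already parsed into a dictionary. The helper name `disable_console` and the `example_key` setting are hypothetical.

```python
# Hypothetical helper. Assumption: settings is the parsed YAML file.
def disable_console(settings: dict) -> dict:
    """Return a copy of settings with console.serve set to False."""
    # A missing or empty console section becomes an empty dictionary.
    console = dict(settings.get("console") or {})
    console["serve"] = False
    return {**settings, "console": console}


print(disable_console({}))
# {'console': {'serve': False}}

# example_key is a made-up setting that shows existing keys are kept.
print(disable_console({"console": {"example_key": 1}}))
# {'console': {'example_key': 1, 'serve': False}}
```

Updating the existing section, rather than appending a second `console` key, keeps the file valid, because YAML requires the keys of a mapping to be unique.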

Then [restart your servers](https://platform.claude.com/docs/en/managed-agents/self-hosted/configuration-reference#apply-a-change-to-the-settings-file). After the restart, the servers stop serving the console, but agents and sessions keep working through the API.

## Next steps

* [Call the API on a self-hosted server](https://platform.claude.com/docs/en/managed-agents/self-hosted/call-the-api): Do the same work from your code or the `ant` CLI.
* [Data and access in self-hosted Claude Managed Agents](https://platform.claude.com/docs/en/managed-agents/self-hosted-data-and-access#who-can-reach-the-server): See who can reach the server and its console.