---
title: Workload authorization grants
url: https://platform.claude.com/docs/en/managed-agents/self-hosted/workload-authorization-grants
description: Have your self-hosted Claude Managed Agents server get an OAuth access token for each agent, so that agents can call MCP servers that an authorization server protects.
---

<Note>
  To request access to self-hosted Claude Managed Agents, contact your Anthropic account team. If you belong to a Claude Console organization that already has access, [sign in to the Claude Console](https://platform.claude.com) and switch to that organization. Then reload this page.
</Note>

Workload authorization grants (WAG) are part of [agent identity](https://platform.claude.com/docs/en/managed-agents/self-hosted/agent-identity#agent-identity) in self-hosted Claude Managed Agents. With grants, your server can get an OAuth access token for each agent, in place of a token that you supply. The server signs a grant, a short-lived JSON Web Token (JWT) that identifies the agent, not a user. The server then trades the grant for an access token at the authorization server that protects an MCP server. Grants are in beta.

## Before you begin

Make sure that you have the following:

* The [latest release](https://platform.claude.com/docs/en/managed-agents/self-hosted/upgrade) on every server
* An [issuer and signing key](https://platform.claude.com/docs/en/managed-agents/self-hosted/agent-identity#set-up-the-issuer) that no other deployment uses
* An [authorization server that fits](https://platform.claude.com/docs/en/managed-agents/self-hosted/accept-workload-authorization-grants#check-that-your-authorization-server-fits), or the open-source server [Keycloak with extra setup](https://platform.claude.com/docs/en/managed-agents/self-hosted/accept-workload-authorization-grants-keycloak)
* An MCP server that uses the streamable HTTP transport, at an `https` URL with no query string and no `%` character
* An [API client that points at your server](https://platform.claude.com/docs/en/managed-agents/self-hosted/call-the-api#point-your-client-at-your-server)
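
You can test the URL rule for the MCP server before you change any settings. This minimal sketch checks only the rule in the list, not the transport, and your server might apply more checks. The `mcp_url_fits` helper is hypothetical.

```bash
# Hypothetical helper: succeeds if the URL uses https and has no "?" or "%".
mcp_url_fits() {
  case $1 in
    *'?'* | *'%'*) return 1 ;; # Query string or percent sign
    https://?*) return 0 ;;    # https with something after the scheme
    *) return 1 ;;             # Any other scheme
  esac
}

for url in \
  'https://mcp.example.com/tickets' \
  'https://mcp.example.com/tickets?v=2' \
  'http://mcp.example.com/tickets'; do
  if mcp_url_fits "$url"; then
    echo "fits: $url"
  else
    echo "does not fit: $url"
  fi
done
```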

## Whom you trust with an agent’s access

Before you set up grants, consider who can use an agent’s access:

* **The authorization server sets the limits.** By default, any caller with a [role on your server](https://platform.claude.com/docs/en/managed-agents/self-hosted/configure#what-each-role-can-do) can create agents and vaults, and so choose the scope. An authorization server rule that matches more than one agent also admits those other agents. Whoever can start or message an agent’s sessions uses its access.
* **An MCP server can use or pass on each token that it receives.** It can write one into a tool result, which [joins the session history](https://platform.claude.com/docs/en/managed-agents/self-hosted-data-and-access#grants-and-access-tokens). List only MCP servers whose operator you trust.
* **Whoever holds the signing key can sign as any agent.** A leaked key works until every authorization server drops it.

## Set up your server

Do these steps as the server’s operator, once for each MCP server.

<Warning>
  Anyone who can save an agent or start a session can have your server send MCP requests to any path on allowed hosts and ports.
</Warning>

The `urls` setting doesn’t limit these MCP requests, so never allow a port where a service trusts requests from your network. Before step 3, have both owners in step 1 confirm that no port needed for grants has such a service. If either can’t confirm it, these steps don’t cover your case, so stop. For other ways to protect that service, see the [documentation in your release’s archive](https://platform.claude.com/docs/en/managed-agents/self-hosted#where-to-start).

<Steps>
  <Step title="Have the other owners set up their servers">
    Have the owners of the authorization server and the MCP server follow [Accept workload authorization grants](https://platform.claude.com/docs/en/managed-agents/self-hosted/accept-workload-authorization-grants).
  </Step>

  <Step title="Check that these steps fit your server">
    List agents through the API. Then find that call’s `request` line for `/v1/agents` in a server’s `info`-level log. Continue only if the line has status `200` and no `workspace` field. If the line is missing or has another status, fix the call or the log level, and try again. If the line has a `workspace` field, these steps can open other hosts, so stop. For that case, see the rules for `config.mcp.allowed_hostnames` in the [documentation in your release’s archive](https://platform.claude.com/docs/en/managed-agents/self-hosted#where-to-start).
  </Step>

  <Step title="Allow the hosts and list the authorization server">
    In the [settings file](https://platform.claude.com/docs/en/managed-agents/self-hosted/configuration-reference#where-settings-go), allow the host and port of the MCP server, the authorization server, and its token endpoint. Then, [list the authorization server](https://platform.claude.com/docs/en/managed-agents/self-hosted/configuration-reference#workload-authorization-grant-settings):

    ```yaml
    mcp:
      allowed_hostnames:
        # Keep your other entries here
        - mcp.example.com:443
        # The issuer URL and the token endpoint share this host
        - login.example.com:443
    agent_identity:
      # Keep your own issuer and signing key settings here
      wag:
        authorization_servers:
          - issuer: https://login.example.com
            # client_id: cma-deployment-1  # If it requires a client
            urls:
              # With Keycloak, list only one MCP server's full URL
              - https://mcp.example.com/tickets
    ```

    Keep each token endpoint out of `agent_identity.direct.audiences`, because an MCP server could offer an agent token there as a grant.
  </Step>

  <Step title="Check all host entries">
    Check each entry for these cases:

    * **No port:** It allows every port, so name each port in use instead.
    * **A new private host:** If you control its DNS records, list its name under [`mcp.private_hostnames`](https://platform.claude.com/docs/en/managed-agents/self-hosted/mcp-servers#private-addresses) too. Leave the port out.
    * **`CMA_MCP__ALLOWED_HOSTNAMES` is set, even empty:** It overrides the file, so [change the variable](https://platform.claude.com/docs/en/managed-agents/self-hosted/configuration-reference#pass-a-credential-to-the-compose-stack) too.
  </Step>

  <Step title="Restart your servers">
    [Restart your servers](https://platform.claude.com/docs/en/managed-agents/self-hosted/configuration-reference#apply-a-change-to-the-settings-file). Each server must log your `mcp.allowed_hostnames` list, `workload authorization grants are signed`, and `cma-server listening`.
  </Step>
</Steps>
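
Parts of steps 2, 4, and 5 can be scripted. The following minimal sketch makes the `/v1/agents` call, finds entries with no port, detects the override variable, and finds missing startup messages. All function names and the `server.log` file name are hypothetical. The sketch assumes API key authentication and a log saved as a text file.

```bash
# Step 2: make the call whose request line you then look for in the log.
# Assumption: API key authentication, and only the managed-agents beta.
list_agents() {
  curl -sS --fail-with-body "$ANTHROPIC_BASE_URL/v1/agents" \
    -H "x-api-key: $ANTHROPIC_API_KEY" \
    -H "anthropic-version: 2026-10-21" \
    -H "anthropic-beta: managed-agents-2026-04-01"
}

# Step 4: print each entry that doesn't end in ":<digits>".
entries_without_port() {
  local entry port
  for entry in "$@"; do
    port=${entry##*:} # Equals the whole entry if it has no colon
    case $port in
      "$entry" | '' | *[!0-9]*) echo "$entry" ;;
    esac
  done
}

# Step 4: succeeds if the variable is set in this environment, even if empty.
override_is_set() {
  [ -n "${CMA_MCP__ALLOWED_HOSTNAMES+set}" ]
}

# Step 5: print each fixed startup message that the log file lacks.
missing_startup_lines() {
  local text
  for text in 'workload authorization grants are signed' 'cma-server listening'; do
    grep -qF -- "$text" "$1" || echo "$text"
  done
}

entries_without_port mcp.example.com:443 login.example.com # Prints login.example.com

# Example, with a hypothetical log file:
# missing_startup_lines server.log
```

Run `override_is_set` in the environment that starts the server, because a variable in your own shell says nothing about the server’s. Read the `request` line and the logged `mcp.allowed_hostnames` list yourself.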

## Give an agent access

Do these steps as the agent’s developer, for each agent that calls the MCP server.

<Steps>
  <Step title="Declare the MCP server">
    [Declare the MCP server on the agent](https://platform.claude.com/docs/en/managed-agents/mcp-connector#declare-mcp-servers-on-the-agent), not the session, with its toolset, its exact URL, and no `auth` field.
  </Step>

  <Step title="Have the authorization server allow the agent">
    Have the authorization server allow the IDs of the agent and each [subagent that calls the MCP server](https://platform.claude.com/docs/en/managed-agents/multiagent-orchestration#connect-agents-to-mcp-servers), for this MCP server and scope.
  </Step>

  <Step title="Create a vault and add the credential">
    [Create a vault](https://platform.claude.com/docs/en/managed-agents/vaults#create-a-vault), and add a `wag` credential. The credential’s `scope` is a space-separated list. If you leave out `scope`, the authorization server’s rules set the access. With Keycloak, always set it.

    <CodeGroup exclude="python, typescript, csharp, go, java, php, ruby">
      <CodeGroupItem>
        With [single sign-on](https://platform.claude.com/docs/en/managed-agents/self-hosted/configure#single-sign-on), replace the `x-api-key` header with `Authorization: Bearer <token>`.

        ```bash cURL
        curl -sS --fail-with-body "$ANTHROPIC_BASE_URL/v1/vaults/vlt_011CZkZDLs7fYzm3hXhGLUvx/credentials" \
          -H "x-api-key: $ANTHROPIC_API_KEY" \
          -H "anthropic-version: 2026-10-21" \
          -H "anthropic-beta: managed-agents-2026-04-01,self-hosted-2026-12-01" \
          -H "content-type: application/json" \
          -d '{
            "display_name": "Tickets",
            "auth": {
              "type": "wag",
              "mcp_server_url": "https://mcp.example.com/tickets",
              "scope": "tickets:read"
            }
          }'
        ```
      </CodeGroupItem>

      <CodeGroupItem>
        Pass `auth` in the `--auth` flag, because some `ant` releases drop `scope` from standard input with no error. The `--beta` flag replaces the default beta, so name both.

        ```bash CLI
        ant beta:vaults:credentials create \
          --vault-id vlt_011CZkZDLs7fYzm3hXhGLUvx \
          --display-name Tickets \
          --beta managed-agents-2026-04-01,self-hosted-2026-12-01 \
          --auth '{type: wag, mcp_server_url: "https://mcp.example.com/tickets", scope: "tickets:read"}'
        ```
      </CodeGroupItem>
    </CodeGroup>

    Only this request needs the `self-hosted-2026-12-01` beta.
  </Step>

  <Step title="Check the response">
    If the scope or tenant that you sent is missing or `null` in the response, delete the credential and add it again as in step 3.
  </Step>
</Steps>
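
The check in step 4 can be sketched as a comparison between what you sent and what came back. This sketch assumes that the response repeats `scope` as a JSON string under the same name. The `field_kept` helper and the sample responses are hypothetical.

```bash
# Hypothetical helper: reads JSON on standard input and succeeds if the first
# line with string field $1 holds exactly the value $2.
# A missing field or a null value yields an empty string, so the check fails.
field_kept() {
  local got
  got=$(sed -n "s/.*\"$1\"[[:space:]]*:[[:space:]]*\"\([^\"]*\)\".*/\1/p" | head -n 1)
  [ "$got" = "$2" ]
}

# Hypothetical responses, trimmed to the part that matters here.
kept='{"auth": {"type": "wag", "scope": "tickets:read"}}'
dropped='{"auth": {"type": "wag", "scope": null}}'

for response in "$kept" "$dropped"; do
  if printf '%s\n' "$response" | field_kept scope tickets:read; then
    echo "scope kept"
  else
    echo "scope lost: delete the credential and add it again"
  fi
done
```

The match is exact, so a response that lists several scopes in another order fails the check. For anything beyond a quick look, use a JSON parser.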

## Check the result

Before agents rely on the grant, run these tests in order:

1. [Start a session with only this vault](https://platform.claude.com/docs/en/managed-agents/vaults#reference-the-vault-at-session-creation), ask the agent to use an MCP tool, and [confirm the tool call](https://platform.claude.com/docs/en/managed-agents/events-and-streaming#confirm-a-tool-call) if it waits. The [session’s events](https://platform.claude.com/docs/en/managed-agents/events-and-streaming#list-past-events) must have an `agent.mcp_tool_result` event with the tool’s answer.
2. Repeat with no vault. A `session.error` event must show `no credential is stored` for this MCP server’s entry.
3. Repeat with an agent that the authorization server doesn’t know. Use the same MCP server entry and vault.
4. Repeat with the allowed agent and a test vault. The test vault’s credential must differ only by adding an existing scope that the agent can’t have.
5. Find the session IDs of steps 3 and 4 in your servers’ logs. Each must show a `cause` of `grant_refused` and an `answer` of `invalid_grant` (step 3) or `invalid_scope` (step 4). Otherwise, step 4 passes only if the authorization server’s administrator confirms that the token for that session was issued without that scope.

If a step fails, fix the cause, wait 5 minutes, and repeat every step in new sessions before agents rely on the grant. For other failures or private certificate authorities, see the [documentation in your release’s archive](https://platform.claude.com/docs/en/managed-agents/self-hosted#where-to-start).

The [validation endpoint for OAuth credentials](https://platform.claude.com/docs/en/api/beta/vaults/credentials/mcp_oauth_validate) can’t test a `wag` credential, so it returns a `400` error.

If the credential replaces another, revoke the earlier secret where it was issued once nothing uses it, and delete its credential. [Archiving can leave a secret stored](https://platform.claude.com/docs/en/managed-agents/self-hosted/differences#vault-credentials).

## Stop an agent’s access

<Warning>
  If you delete or archive the `wag` credential or its vault, running sessions call the MCP server with another credential or none.
</Warning>

Leave the credential and its vault in place. An issued token can work until it expires, even if it’s revoked. Your servers reuse a session’s token until it nears expiry, for an hour at most. Until then, that session can miss changes at the authorization server. These steps stop the agent, but not its author, who can still use other allowed agents:

1. Remove the MCP server’s entries and toolsets from the agent and from each subagent that any of its versions lists. New calls under the grant then fail. A call that’s already running can still finish.
2. Have the authorization server refuse the agent and those subagents, and revoke their tokens.
3. [Restart your servers](https://platform.claude.com/docs/en/managed-agents/self-hosted/configuration-reference#apply-a-change-to-the-settings-file). Until all of them have restarted, a token that a server still holds works again if the MCP server’s entry comes back.
4. Revoke any other vault credential for that MCP server where it was issued.
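
To spot an entry that step 1 missed, you can search saved agent records for the MCP server’s URL. This minimal sketch assumes that you saved the API’s JSON record of the agent and of each subagent, one file each. The `files_with_server` helper and the file names are hypothetical.

```bash
# Hypothetical helper: files_with_server <MCP server URL> <JSON file>...
# Prints each file that still holds the URL as a complete JSON string.
files_with_server() {
  local url="$1" file
  shift
  for file in "$@"; do
    # JSON allows "\/" for "/", so undo that escape before the search.
    if sed 's#\\/#/#g' "$file" | grep -F -- "\"$url\"" >/dev/null; then
      echo "$file"
    fi
  done
}

# Example, with hypothetical saved records:
# files_with_server https://mcp.example.com/tickets agent.json subagent-*.json
```

The search finds only the URL, so check the toolsets separately.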

## Special cases

### If the signing key leaks

To cut off a leaked key, follow these steps:

1. Right away, follow each leak rule under [Set up the issuer](https://platform.claude.com/docs/en/managed-agents/self-hosted/agent-identity#set-up-the-issuer). The receivers in those rules include authorization servers.
2. Have each authorization server revoke your agents’ tokens. Revoked tokens can work until expiry.

### If you upgrade

[Before you upgrade](https://platform.claude.com/docs/en/managed-agents/self-hosted/upgrade#before-you-upgrade), check the new release’s `CHANGELOG.md` for changes to grants. Tell each authorization server’s administrator about them.

### If you roll back an upgrade

Before you [roll back an upgrade](https://platform.claude.com/docs/en/managed-agents/self-hosted/roll-back), save the API’s record of each active `wag` credential. Use a caller that can read every vault, such as an `admin`. For the full steps, see the [documentation in the archive](https://platform.claude.com/docs/en/managed-agents/self-hosted#where-to-start) of the release that you’re leaving. A 0.17 or earlier release lacks grants and can’t start if `agent_identity.wag` is set. A release that lacks `client_id` under that setting can’t start if `client_id` is set.
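
The 0.17 rule can be sketched as a check to run before you start the old release. The sketch assumes numeric `major.minor` version numbers and a block-style YAML settings file like the one on this page. The function names and the `settings.yaml` file name are hypothetical.

```bash
# Hypothetical helper: succeeds for release 0.17 or earlier.
# Assumption: the version starts with numeric major.minor parts.
release_lacks_grants() {
  local version="${1#v}" major minor
  major=${version%%.*}
  minor=${version#*.}
  minor=${minor%%.*}
  [ "$major" -eq 0 ] && [ "$minor" -le 17 ]
}

# Hypothetical helper: succeeds if the file has an indented "wag:" key.
sets_wag() {
  grep -Eq '^[[:space:]]+wag:' "$1"
}

# Warns about a release and settings file pair that can't start.
check_rollback() {
  if release_lacks_grants "$1" && sets_wag "$2"; then
    echo "remove agent_identity.wag before you start release $1"
  fi
}

# Example, with a hypothetical file name:
# check_rollback 0.17 settings.yaml
```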

<Warning>
  A restore can remove a `wag` credential. Sessions then call its MCP server with another credential or none.
</Warning>

In any case, keep to these rules:

* Leave each credential whose record you saved, and its vault, in place, even if an error says to delete the credential.
* For a 0.17 or earlier release, have clients stop sending the `self-hosted-2026-12-01` beta. That release refuses it on environment and skill requests.
* The old release’s files can bring back access that you removed and an earlier [signing key](https://platform.claude.com/docs/en/managed-agents/self-hosted/agent-identity#set-up-the-issuer). Repeat those access removals and key changes in the files before you start the old release.
* Keep each authorization server’s issuer URL and token endpoint out of the old release’s `agent_identity.direct.audiences`. An MCP server could otherwise offer an agent token there as a grant.
* Keep the host of each `wag` credential and authorization server out of the old release’s `mcp` lists and `CMA_MCP__ALLOWED_HOSTNAMES`. If a server can’t start because another setting lists those hosts, remove them and any emptied entry there too.
* On a release with grants, set `agent_identity.wag`, and replace each missing or changed credential as in [Give an agent access](https://platform.claude.com/docs/en/managed-agents/self-hosted/workload-authorization-grants#give-an-agent-access). After a restore, also repeat each deletion that you made after the backup, and [stop an agent’s access](https://platform.claude.com/docs/en/managed-agents/self-hosted/workload-authorization-grants#stop-an-agents-access) again if you had stopped it. Only then put back the hosts and entries that you removed under the previous rule.
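
To find hosts that the old release must not list, you can search its settings file and the override variable. This minimal sketch matches each host by its full name, because `mcp.allowed_hostnames` lists exact hostnames. The `report_hosts` helper and the `old-settings.yaml` file name are hypothetical.

```bash
# Hypothetical helper: report_hosts <settings file> <host>...
# Prints each matching line of the file with its line number, and each host
# that CMA_MCP__ALLOWED_HOSTNAMES names in this environment.
report_hosts() {
  local file="$1" host
  shift
  for host in "$@"; do
    # A host with no match in the file isn't an error.
    grep -inF -- "$host" "$file" || true
    case ${CMA_MCP__ALLOWED_HOSTNAMES:-} in
      *"$host"*) echo "CMA_MCP__ALLOWED_HOSTNAMES: $host" ;;
    esac
  done
}

# Example, with a hypothetical file name:
# report_hosts old-settings.yaml mcp.example.com login.example.com
```

The search covers the whole file, so it also reports an issuer URL or token endpoint on those hosts under `agent_identity.direct.audiences`. Review each match by hand.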
