---
title: Restore a database backup
url: https://platform.claude.com/docs/en/managed-agents/self-hosted/restore-a-backup
description: Replace the database of a self-hosted Claude Managed Agents deployment with a backup and start the release that the backup came from.
---

<Note>
  To request access to self-hosted Claude Managed Agents, contact your Anthropic account team. If you belong to a Claude Console organization that already has access, [sign in to the Claude Console](https://platform.claude.com) and switch to that organization. Then reload this page.
</Note>

## Who needs to restore a backup

Restore a backup when you [roll back an upgrade](https://platform.claude.com/docs/en/managed-agents/self-hosted/roll-back) of self-hosted Claude Managed Agents and the old release refuses the migrated database.

You can also restore without changing releases. In that case, “old” and “new” in these steps both mean the release that you run.

<Warning>
  A restore discards everything that clients have written since the backup started.
</Warning>

A restore affects your agents’ work in these ways:

* **Workspace files:** Sessions created since the backup lose their `/workspace` files unless you [copy the files](https://platform.claude.com/docs/en/managed-agents/self-hosted/restore-a-backup#copy-files).
* **Files API outputs:** Outputs written after the backup are lost, so [download the outputs that you need](https://platform.claude.com/docs/en/managed-agents/self-hosted/files#download-outputs) while the new release is still running.
* **Unfinished turns:** Turns that were unfinished when you took the backup run again, so their tool calls can repeat.

A restore also lifts agent pauses applied after the backup, including those from risk detection. Unless you’re sure that no agent was paused and no sandbox was force-stopped since the backup, follow [Keep a pause through a database restore](https://platform.claude.com/docs/en/managed-agents/self-hosted/keep-a-pause-through-a-database-restore). That page sends you back here for the restore steps.

If you use workload authorization grants, a restore can remove their credentials. Read the [rollback rules for grants](https://platform.claude.com/docs/en/managed-agents/self-hosted/workload-authorization-grants#if-you-roll-back-an-upgrade) first.

## Before you begin

To restore a backup, you need the following:

* **The backup and its backup key:** You created both when you [backed up the database](https://platform.claude.com/docs/en/managed-agents/self-hosted/upgrade#back-up-the-database). In the commands, replace `cma_server-<old-version>.dump.age` and `cma-backup.agekey` with their paths.
* **`age`:** The commands that load the backup decrypt it with the [`age` encryption tool](https://age-encryption.org). Use version 1.4.0 or later.
* **The old release’s archive and settings:** If you haven’t already, [prepare the old release’s files](https://platform.claude.com/docs/en/managed-agents/self-hosted/roll-back#prepare-the-old-files) and [turn off idle cleanup](https://platform.claude.com/docs/en/managed-agents/self-hosted/roll-back#turn-off-idle-cleanup).
* **Disk space for two databases:** Your current database stays until you delete it.
* **A database administrator login, if you deploy on Kubernetes:** You use it to create, rename, and delete databases.
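
You can check the `age` version before you start. This is a minimal sketch: the function name `age_is_recent` is hypothetical, and it assumes that `age --version` prints a version such as `v1.4.0` and that your `sort` supports `-V`.

```bash
# Hypothetical helper: succeeds if the installed age is 1.4.0 or later.
age_is_recent() {
  local min=1.4.0 have
  have=$(age --version) || return 1
  have=${have#v}   # Assumption: the version can have a leading "v".
  # Reject output that isn't a version number, such as a development build label.
  case $have in [0-9]*) ;; *) return 1 ;; esac
  # If the minimum sorts first, the installed version is equal or newer.
  [ "$(printf '%s\n%s\n' "$min" "$have" | sort -V | head -n 1)" = "$min" ]
}
```

For example, run `age_is_recent || echo "Upgrade age first"`.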

## Load the backup into a second database

Stop your clients and any workers that you started yourself. Then, load the backup into a second database so that a failed load can’t harm your current one.

By default, any PostgreSQL role can connect to a new database and read its live session text. If your current database restricts `CONNECT` or has default privileges, apply the same settings to the second database right after you create it.
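
As one example of such a setting, this sketch limits `CONNECT` to a single role. The function name `restrict_connect` is hypothetical, and the sketch assumes that your current database allows only that one role. Adjust the statements to match your own grants.

```bash
# Hypothetical helper: allows only one role to connect to a database.
# Arguments: administrator connection string, database name, role name.
restrict_connect() {
  local conn=$1 db=$2 role=$3
  # psql expands :"name" as a quoted identifier when it reads SQL from stdin.
  psql "$conn" -v ON_ERROR_STOP=1 -v db="$db" -v role="$role" <<'SQL'
REVOKE CONNECT ON DATABASE :"db" FROM PUBLIC;
GRANT CONNECT ON DATABASE :"db" TO :"role";
SQL
}
```

To see what your current database uses, run `\l <database>` in `psql` for its access privileges, and run `\ddp` while connected to it for its default privileges.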

<Tabs>
  <Tab title="Kubernetes">
    1. Find your connection string, which names `<database>` and `<role>`, in `migrate.database.url` in the server values file. If that isn’t set, use `database.url`. Leave out any password, because the command prompts for it. Point any certificate path at a copy on this machine.

    2. Connect to the `postgres` database as a database administrator and create the second database:

       ```sql
       CREATE DATABASE <database>_restored OWNER <role>;
       ```

    3. Load the backup with a `pg_restore` that has the same major version as your database server. In the connection string, change the database to `<database>_restored`.

       ```bash
       age -d -i cma-backup.agekey cma_server-<old-version>.dump.age \
         | PGSSLMODE=require pg_restore -d '<connection-string-for-restored-database>' --no-owner --exit-on-error
       ```

    If you get an error, fix its cause, run `DROP DATABASE <database>_restored;`, and repeat steps 2 and 3.
  </Tab>

  <Tab title="Docker Compose">
    Set up the terminal where you run Compose commands:

    * Run `unset ANTHROPIC_BASE_URL ANTHROPIC_API_KEY ANTHROPIC_AUTH_TOKEN`. Otherwise, Compose passes their values to your server, which uses them for model calls.
    * If your stack uses extra Compose files, list every file in `COMPOSE_FILE`, including `docker-compose.yml` and any `docker-compose.override.yml`. For example, run `export COMPOSE_FILE=docker-compose.yml:docker-compose.egress.yml`.
    * If your stack has a custom project name, export it as `COMPOSE_PROJECT_NAME`.

    Use this terminal for every `docker compose` command in the restore. To leave only the database running, follow these steps:

    1. Run `unset CMA_SANDBOX_WORKSPACE_KEEP`, because a value in your terminal can turn idle cleanup back on.
    2. Run `docker compose down` in the Compose directory where you last started the stack. After a failed redeploy, that’s the old Compose directory.
    3. Go to the old Compose directory and stay there for the rest of the restore.
    4. Start the database with `docker compose up -d --wait postgres`.

    Create the second database and load the backup into it. Leave `$POSTGRES_USER` and `$POSTGRES_DB` as they are, because the container sets them.

    ```bash
    docker compose exec -T postgres sh -c 'psql -U "$POSTGRES_USER" -d postgres \
        -c "DROP DATABASE IF EXISTS ${POSTGRES_DB}_restored" -c "CREATE DATABASE ${POSTGRES_DB}_restored"' \
      && age -d -i cma-backup.agekey cma_server-<old-version>.dump.age \
      | docker compose exec -T postgres sh -c 'pg_restore -U "$POSTGRES_USER" -d "${POSTGRES_DB}_restored" --no-owner --exit-on-error'
    ```

    A successful load prints `DROP DATABASE` and `CREATE DATABASE` with no error after them. On the first run, a notice that the second database doesn’t exist is expected. If you get an error, fix its cause and run the command again.

    Until you swap the databases, you can return to the new release. To do so, run `docker compose down` in the old Compose directory and then `docker compose up --build -d` in the new one.
  </Tab>
</Tabs>
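
On Kubernetes, you can compare the major versions of `pg_restore` and your database server before you load the backup. This is a minimal sketch: the function name `same_major_version` is hypothetical, and it assumes PostgreSQL 10 or later and a `psql` on the same machine.

```bash
# Hypothetical helper: succeeds if pg_restore and the server share a major version.
same_major_version() {
  local conn=$1 client server
  # "pg_restore (PostgreSQL) 16.2" becomes "16".
  client=$(pg_restore --version | sed -E 's/^[^0-9]*([0-9]+).*/\1/')
  server=$(psql "$conn" -Atc 'SHOW server_version_num') || return 1
  # Assumption: PostgreSQL 10 or later, where 160002 / 10000 is the major version.
  server=$((server / 10000))
  echo "pg_restore $client, server $server"
  [ "$client" = "$server" ]
}
```

Pass it the same connection string that you give to `pg_restore`.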

## Swap the databases

Give the restored database your current database’s name so that your connection settings keep working. The current database stays on disk with `_upgraded` added to its name.

<Tabs>
  <Tab title="Kubernetes">
    If a tool such as Argo CD manages your deployment, turn off its automated sync. Otherwise, it can undo your changes and restart what you stop. Leave sync off until everything runs again and the tool’s source matches what you deployed.

    Set `$server` to the name of your server’s Deployment:

    ```bash
    server=$(kubectl -n cma-server get deployment -l anthropic.com/role=server -o jsonpath='{.items[*].metadata.name}')
    echo "$server"
    ```

    If the output is empty, check that `kubectl` points to the right cluster.

    Stop the sandboxes and servers before you swap. Otherwise, sessions created since the backup can lose their files before you copy them:

    1. Stop the dispatcher, which manages sandboxes, and end the sandbox pods. For each environment, run these commands with its namespace after `-n`:

       ```bash
       kubectl -n cma scale deployment cma-dispatcher --replicas=0
       kubectl -n cma wait --for=delete pod -l anthropic.com/role=dispatcher \
         --field-selector=status.phase=Running --timeout=2m
       kubectl -n cma delete pod -l anthropic.com/role=sandbox
       ```

    2. Stop your servers:

       ```bash
       kubectl -n cma-server scale "deployment/$server" --replicas=0
       kubectl -n cma-server wait --for=delete pod -l anthropic.com/role=server --timeout=90s
       ```

    3. Connect to the `postgres` database as a database administrator and rename both databases:

       ```sql
       ALTER DATABASE <database> RENAME TO <database>_upgraded;
       ALTER DATABASE <database>_restored RENAME TO <database>;
       ```

       If a database is in use, close the connections that `pg_stat_activity` lists, such as a connection pooler’s. Then, rerun each statement that failed.

    4. Connect to `<database>` as `<role>` and run `ANALYZE;` to rebuild the statistics that PostgreSQL plans queries with. You can ignore warnings about system tables.
  </Tab>

  <Tab title="Docker Compose">
    1. Rename both databases:

       ```bash
       docker compose exec -T postgres sh -c 'psql -U "$POSTGRES_USER" -d postgres \
           -c "ALTER DATABASE $POSTGRES_DB RENAME TO ${POSTGRES_DB}_upgraded" \
           -c "ALTER DATABASE ${POSTGRES_DB}_restored RENAME TO $POSTGRES_DB"'
       ```

    2. Rebuild the statistics that PostgreSQL plans queries with:

       ```bash
       docker compose exec -T postgres sh -c 'psql -U "$POSTGRES_USER" -d "$POSTGRES_DB" -c ANALYZE'
       ```
  </Tab>
</Tabs>
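
If a rename fails because a database is in use, a query on `pg_stat_activity` shows who is connected. This is a minimal sketch: the function name `list_connections` is hypothetical, and it assumes an administrator connection string for the `postgres` database.

```bash
# Hypothetical helper: lists connections to a database and its _restored copy.
# Arguments: administrator connection string, current database name.
list_connections() {
  local conn=$1 db=$2
  # psql expands :'name' as a quoted string when it reads SQL from stdin.
  psql "$conn" -v db="$db" -v restored="${db}_restored" <<'SQL'
SELECT pid, datname, usename, application_name, client_addr, state
  FROM pg_stat_activity
  WHERE datname IN (:'db', :'restored');
SQL
}
```

Close the connections at the client that opened them where you can, because a connection pooler might reconnect if you end them from the database side.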

## Revoke outdated credentials

The restored database holds the secrets that you had when you took the backup, and your server can use them as soon as it starts. If you’ve replaced or removed a vault credential since then, revoke the earlier one at the service that issued it.

The database also holds the key that signs workers’ tokens. If you’ve replaced that key since the backup, delete the restored one so that your server creates a new key when it starts:

<Tabs>
  <Tab title="Kubernetes">
    Connect to `<database>` as `<role>` and run this statement:

    ```sql
    DELETE FROM store_config WHERE key = 'worker_token_key';
    ```
  </Tab>

  <Tab title="Docker Compose">
    Run this command in the old Compose directory:

    ```bash
    echo "DELETE FROM store_config WHERE key = 'worker_token_key';" \
      | docker compose exec -T postgres sh -c 'psql -U "$POSTGRES_USER" -d "$POSTGRES_DB"'
    ```
  </Tab>
</Tabs>

## Stop schedules and workflows

A backup taken on 0.20.0 or later can hold work that resumes as soon as a server starts. If your backup is from an earlier release, skip this section.

### Pause scheduled deployments

[Scheduled deployments](https://platform.claude.com/docs/en/managed-agents/self-hosted/scheduled-deployments) run on the schedules in the backup, even if someone archived, paused, or edited them after you took it. To prevent that, pause them all:

<Tabs>
  <Tab title="Kubernetes">
    Connect to `<database>` as `<role>` and run this statement:

    ```sql
    UPDATE deployments SET paused = TRUE, next_run_at = NULL
      WHERE archived_at IS NULL AND NOT paused RETURNING id;
    ```
  </Tab>

  <Tab title="Docker Compose">
    Run this command in the old Compose directory:

    ```bash
    docker compose exec -T postgres sh -c 'psql -U "$POSTGRES_USER" -d "$POSTGRES_DB" \
        -c "UPDATE deployments SET paused = TRUE, next_run_at = NULL WHERE archived_at IS NULL AND NOT paused RETURNING id"'
    ```
  </Tab>
</Tabs>

Save the output, which lists the IDs that you paused.
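
The statement returns each ID only once, because a second run finds nothing left to pause. This sketch runs the same statement and writes the IDs straight to a file. The function name `pause_deployments` and the file name are hypothetical, and it assumes a connection string for `<database>` as `<role>`.

```bash
# Hypothetical helper: pauses the deployments and records their IDs, one per line.
# Arguments: connection string, output file.
pause_deployments() {
  local conn=$1 out=$2
  # -A and -t print bare values, and -q drops the "UPDATE n" status line.
  # Appending keeps the first run's IDs if you run the function again.
  psql "$conn" -Atq -c 'UPDATE deployments SET paused = TRUE, next_run_at = NULL
    WHERE archived_at IS NULL AND NOT paused RETURNING id' >> "$out"
}
```

For example, run `pause_deployments '<connection-string>' paused-deployments.txt` in place of the statement. With Docker Compose, adding `| tee -a paused-deployments.txt` to the end of the command keeps a copy of its output.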

### End workflow runs

Your server resumes every [dynamic workflow](https://platform.claude.com/docs/en/managed-agents/self-hosted/dynamic-workflows) run that was open when you took the backup, so a run can repeat its actions. End any run that must not continue. The [documentation in the new archive](https://platform.claude.com/docs/en/managed-agents/self-hosted#where-to-start) shows how to list and end runs with `cma-server sched` while no server is running.

## Start the old server

If you’ve rotated the encryption key since the backup, your server needs both keys in its Secret or `.env`. Set `CMA_STORE__CREDENTIALS_ENCRYPTION_KEY` to the newest key and `CMA_STORE__CREDENTIALS_ENCRYPTION_KEYS_RETIRING` to the key that your server had when you took the backup.
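
In a `.env` file, the two settings might look like this sketch. The values are placeholders.

```bash
# Placeholder: the newest encryption key.
CMA_STORE__CREDENTIALS_ENCRYPTION_KEY="<newest-key>"
# Placeholder: the key that the server had when you took the backup.
CMA_STORE__CREDENTIALS_ENCRYPTION_KEYS_RETIRING="<key-at-backup-time>"
```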

Start the server without its sandboxes so that you can correct the restored records first. If the old release is earlier than 0.16.0, use its [earlier service and command names](https://platform.claude.com/docs/en/managed-agents/self-hosted/upgrade/special-cases#object-names) from here on.

<Tabs>
  <Tab title="Kubernetes">
    If you use autoscaling, the usual `helm upgrade` doesn’t start stopped servers. To start them, follow the two steps in [Autoscaled servers](https://platform.claude.com/docs/en/managed-agents/self-hosted/upgrade/special-cases#autoscaling).

    From the old archive’s top directory, deploy only the server chart:

    ```bash
    helm upgrade cma-server kubernetes/server/chart --namespace cma-server -f cma-server-values.yaml --wait
    ```

    If the command fails even though the servers are ready, [check the dispatcher’s environment key](https://platform.claude.com/docs/en/managed-agents/self-hosted/troubleshooting#if-the-key-check-fails), which might be newer than the backup.
  </Tab>

  <Tab title="Docker Compose">
    Start only the server’s service. If your stack uses `docker-compose.scale.yml`, add `lb` to the end of the command to start the load balancer too.

    ```bash
    docker compose up --build -d cma-server
    ```
  </Tab>
</Tabs>

## Redo later changes

Your agents, environments, vault credentials, and sessions are back as they were in the backup. So are the environment keys that workers authenticate with: keys that you revoked after the backup work again, and keys that you created after it are gone.

To bring these records up to date, first connect to your server:

<Tabs>
  <Tab title="Kubernetes">
    In the terminal where you set `$server`, forward the server’s port and leave the command running:

    ```bash
    kubectl -n cma-server port-forward --address 127.0.0.1 "svc/$server" 8400:8400
    ```

    In a second terminal, [point your client at your server](https://platform.claude.com/docs/en/managed-agents/self-hosted/call-the-api#point-your-client-at-your-server). Use that terminal from here on.
  </Tab>

  <Tab title="Docker Compose">
    In a second terminal, [point your client at your server](https://platform.claude.com/docs/en/managed-agents/self-hosted/call-the-api#point-your-client-at-your-server). Don’t run `docker compose` there, because it would pass your client’s variables to the server.
  </Tab>
</Tabs>

Then, correct the records in the second terminal:

1. Repeat the changes that you made after the backup. For example, if you had archived an agent, archive it again.

2. From the old archive’s top directory, list the keys of every environment. Pass each ID from `ant beta:environments list` as `-env`:

   ```bash
   echo "$ANTHROPIC_API_KEY" | ./cma-server-admin list-keys \
     -base-url http://127.0.0.1:8400 -env env_01595EKxaaTTGwwY3kyXdtbs \
     -key-file - -all
   ```

3. Revoke again each key that you revoked after the backup. Pass its ID as `-key-id`:

   ```bash
   echo "$ANTHROPIC_API_KEY" | ./cma-server-admin revoke-key \
     -base-url http://127.0.0.1:8400 -env env_01595EKxaaTTGwwY3kyXdtbs \
     -key-id etok_01AbCdEfGhIjKlMnOpQrStUv -key-file -
   ```

4. If a key that you created for your own workers is missing, create a new one and give it to those workers:

   ```bash
   echo "$ANTHROPIC_API_KEY" | ./cma-server-admin mint-key \
     -base-url http://127.0.0.1:8400 -env env_01595EKxaaTTGwwY3kyXdtbs -key-file -
   ```
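
If you have several environments, a loop can run the `list-keys` command from step 2 for each one. This is a minimal sketch: the function name `list_all_keys` is hypothetical, and it assumes that you copy the IDs from `ant beta:environments list` yourself.

```bash
# Hypothetical helper: lists the keys of each environment ID that you pass.
# Run it from the old archive's top directory, in the second terminal.
list_all_keys() {
  local env
  for env in "$@"; do
    echo "== $env"
    # "-key-file -" reads the API key from stdin, as in step 2.
    echo "$ANTHROPIC_API_KEY" | ./cma-server-admin list-keys \
      -base-url http://127.0.0.1:8400 -env "$env" -key-file - -all || return 1
  done
}
```

For example, run `list_all_keys <first-env-id> <second-env-id>`. The loop stops at the first failure so that you don’t miss an environment.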

## Copy the files that you need

For each session whose `/workspace` files you want to keep, save them to a `.tar` file. In a restore, the sessions at risk are those created since the backup. In a redeploy of 0.16.x or earlier, every session that ran after the upgrade is at risk, regardless of when it was created.

<Tabs>
  <Tab title="Kubernetes">
    1. List each sandbox with its session and creation time. Use the environment’s namespace after `-n`. On Google Kubernetes Engine (GKE), write `sandboxes` in place of `sandboxclaims`.

       ```bash
       kubectl -n cma get sandboxclaims -o 'custom-columns=NAME:.metadata.name,SESSION:.metadata.labels.anthropic\.com/session-id,SANDBOX:.status.sandbox.name,CREATED:.metadata.creationTimestamp'
       ```

    2. Set `$SANDBOX` to the name in the `SANDBOX` column (`NAME` on GKE) and copy its files:

       ```bash
       SANDBOX=<sandbox-name>
       kubectl -n cma exec "$SANDBOX" -c worker -- tar -C /workspace -cf - . > "$SANDBOX.tar"
       ```

    3. If `kubectl` finds no pod, install `jq` and copy the files through a temporary pod:

       ```bash
       kubectl -n cma get sandbox "$SANDBOX" -o json | jq --arg volume "workspace-$SANDBOX" '{
         apiVersion: "v1", kind: "Pod", metadata: {name: ("copy-" + $volume)},
         spec: (.spec.podTemplate.spec | {
           runtimeClassName, nodeSelector, tolerations, imagePullSecrets, securityContext,
           automountServiceAccountToken: false, restartPolicy: "Never", terminationGracePeriodSeconds: 1,
           containers: [.containers[] | select(.name == "worker") | {
             name: "copy", image, resources, securityContext, command: ["sleep", "3600"],
             volumeMounts: [.volumeMounts[] | select(.mountPath == "/workspace") | .readOnly = true]}],
           volumes: [{name: "workspace", persistentVolumeClaim: {claimName: $volume, readOnly: true}}]})}' \
         | kubectl -n cma create -f - &&
         kubectl -n cma wait "pod/copy-workspace-$SANDBOX" --for=condition=Ready --timeout=5m &&
         kubectl -n cma exec "copy-workspace-$SANDBOX" -- tar -C /workspace -cf - . > "$SANDBOX.tar"
       kubectl -n cma delete pod "copy-workspace-$SANDBOX"
       ```
  </Tab>

  <Tab title="Docker Compose">
    1. List the sessions’ volumes. Each `/workspace` volume is named `<project>-ws-<session-id>`.

       ```bash
       docker volume ls --filter label=cma-server.workspace=true
       ```

       To see when a volume was created, run `docker volume inspect <name>`.

    2. Copy a session’s files. Take `<project>` and `<session-id>` from its volume’s name:

       ```bash
       project=<project>
       session=<session-id>
       docker volume inspect "$project-ws-$session" >/dev/null &&
       docker run --rm --pull never --user 0 --entrypoint tar \
         --mount "type=volume,source=$project-ws-$session,target=/workspace,readonly" \
         "$project-sandbox" -C /workspace -cf - . > "workspace-$session.tar"
       ```
  </Tab>
</Tabs>
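
In a restore on Kubernetes, you can narrow the sandbox list to rows created since the backup started. This is a minimal sketch: the function name `created_since` is hypothetical, and it assumes that the last column holds a UTC timestamp such as `2025-01-31T12:00:00Z`.

```bash
# Hypothetical helper: keeps the header and rows created at or after a cutoff.
# Reads the sandbox list on stdin. Argument: cutoff in the same timestamp format.
created_since() {
  # Assumption: UTC timestamps in this format, which sort correctly as strings.
  LC_ALL=C awk -v cutoff="$1" 'NR == 1 || ($NF "") >= (cutoff "")'
}
```

Pipe the `kubectl get` output from step 1 into `created_since <backup-start-time>`. A sandbox’s creation time might not match its session’s, so treat the result as a starting point.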

Check that `tar -tf` lists the files that you expect. An agent wrote them, so treat them as untrusted. Unpack them in an empty directory and don’t run `git` there, even through an editor or shell prompt.
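
One way to make sure that the directory is empty is to create it as part of unpacking. This is a minimal sketch: the function name `unpack_workspace` is hypothetical, and it assumes a `tar` that supports `--no-same-owner` and `--no-same-permissions`, such as GNU tar.

```bash
# Hypothetical helper: unpacks a workspace archive into a new directory.
# Arguments: archive path, path of a directory that doesn't exist yet.
unpack_workspace() {
  local archive=$1 dir=$2
  # Stop if the archive can't be read to the end.
  tar -tf "$archive" > /dev/null || return 1
  # Without -p, mkdir fails if the directory exists, so the target is always empty.
  mkdir "$dir" || return 1
  # Don't take owners from the archive, and apply your umask to permissions.
  tar -C "$dir" -xf "$archive" --no-same-owner --no-same-permissions
}
```

These options don’t make the contents safe, so review the files before you open or run them.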

If you’re redeploying, return to [Redeploy the old release](https://platform.claude.com/docs/en/managed-agents/self-hosted/roll-back#deploy-the-old-release-again).

## Start the sandboxes

<Warning>
  This step permanently deletes the `/workspace` files of sessions created since the backup, even with idle cleanup off.
</Warning>

Start any workers that you stopped. Then, start the sandboxes:

<Tabs>
  <Tab title="Kubernetes">
    From the old archive’s top directory, deploy the sandbox chart, which restarts the dispatcher. Run this command for each environment with its own Helm release name, namespace, and sandbox values file:

    ```bash
    helm upgrade cma kubernetes/chart --namespace cma -f cma-values.yaml --wait
    ```
  </Tab>

  <Tab title="Docker Compose">
    In your first terminal, start the rest of the stack:

    ```bash
    docker compose up --build -d
    ```
  </Tab>
</Tabs>
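
With several environments on Kubernetes, a loop can run the same `helm upgrade` for each one. This is a minimal sketch: the function name `deploy_sandbox_charts` and the input format are hypothetical, and it assumes values file paths without spaces at either end.

```bash
# Hypothetical helper: deploys the sandbox chart once per input line.
# Assumed input format on stdin: <release> <namespace> <values-file>
deploy_sandbox_charts() {
  local release namespace values
  while read -r release namespace values; do
    [ -n "$release" ] || continue   # Skip blank lines.
    # /dev/null keeps helm from reading the remaining input lines.
    helm upgrade "$release" kubernetes/chart --namespace "$namespace" \
      -f "$values" --wait < /dev/null || return 1
  done
}
```

For example, put lines such as `cma cma cma-values.yaml` in a file named `environments.txt`. Then, from the old archive’s top directory, run `deploy_sandbox_charts < environments.txt`. List an environment only after you’ve copied the files that you need from it.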

## Check the result and clean up

Test the deployment and return it to service:

1. [Start a session](https://platform.claude.com/docs/en/managed-agents/self-hosted/call-the-api#start-a-session) and ask the agent to run a command.
2. If the command runs, start your clients again. Otherwise, keep them stopped and [troubleshoot your deployment](https://platform.claude.com/docs/en/managed-agents/self-hosted/troubleshooting).
3. Check when it’s safe to [turn idle cleanup back on](https://platform.claude.com/docs/en/managed-agents/self-hosted/roll-back#turn-idle-cleanup-back-on).
4. If you paused scheduled deployments, ask their creators to unpause the ones that they still want.
5. If the restored deployment uses the Files API, list the files whose contents are gone. Run `cma-server files audit` as the [documentation in the new archive](https://platform.claude.com/docs/en/managed-agents/self-hosted#where-to-start) shows.

The `_upgraded` database still holds what clients wrote between the backup and the restore. Deleting it is permanent, so wait until you’re sure that you don’t need those records.

<Tabs>
  <Tab title="Kubernetes">
    To delete it, connect to the `postgres` database as a database administrator and run this statement:

    ```sql
    DROP DATABASE <database>_upgraded;
    ```
  </Tab>

  <Tab title="Docker Compose">
    To delete it, run this command in the old Compose directory:

    ```bash
    docker compose exec -T postgres sh -c 'psql -U "$POSTGRES_USER" -d postgres -c "DROP DATABASE ${POSTGRES_DB}_upgraded"'
    ```
  </Tab>
</Tabs>

## Test a backup

To check a backup before you depend on it, load it into a second database and then delete that database. Your deployment keeps running, and the backup passes if it loads with no error.

<Warning>
  Don’t start a server on the second database. It would run the backup’s unfinished turns again and call your inference provider and MCP servers. If you use the [Files API](https://platform.claude.com/docs/en/managed-agents/self-hosted/files), it could also delete your stored files.
</Warning>

In the commands, replace `cma_server-<old-version>.dump.age` and `cma-backup.agekey` with the paths of your backup and its backup key.

<Tabs>
  <Tab title="Kubernetes">
    1. Find your connection string, which names `<database>` and `<role>`, in `migrate.database.url` in the server values file. If that isn’t set, use `database.url`. Leave out any password, because the command prompts for it. Point any certificate path at a copy on this machine.

    2. Connect to the `postgres` database as a database administrator and create the second database:

       ```sql
       CREATE DATABASE <database>_restored OWNER <role>;
       ```

    3. Load the backup with a `pg_restore` that has the same major version as your database server. In the connection string, change the database to `<database>_restored`.

       ```bash
       age -d -i cma-backup.agekey cma_server-<old-version>.dump.age \
         | PGSSLMODE=require pg_restore -d '<connection-string-for-restored-database>' --no-owner --exit-on-error
       ```

    If you get an error, fix its cause, run `DROP DATABASE <database>_restored;`, and repeat steps 2 and 3.

    When you’re done, delete the second database as the database administrator:

    ```sql
    DROP DATABASE <database>_restored;
    ```
  </Tab>

  <Tab title="Docker Compose">
    Leave the stack running and go to its Compose directory.

    Create the second database and load the backup into it. Leave `$POSTGRES_USER` and `$POSTGRES_DB` as they are, because the container sets them.

    ```bash
    docker compose exec -T postgres sh -c 'psql -U "$POSTGRES_USER" -d postgres \
        -c "DROP DATABASE IF EXISTS ${POSTGRES_DB}_restored" -c "CREATE DATABASE ${POSTGRES_DB}_restored"' \
      && age -d -i cma-backup.agekey cma_server-<old-version>.dump.age \
      | docker compose exec -T postgres sh -c 'pg_restore -U "$POSTGRES_USER" -d "${POSTGRES_DB}_restored" --no-owner --exit-on-error'
    ```

    A successful load prints `DROP DATABASE` and `CREATE DATABASE` with no error after them. On the first run, a notice that the second database doesn’t exist is expected. If you get an error, fix its cause and run the command again.

    When you’re done, delete the second database:

    ```bash
    docker compose exec -T postgres sh -c 'psql -U "$POSTGRES_USER" -d postgres -c "DROP DATABASE ${POSTGRES_DB}_restored"'
    ```
  </Tab>
</Tabs>
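
If you test backups often, the Kubernetes steps can be combined into one function that reports the result through its exit status. This is a minimal sketch: the function name `test_backup` and its arguments are hypothetical, and it assumes Bash.

```bash
# Hypothetical helper: creates, loads, and deletes <database>_restored.
# Arguments: administrator connection string, connection string for the
# restored database, database name, role, backup path, backup key path.
test_backup() (
  set -o pipefail   # A failed decryption also fails the load.
  admin=$1 restored=$2 db=$3 role=$4 backup=$5 key=$6

  # Stop if the database can't be created, such as when it already exists.
  echo 'CREATE DATABASE :"db" OWNER :"role";' \
    | psql "$admin" -v ON_ERROR_STOP=1 -v db="${db}_restored" -v role="$role" || exit 1

  status=0
  age -d -i "$key" "$backup" \
    | PGSSLMODE=require pg_restore -d "$restored" --no-owner --exit-on-error || status=$?

  # Delete the second database whether or not the load passed.
  echo 'DROP DATABASE :"db";' \
    | psql "$admin" -v ON_ERROR_STOP=1 -v db="${db}_restored"
  exit "$status"
)
```

The function never deletes a `_restored` database that it didn’t create. It also doesn’t repeat your `CONNECT` restrictions or default privileges, so add them after the `CREATE DATABASE` statement if you use them.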

## Next steps

<CardGroup cols={2}>
  <Card title="Upgrade self-hosted Claude Managed Agents" icon="arrows-clockwise" href="https://platform.claude.com/docs/en/managed-agents/self-hosted/upgrade">
    Upgrade again after you’ve fixed the problem.
  </Card>
</CardGroup>