---
title: Roll back an upgrade
url: https://platform.claude.com/docs/en/managed-agents/self-hosted/roll-back
description: Return a self-hosted Claude Managed Agents deployment to the release that it ran before an upgrade, with or without restoring the database backup.
---

<Note>
  To request access to self-hosted Claude Managed Agents, contact your Anthropic account team. If you belong to a Claude Console organization that already has access, [sign in to the Claude Console](https://platform.claude.com) and switch to that organization. Then reload this page.
</Note>

## Who needs to roll back

Roll back when an upgrade of self-hosted Claude Managed Agents causes a problem that you can’t fix. You return from the new release to the old release, the one that you ran before. If the upgrade itself failed, [troubleshoot the upgrade](https://platform.claude.com/docs/en/managed-agents/self-hosted/troubleshooting#upgrades) first, because you might be able to finish it.

If you use workload authorization grants, read the [rollback rules for grants](https://platform.claude.com/docs/en/managed-agents/self-hosted/workload-authorization-grants#if-you-roll-back-an-upgrade) before you continue. A rollback can lose the grants’ credentials or bring back access that you removed.

## Choose how to roll back

You can’t reverse an upgrade’s migration, so how you roll back depends on whether the old release can run on the migrated database.

| Method | Use when | Effect on your database |
| ----- | ----- | ----- |
| **Redeploy** the old release | The old release accepts the migrated database. | You keep every record. |
| **Restore** your backup | The old release refuses the migrated database. | You lose everything written since the backup started. |

If you aren’t sure, try a redeploy. An old release that refuses the database leaves it unchanged, so you can still restore.

<Warning>
  If you redeploy 0.16.x or earlier, sessions that the new release served can [fail or end after the rollback](https://platform.claude.com/docs/en/managed-agents/self-hosted/troubleshooting#sessions-fail-after-rollback) and can lose their `/workspace` files.
</Warning>

If your sandboxes run on Google Kubernetes Engine (GKE), return to 0.16.x or earlier only if the cluster is still on GKE 1.35. This restriction applies to both methods.

Releases 0.18.0 and earlier refuse the database after either of these events:

* An agent has started a [dynamic workflow](https://platform.claude.com/docs/en/managed-agents/self-hosted/dynamic-workflows) run, even one that failed. To prevent a first run, [set `workflows.enabled` to `false`](https://platform.claude.com/docs/en/managed-agents/self-hosted/dynamic-workflows#turn-off) now.
* All of your servers have had the `skills.store` setting at the same time, even if you removed it later.

Releases 0.17.0 and earlier can refuse the `self-hosted-2026-12-01` beta. If you return to one, remove that beta from your clients while they’re stopped.
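
The cutoffs in this section are easy to mix up, because some include a release and others stop just before one. This sketch lists the cautions that apply to the release that you’re returning to. It assumes plain `X.Y.Z` release numbers and a `sort` that supports `-V`. The `at_most` and `rollback_cautions` helpers are hypothetical.

```bash
# Hypothetical helper: succeeds when release $1 is the same as or older than release $2.
# Assumption: plain X.Y.Z numbers and a `sort` that supports -V.
at_most() {
  [ "$(printf '%s\n%s\n' "$1" "$2" | sort -V | head -n 1)" = "$1" ]
}

# Hypothetical helper: prints one line for each caution that applies to release $1.
rollback_cautions() {
  # "0.16.x or earlier" means any release older than 0.17.0.
  if ! at_most 0.17.0 "$1"; then
    echo "Sessions can fail or lose /workspace files, and GKE must still be on 1.35."
  fi
  if at_most "$1" 0.17.0; then
    echo "Remove the self-hosted-2026-12-01 beta from your clients."
  fi
  if at_most "$1" 0.18.0; then
    echo "Expect a restore after a dynamic workflow run or skills.store on all servers."
  fi
}

rollback_cautions 0.17.0
```

For 0.17.0, the sketch prints the beta line and the restore line. It covers only this section, and later steps have their own cutoffs.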

Check the new archive’s `CHANGELOG.md` for extra rollback work for each release that you’re going back from. Add that work to the next two steps, which both methods share.
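
A keyword search can give you a starting point in a long changelog. The search terms and the `find_rollback_notes` helper in this sketch are assumptions, because the changelog might use other wording.

```bash
# Hypothetical helper: prints numbered lines in file $1 that might mention a rollback.
# Assumption: the changelog uses one of these terms.
find_rollback_notes() {
  grep -n -i -E 'roll(s|ed|ing)?[ -]?back|downgrad|go(ing)? back' "$1" ||
    echo "No matches in $1. Read it in full."
}
```

Run `find_rollback_notes CHANGELOG.md` from the directory that holds the file, and then read the full entry around each match.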

## Prepare the old release’s files

If you’ve added settings since the upgrade, look up each one’s rollback steps in the [documentation in the new archive](https://platform.claude.com/docs/en/managed-agents/self-hosted#where-to-start). You have to undo some settings, such as TLS for the egress gateway, while the new release is still running. Record what you undo.

The old server can’t start with a setting from a later release, so go back to the files that it had before the upgrade:

<Tabs>
  <Tab title="Kubernetes">
    1. Save a copy of the new release’s values files, because repeating the upgrade overwrites them.
    2. Put the old server values file and each old sandbox values file in the top directory of the old release’s archive.
  </Tab>

  <Tab title="Docker Compose">
    1. Save a copy of `.env` and `compose.config.yaml` from the new Compose directory. Repeating the upgrade overwrites them, and they might hold your only copy of a secret.
    2. Open the same two files in the old Compose directory, where the stack ran before the upgrade.
  </Tab>
</Tabs>
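
The copies can contain secrets, so one way to do step 1 is to save them in a directory that only you can read. The `save_copies` helper in this sketch is hypothetical, and the destination directory is your choice.

```bash
# Hypothetical helper: copies each file after $1 into the private directory $1.
save_copies() {
  local dest="$1" file
  shift
  mkdir -p "$dest" && chmod 700 "$dest" || return 1
  for file in "$@"; do
    # Refuse to overwrite, so that files with the same name can't replace each other.
    if [ -e "$dest/$(basename "$file")" ]; then
      echo "Already saved: $file" >&2
      return 1
    fi
    # -p keeps the file's mode and timestamps.
    cp -p "$file" "$dest/" || return 1
  done
}
```

For example, run `save_copies ~/cma-rollback .env compose.config.yaml` in the new Compose directory. On Kubernetes, pass your values files, and use a separate destination for each environment whose files share a name.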

The old files can give back access that you took away later, so repeat these changes in them:

* **Sign-in issuers:** Replace `auth.issuers` with its current value. Otherwise, one person might be able to pass as another.
* **Removed access:** Remove any access that the new files don’t allow, such as a group’s role or an allowed host.
* **Replaced credentials:** Update each credential that you replaced during or after the upgrade.
* **Egress gateway:** If you turned it on after the upgrade, turn it on here too. Otherwise, sandboxes get their earlier network access back.
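
To find replaced credentials on Docker Compose, you can compare the two `.env` files without printing their values. This sketch assumes one `KEY=value` line per key. The `changed_keys` helper is hypothetical.

```bash
# Hypothetical helper: prints the keys that differ between .env files $1 and $2.
# Assumption: each key appears once per file, on a single KEY=value line.
changed_keys() {
  # Lines that are identical in both files appear twice, so `uniq -u` drops them.
  # `cut` then removes the values, which keeps secrets off the screen.
  grep -h -E '^[A-Za-z_][A-Za-z0-9_]*=' "$1" "$2" |
    LC_ALL=C sort | LC_ALL=C uniq -u | cut -d= -f1 | LC_ALL=C sort -u
}
```

The output also includes keys that exist in only one file. For YAML files, `diff -u` shows the changes, but it prints any secrets on the changed lines.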

A session that has outgrown the old release’s limits ends permanently at its next turn, so also carry over these limits:

* **Server memory:** Copy any memory limit that your server has now. Set it in `server.resources.limits.memory` (Kubernetes) or on the server’s service in the old `docker-compose.yml` (Docker Compose).
* **Session size:** If you raised `limits.max_event_read_bytes` or `limits.max_model_request_bytes`, copy the value. Skip this for 0.16.x or earlier, which doesn’t start with either setting.
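
This sketch shows which files set a session size limit. It searches for each setting’s name in any letter case, so it also finds the `CMA_LIMITS__MAX_EVENT_READ_BYTES` and `CMA_LIMITS__MAX_MODEL_REQUEST_BYTES` environment variables. The `show_session_limits` helper is hypothetical.

```bash
# Hypothetical helper: prints each session size limit with its file and line number.
show_session_limits() {
  grep -H -n -i -E 'max_event_read_bytes|max_model_request_bytes' "$@" ||
    echo "Neither limit appears in these files."
}
```

Run it on the new files to see what to copy. If you return to 0.16.x or earlier, run it on the old files to confirm that neither setting is there.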

Releases 0.18.0 and earlier can also need changes outside those files:

* **Access limits:** These releases ignore an environment’s own list of hosts and any changes to what a role may do. Enforce those limits in your firewall or identity provider.
* **Your own authorization service:** These releases ask it about a whole resource, such as a memory store, and never about the resource’s parts. If your rules deny only a part, deny the whole resource before you roll back.
* **PgBouncer:** These releases can stall behind PgBouncer 1.26 or later in transaction mode, so [leave transaction mode](https://platform.claude.com/docs/en/managed-agents/self-hosted/upgrade/special-cases#pgbouncer).

## Turn off idle cleanup

Idle cleanup deletes a session’s `/workspace` files after the session has been idle for a set time. It can delete files that you still need if you run 0.17.x or earlier, or after any restore.

Turn it off for every rollback, because a redeploy can end in a restore. Change both releases’ files so that it stays off whichever release you start.

<Tabs>
  <Tab title="Kubernetes">
    Write down any `dispatcher.retentionDays` value in the new sandbox values files. Then, change it to `0` in each old and new file that sets it.
  </Tab>

  <Tab title="Docker Compose">
    Write down any `CMA_SANDBOX_WORKSPACE_KEEP` value in the new `.env`. Then, set `CMA_SANDBOX_WORKSPACE_KEEP=0` in both `.env` files, which is safe on a release without idle cleanup. Add the line if it’s missing, because the default limit is 7 days.
  </Tab>
</Tabs>
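
This sketch makes the same edits and prints each value before it changes, so that you can write it down. Both helpers are hypothetical. The Kubernetes one assumes that `retentionDays` is on its own line and appears only under `dispatcher`.

```bash
# Hypothetical helper (Kubernetes): sets retentionDays to 0 in each file that has it.
# Assumption: the key is on its own line and appears only under `dispatcher`.
retention_off() {
  local file
  for file in "$@"; do
    # Print the current value, and skip files that don't set one.
    grep -H -E '^[[:space:]]+retentionDays:' "$file" || continue
    sed -i.bak -E 's/^([[:space:]]+retentionDays:).*/\1 0/' "$file"
  done
}

# Hypothetical helper (Docker Compose): sets the value to 0, or adds the line.
workspace_keep_off() {
  local file
  for file in "$@"; do
    if grep -H '^CMA_SANDBOX_WORKSPACE_KEEP=' "$file"; then
      sed -i.bak 's/^CMA_SANDBOX_WORKSPACE_KEEP=.*/CMA_SANDBOX_WORKSPACE_KEEP=0/' "$file"
    else
      echo "$file: not set, adding the line"
      printf '\nCMA_SANDBOX_WORKSPACE_KEEP=0\n' >> "$file"
    fi
  done
}
```

Pass the old and new files in one call. `sed` leaves a `.bak` copy next to each file that it edits, and a second run overwrites that copy, so record the output of the first run.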

**If you’re restoring, continue with [Restore a database backup](https://platform.claude.com/docs/en/managed-agents/self-hosted/restore-a-backup).** If you’re redeploying, go on to the next step.

## Stop using what the old release lacks

If you’ve used any of these features on 0.20.0, make the following changes while that release is still running:

* **Advisors:** Remove the [session advisor](https://platform.claude.com/docs/en/managed-agents/multiagent-orchestration#give-the-session-an-advisor) from each agent that has one. The old release can’t start sessions for those agents.
* **Long Claude Haiku 4.5 sessions:** Before you return to 0.16.x or earlier, finish any task that you need from these sessions. On those releases, a session with more than 200,000 tokens of history ends permanently at its next turn.
* **The `multiagent_20261001` type:** Change the agent’s `multiagent` type to `coordinator`, or the old release refuses its sessions or drops its subagents. If the agent has no subagents, remove `multiagent` instead.
* **Async tools:** Let each session that uses async tools finish and then archive it. Its turns can fail on the old release.
* **Files API:** Stop giving agents work, let sessions finish, and [download the outputs](https://platform.claude.com/docs/en/managed-agents/self-hosted/files#download-outputs) that you need, because the old release can’t serve them. Then, have clients stop sending the `self-hosted-files-2026-12-09` beta, which the old release can refuse.
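
Two of these features have fixed identifiers that you can search for. This sketch assumes that you keep client code and agent definitions in files. The `find_new_features` helper is hypothetical.

```bash
# Hypothetical helper: searches the given paths for identifiers that the old release can refuse.
# Assumption: client code and agent definitions are stored as files.
find_new_features() {
  grep -r -n -F \
    -e 'multiagent_20261001' \
    -e 'self-hosted-files-2026-12-09' \
    "$@" || echo "No matches."
}
```

The search doesn’t cover advisors, async tools, or agents that exist only on the server, so check those separately.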

You can leave [scheduled deployments](https://platform.claude.com/docs/en/managed-agents/self-hosted/scheduled-deployments) as they are, but they don’t run until you upgrade again.

## Redeploy the old release

Plan for an outage. Stop your clients and let running sessions finish if they can. Then, stop any workers that you started yourself.

If the old release is 0.16.x or earlier, [copy the files that you need](https://platform.claude.com/docs/en/managed-agents/self-hosted/restore-a-backup#copy-files) now, because sessions can lose them when that release starts. You can [recover the files only on Docker Compose](https://platform.claude.com/docs/en/managed-agents/self-hosted/roll-back#files-missing).

<Tabs>
  <Tab title="Kubernetes">
    First, set `server.resources.limits.memory` in the old server values file to the limit that you run now, which is `6Gi` unless you changed it. With the old chart’s 4 GiB limit, a session that has a thread larger than 512 MiB ends permanently.

    If a tool such as Argo CD manages your deployment, turn off its automated sync, or it can undo your changes and restart what you stop. Leave it off until everything runs again and the tool’s source matches what you deployed.

    Set the `server` shell variable to the name of your server’s Deployment. Keep this terminal open, because steps 2 and 4 use the variable:

    ```bash
    server=$(kubectl -n cma-server get deployment -l anthropic.com/role=server -o jsonpath='{.items[*].metadata.name}')
    echo "$server"
    ```

    If the output is empty, check that `kubectl` points to the right cluster.

    Then, replace the new release with the old one:

    1. Stop the dispatcher, which manages sandboxes, and end the sandbox pods. For each environment, run these commands with its namespace after `-n`:

       ```bash
       kubectl -n cma scale deployment cma-dispatcher --replicas=0
       kubectl -n cma wait --for=delete pod -l anthropic.com/role=dispatcher \
         --field-selector=status.phase=Running --timeout=2m
       kubectl -n cma delete pod -l anthropic.com/role=sandbox
       ```

    2. Stop your servers:

       ```bash
       kubectl -n cma-server scale "deployment/$server" --replicas=0
       kubectl -n cma-server wait --for=delete pod -l anthropic.com/role=server --timeout=90s
       ```

    3. In a second terminal, deploy the server chart from the old archive’s top directory:

       ```bash
       helm upgrade cma-server kubernetes/server/chart --namespace cma-server -f cma-server-values.yaml --wait
       ```

       If you use autoscaling, this command doesn’t start stopped servers. To start them, follow the two steps in [Autoscaled servers](https://platform.claude.com/docs/en/managed-agents/self-hosted/upgrade/special-cases#autoscaling).

    4. While Helm waits, read the migration log in your first terminal. A failed migration’s log disappears, so repeat step 3 if you miss it.

       ```bash
       kubectl -n cma-server logs "job/${server}-migrate"
       ```

       The correct log shows the old release’s number after `binary:`. If you see the new release’s number instead, run the command again.

       If the log contains `cannot downgrade`, wait for Helm to fail. Then, skip the rest of this page and [restore a database backup](https://platform.claude.com/docs/en/managed-agents/self-hosted/restore-a-backup).

    5. After Helm succeeds, deploy the sandbox chart in the second terminal. Run this command for each environment with its own Helm release name, namespace, and sandbox values file:

       ```bash
       helm upgrade cma kubernetes/chart --namespace cma -f cma-values.yaml --wait
       ```
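
    If you run several environments, you can wrap the commands from steps 1 and 5 in functions. This sketch assumes that the dispatcher’s Deployment is named `cma-dispatcher` in every namespace. Both helper names are hypothetical.

    ```bash
    # Hypothetical helper for step 1: takes one namespace per environment.
    # Assumption: the dispatcher Deployment has the same name in every namespace.
    stop_sandboxes() {
      local ns
      for ns in "$@"; do
        # Stop at the first failure instead of moving on to the next namespace.
        kubectl -n "$ns" scale deployment cma-dispatcher --replicas=0 &&
          kubectl -n "$ns" wait --for=delete pod -l anthropic.com/role=dispatcher \
            --field-selector=status.phase=Running --timeout=2m &&
          kubectl -n "$ns" delete pod -l anthropic.com/role=sandbox ||
          return 1
      done
    }

    # Hypothetical helper for step 5: takes a Helm release name, namespace, and values file.
    deploy_sandbox() {
      helm upgrade "$1" kubernetes/chart --namespace "$2" -f "$3" --wait
    }
    ```

    For example, with a hypothetical second namespace named `cma-staging`, step 1 becomes `stop_sandboxes cma cma-staging`.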
  </Tab>

  <Tab title="Docker Compose">
    Set up the terminal where you run Compose commands:

    * Run `unset ANTHROPIC_BASE_URL ANTHROPIC_API_KEY ANTHROPIC_AUTH_TOKEN`. Otherwise, Compose passes their values to your server, which uses them for model calls.
    * If your stack uses extra Compose files, list every file in `COMPOSE_FILE`, including `docker-compose.yml` and any `docker-compose.override.yml`. For example, run `export COMPOSE_FILE=docker-compose.yml:docker-compose.egress.yml`.
    * If your stack has a custom project name, export it as `COMPOSE_PROJECT_NAME`.
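
    To confirm that the terminal is clean before you start the old stack, you can list the variables that are still exported. This sketch also checks the variable that step 1 unsets. The `leaked_variables` helper is hypothetical.

    ```bash
    # Hypothetical helper: prints the name, never the value, of each variable
    # that is still exported and therefore visible to Compose.
    leaked_variables() {
      local name
      for name in ANTHROPIC_BASE_URL ANTHROPIC_API_KEY ANTHROPIC_AUTH_TOKEN \
        CMA_SANDBOX_WORKSPACE_KEEP; do
        if printenv "$name" > /dev/null; then
          echo "$name"
        fi
      done
    }
    ```

    Empty output means that none of the four variables is exported.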

    Then, replace the new stack with the old one:

    1. Run `unset CMA_SANDBOX_WORKSPACE_KEEP`, because a value in your terminal overrides the `0` in `.env`.

    2. Let idle sandboxes save their memory store files. Wait 1 minute longer than `CMA_SANDBOX_MAX_IDLE` in the new `.env`. By default, the wait is 2 minutes.

    3. In the new Compose directory, stop the sandboxes and then the rest of the stack:

       ```bash
       docker compose stop sandbox
       docker compose down
       ```

    4. In the old Compose directory, start the stack. The command waits until the server is ready.

       ```bash
       docker compose up --build -d
       ```

       If it fails, run `docker compose logs`. If the log contains `cannot downgrade`, stop here and [restore a database backup](https://platform.claude.com/docs/en/managed-agents/self-hosted/restore-a-backup).
  </Tab>
</Tabs>
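
On Kubernetes, step 4 has three outcomes, which this sketch separates. It reads the release number that the log shows after `binary:`. The `check_migration_log` helper is hypothetical.

```bash
# Hypothetical helper: reads a migration log on stdin. $1 is the old release number.
check_migration_log() {
  local log binary=""
  log=$(cat)
  # Check for a refusal first.
  case "$log" in
    *"cannot downgrade"*) echo "restore"; return 0 ;;
  esac
  # Read the first release number after "binary:".
  case "$log" in
    *"binary:"*)
      binary=$(printf '%s\n' "${log#*binary:}" |
        grep -o -E '[0-9]+(\.[0-9]+)+' | head -n 1) ;;
  esac
  if [ "$binary" = "$1" ]; then
    echo "wait"   # Correct log, and no refusal so far.
  else
    echo "retry"  # Not the old release's log yet.
  fi
}
```

For example, if the old release is 0.17.0, run `kubectl -n cma-server logs "job/${server}-migrate" | check_migration_log 0.17.0`. A `wait` result doesn’t prove that the migration succeeded, so still wait for Helm’s result.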

## Check the result

Restart any port-forward and any workers that you stopped. Then, [start a session](https://platform.claude.com/docs/en/managed-agents/self-hosted/call-the-api#start-a-session) and ask the agent to run a command. If the command runs, start your clients again. If this check or an earlier step fails, [troubleshoot your deployment](https://platform.claude.com/docs/en/managed-agents/self-hosted/troubleshooting).

## Turn idle cleanup back on later

While idle cleanup is off, idle sessions keep their files, so watch your disk space. Leave it off for as long as either of these applies:

* **You run 0.17.x or earlier:** Wait until you upgrade again.
* **You recently restored a backup:** Wait until your usual idle limit, such as 7 days, has passed since the restore.
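
This sketch checks both cases. It assumes that you recorded the restore time with `date +%s`, that your idle limit is a whole number of days, and that `sort` supports `-V`. The `cleanup_status` helper is hypothetical.

```bash
# Hypothetical helper. $1: running release. $2: restore time in Unix seconds, if any.
# $3: idle limit in whole days (assumed to be 7 when omitted).
cleanup_status() {
  local release="$1" restored="${2:-}" limit_days="${3:-7}"
  # "0.17.x or earlier" means any release that sorts before 0.18.0.
  if [ "$(printf '%s\n%s\n' 0.18.0 "$release" | sort -V | head -n 1)" != 0.18.0 ]; then
    echo "wait: upgrade first"
  elif [ -n "$restored" ] &&
    [ $(( $(date +%s) - restored )) -lt $(( limit_days * 86400 )) ]; then
    echo "wait: the restore is too recent"
  else
    echo "ready"
  fi
}

cleanup_status 0.17.3  # prints "wait: upgrade first"
```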

<Warning>
  Days with cleanup off count as idle time. Within minutes of applying the limit, you can lose the `/workspace` files of every session that’s past it.
</Warning>

When neither case applies, [copy the files that you want to keep](https://platform.claude.com/docs/en/managed-agents/self-hosted/restore-a-backup#copy-files). Then, put your limit back:

<Tabs>
  <Tab title="Kubernetes">
    In the running release’s sandbox values files, set `dispatcher.retentionDays` to the values that you wrote down. To apply them, run the sandbox chart’s `helm upgrade` for each environment from that release’s archive.
  </Tab>

  <Tab title="Docker Compose">
    Set up the terminal where you run Compose commands:

    * Run `unset ANTHROPIC_BASE_URL ANTHROPIC_API_KEY ANTHROPIC_AUTH_TOKEN`. Otherwise, Compose passes their values to your server, which uses them for model calls.
    * If your stack uses extra Compose files, list every file in `COMPOSE_FILE`, including `docker-compose.yml` and any `docker-compose.override.yml`. For example, run `export COMPOSE_FILE=docker-compose.yml:docker-compose.egress.yml`.
    * If your stack has a custom project name, export it as `COMPOSE_PROJECT_NAME`.

    Then, change the limit and apply it:

    1. In the running release’s `.env`, set `CMA_SANDBOX_WORKSPACE_KEEP` to the value that you wrote down. If you added the line, delete it instead.
    2. Wait until no session is running, because the next command stops running sandboxes.
    3. In that release’s Compose directory, run `docker compose up --build -d`.
  </Tab>
</Tabs>
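
This sketch makes the file edits for either platform, but it doesn’t apply them. Both helpers are hypothetical. They assume that the value contains no `/`, `&`, or backslash, and that `retentionDays` is on its own line and appears only under `dispatcher`.

```bash
# Hypothetical helper (Kubernetes): sets retentionDays in file $1 to $2.
# Assumption: the key is on its own line and appears only under `dispatcher`.
restore_retention() {
  sed -i.bak -E "s/^([[:space:]]+retentionDays:).*/\1 $2/" "$1"
}

# Hypothetical helper (Docker Compose): sets the value in file $1 to $2.
# Assumption: $2 contains no characters that are special to sed.
restore_workspace_keep() {
  if [ -n "${2:-}" ]; then
    sed -i.bak "s/^CMA_SANDBOX_WORKSPACE_KEEP=.*/CMA_SANDBOX_WORKSPACE_KEEP=$2/" "$1"
  else
    # No saved value means that you added the line, so delete it.
    sed -i.bak '/^CMA_SANDBOX_WORKSPACE_KEEP=/d' "$1"
  fi
}
```

Pass the value exactly as you wrote it down. The `.bak` copy of `.env` can contain secrets, so delete it when you no longer need it.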

## Recover files on Docker Compose

Releases 0.16.x and earlier don’t mount session volumes. Files from before the rollback are missing from `/workspace`, and new files last only until the sandbox stops. The volumes are still on disk, so you can [copy the files](https://platform.claude.com/docs/en/managed-agents/self-hosted/restore-a-backup#copy-files).

<Warning>
  Before you upgrade again, copy the volumes of sessions that were archived, deleted, or lost in a restore. The upgrade deletes those volumes, even with idle cleanup off.
</Warning>

For other sessions, upgrading again returns the files to `/workspace` as they were before the rollback.
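
The linked steps describe how to copy the files. As a general illustration, this sketch archives one volume through a temporary container. It assumes that session volumes are named Docker volumes and that your host can pull the `alpine` image. The `archive_volume` helper is hypothetical.

```bash
# Hypothetical helper: writes volume $1 to $2/$1.tar.gz. $2 must be an absolute path.
# Assumption: session volumes are named Docker volumes.
archive_volume() {
  # `docker run -v` creates a missing volume, so check the name first.
  docker volume inspect "$1" > /dev/null || return 1
  # Mount the volume read-only so that the copy can't change it.
  docker run --rm -v "$1:/from:ro" -v "$2:/to" alpine \
    tar -czf "/to/$1.tar.gz" -C /from .
}
```

Run `docker volume ls` to see the volume names on your host, and pass `"$PWD"` as the second argument to write to the current directory.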

## Next steps

<CardGroup cols={2}>
  <Card title="Restore a database backup" icon="stack" href="https://platform.claude.com/docs/en/managed-agents/self-hosted/restore-a-backup">
    Finish the rollback when the old release refuses your database.
  </Card>

  <Card title="Upgrade self-hosted Claude Managed Agents" icon="arrows-clockwise" href="https://platform.claude.com/docs/en/managed-agents/self-hosted/upgrade">
    Upgrade again after you’ve fixed the problem.
  </Card>
</CardGroup>