---
title: Special cases for self-hosted upgrades
url: https://platform.claude.com/docs/en/managed-agents/self-hosted/upgrade/special-cases
description: Look up the extra upgrade work for particular Kubernetes, Docker Compose, database, sign-in, and network setups of self-hosted Claude Managed Agents.
---

<Note>
  To request access to self-hosted Claude Managed Agents, contact your Anthropic account team. If you belong to a Claude Console organization that already has access, [sign in to the Claude Console](https://platform.claude.com) and switch to that organization. Then reload this page.
</Note>

Some setups need extra work when you [upgrade self-hosted Claude Managed Agents](https://platform.claude.com/docs/en/managed-agents/self-hosted/upgrade). Unless a section says otherwise, do that work while the old release is still running and change settings only in the new release’s files.

## Kubernetes and Docker Compose

### Customized deployments

Each of these customizations adds a step to every upgrade:

* **A separate database role for migrations:** Your servers need privileges on new tables to start. Set `migrate.grantTo` in the server values file (Kubernetes) or `store.migrate_grant_to` in `compose.config.yaml` (Docker Compose) to the role that your servers use.
* **The egress gateway on Kubernetes:** Build and push the [egress gateway’s image](https://platform.claude.com/docs/en/managed-agents/self-hosted/agent-identity#turn-on-the-gateway-on-kubernetes) with the same tag as the new release’s other images.
* **Your own sandbox image on Kubernetes:** Compare your Dockerfile with `kubernetes/sandbox/Dockerfile` in the new archive. Then, rebuild and push [your own sandbox image](https://platform.claude.com/docs/en/managed-agents/self-hosted/call-the-api#what-an-image-of-your-own-needs). With an outdated image, sessions can lack features or fail to start.
* **The Files API on Kubernetes:** If you [copy files in and out of sandboxes](https://platform.claude.com/docs/en/managed-agents/self-hosted/files#copy-on-kubernetes), build and push the `cma-filesync` image from the new archive. Sandbox pods can’t start without that image.
* **Agent identity on Docker Compose:** Copy the `agent-identity` directory, which holds the key that signs agent tokens, to the new Compose directory. Use `cp -a` and add `sudo` if root owns the directory. Then, repeat your `volumes:` edit in the new `docker-compose.yml`.
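
The agent identity copy can go wrong if the target directory already exists, because `cp` then nests the copy inside it. The following minimal sketch guards against that case. The function name is hypothetical, and it assumes that `agent-identity` sits directly inside each Compose directory.

```bash
# Hypothetical helper. Arguments: old Compose directory, new Compose directory.
# Assumes agent-identity sits directly inside each one.
copy_agent_identity() {
  local old="$1" new="$2"

  # If the target exists, cp would create agent-identity/agent-identity.
  if [ -e "$new/agent-identity" ]; then
    echo "$new/agent-identity already exists" >&2
    return 1
  fi

  # -a keeps modes and timestamps, and ownership where permitted.
  cp -a "$old/agent-identity" "$new/agent-identity" || return 1

  # Prints nothing and succeeds when the file contents match.
  diff -r "$old/agent-identity" "$new/agent-identity"
}
```

If root owns the directory, put `sudo` in front of the `cp` and `diff` commands inside the function.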

### Autoscaled servers

**Applies if:** You autoscale your servers on Kubernetes, and you stop them for an upgrade, a rollback, or a restore.

After you stop your servers, the server’s usual `helm upgrade` command leaves them at zero replicas. To start them, run that command twice in a row:

1. Run the command with `--set server.autoscaling.enabled=false --set server.replicas=2` added. If it fails, keep those options when you retry.
2. When the servers are ready, run it without those options to turn autoscaling back on. The number of servers briefly drops to one.
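
The two runs can be sketched as one function that takes your usual command as its arguments. The function name is hypothetical, and using `kubectl rollout status` as the readiness check is an assumption. It also assumes that the Deployment is named `cma-server`.

```bash
# Hypothetical helper. Arguments: your usual helm upgrade command.
start_autoscaled_servers() {
  # First run: turn autoscaling off and ask for two replicas.
  "$@" --set server.autoscaling.enabled=false --set server.replicas=2 || return 1

  # Assumption: a finished rollout means that the servers are ready.
  kubectl -n cma-server rollout status deployment/cma-server || return 1

  # Second run: the unchanged command turns autoscaling back on.
  "$@"
}
```

Call it as `start_autoscaled_servers helm upgrade` followed by your usual arguments. If the first run fails, the function stops, and calling it again retries with the same options.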

If Helm reports a conflict, follow the [fix for `.spec.replicas` conflicts](https://platform.claude.com/docs/en/managed-agents/self-hosted/troubleshooting#replicas-conflict).

### Volumes of deleted sessions

**Applies if:** You upgrade from 0.16.0 or earlier on Kubernetes.

The upgrade can permanently delete the `/workspace` volumes of sessions that were deleted or lost in a restore. To keep their files, copy them while the old release is still running:

1. Find the sessions in the log of the dispatcher, which manages an environment’s sandboxes. Run this command for each environment with its namespace in place of `cma`:

   ```bash
   kubectl -n cma logs deployment/cma-dispatcher --since=6m \
     | grep "could not check the claim's session" | grep "403 Forbidden"
   ```

   Each line names a session after `session_id`. The dispatcher writes these lines every 5 minutes, so if a session is missing, wait and run the command again.

2. Copy the files that you need from those sessions’ volumes with your own Kubernetes tools.

### Earlier object and command names

**Applies if:** You first installed 0.15.0 or earlier, which uses the name `cma-onprem` where later releases use `cma-server`.

#### Kubernetes object names

With `earlierNames: true` in the server values file, your objects keep their earlier names through every upgrade. When a command in these docs names one of the following objects, use your name for it:

| Object | Name in these docs | Your name |
| ----- | ----- | ----- |
| Server’s Deployment and Service | `cma-server` | `cma-onprem` |
| Migration Job | `cma-server-migrate` | `cma-onprem-migrate` |
| Each environment’s Job | `cma-server-environment-<name>` | `cma-onprem-environment-<name>` |
| Secret for the database password | `cma-server-db` | `cma-onprem-db` |
| Secret for the inference provider’s credential | `cma-server-upstream` | `cma-onprem-upstream` |
| Secret for the server API key and encryption key | `cma-server-keys` | `cma-onprem-server` |

The setting doesn’t affect the `cma-server` namespace or the `cma-server-image` image.
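
If you script your upgrades, the table can be expressed as a lookup. This is a minimal sketch with a hypothetical function name, and it covers only the objects in the table. Use it for object names only, because it would also rename a `cma-server` namespace argument.

```bash
# Hypothetical helper. Maps an object name from these docs to its earlier name.
earlier_name() {
  case $1 in
    # This Secret is the one object whose suffix also changes.
    cma-server-keys) echo cma-onprem-server ;;
    cma-server | cma-server-migrate | cma-server-db | cma-server-upstream | cma-server-environment-*)
      echo "cma-onprem${1#cma-server}" ;;
    # This helper doesn't map names outside the table. The cma-server-image image keeps its name.
    *) echo "$1" ;;
  esac
}
```

For example, `kubectl -n cma-server get secret "$(earlier_name cma-server-keys)"` looks up `cma-onprem-server` in the unchanged namespace.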

#### Service names for the egress gateway

Each sandbox values file that sets `egress.mode: gateway` must name the server’s two Services, or `helm upgrade` fails. With `earlierNames: true`, add these values:

```yaml
egress:
  gateway:
    serverService: cma-onprem
    serverEgressService: cma-onprem-egress
```

With `earlierNames: false`, use `cma-server` and `cma-server-egress` instead.

#### Command names in a rollback

When you roll back, use the old release’s names in your commands:

* **0.15.0 or earlier:** The `cma-server` Compose service is named `cma-onprem`.
* **0.14.0 or earlier:** The `cma-server-admin` command is named `cma-onprem-admin`.
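
The two cutoffs differ, so a rollback to 0.15.0 mixes an earlier service name with a current command name. The following sketch picks both names from the target release. The function names are hypothetical, and it assumes plain `major.minor.patch` version numbers.

```bash
# Hypothetical helper. Succeeds when the first version is at most the second.
# Assumption: versions have three numeric parts.
version_le() {
  [ "$(printf '%s\n%s\n' "$1" "$2" | sort -t. -k1,1n -k2,2n -k3,3n | head -n 1)" = "$1" ]
}

# Hypothetical helper. Prints the Compose service name and the admin command name.
rollback_names() {
  local service=cma-server admin=cma-server-admin
  if version_le "$1" 0.15.0; then service=cma-onprem; fi
  if version_le "$1" 0.14.0; then admin=cma-onprem-admin; fi
  echo "$service $admin"
}

rollback_names 0.15.0   # prints "cma-onprem cma-server-admin"
```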

### Earlier Compose paths

**Applies if:** You upgrade from 0.15.0 or earlier on Docker Compose, and you added your own Compose files or mounts.

The new release keeps its Compose files one level down in `compose` and uses different paths inside containers. Make these changes in the new `.env`, `compose.config.yaml`, and Compose files, or the server can’t find your files:

| What to change | From | To |
| ----- | ----- | ----- |
| Relative paths in your own Compose files | `./bin`, for example | `../bin` |
| The server’s service in your own Compose files | `cma-onprem` | `cma-server` |
| Container paths under `/etc` | `/etc/cma-onprem/` | `/etc/cma-server/` |
| Container paths under `/run` | `/run/cma-onprem/` | `/run/cma-server/` |

In a `volumes:` line, the container path comes after the first colon. Don’t rename the host path before that colon, or Docker mounts an empty directory.
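
One way to leave host paths alone is to rewrite only paths that directly follow a colon. This sketch, with a hypothetical function name, assumes the short `host:container` volume syntax. It doesn’t change long-syntax `target:` lines, `.env` values, relative paths, or service names.

```bash
# Hypothetical helper. Reads a Compose file on stdin and writes the result to stdout.
# Assumption: volumes use the short host:container[:mode] syntax.
rewrite_container_paths() {
  # The leading colon limits the match to the container side of a mount.
  sed -E 's#:/(etc|run)/cma-onprem(/|:|$)#:/\1/cma-server\2#'
}

echo '- /etc/cma-onprem/tls:/etc/cma-onprem/tls:ro' | rewrite_container_paths
# prints "- /etc/cma-onprem/tls:/etc/cma-server/tls:ro"
```

To review the changes before you save them, pipe the output into `diff -u` with your file and `-` as the arguments.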

## Database

### PgBouncer in transaction mode

**Applies if:** Your servers reach the database through PgBouncer in transaction mode, including Azure’s built-in PgBouncer.

In transaction mode, release 0.20.0 needs PgBouncer 1.26 or later, or agents’ sessions can end permanently. However, the old release can stall when it connects through PgBouncer 1.26 or later, so leave transaction mode before you upgrade. Requests can fail while you switch, so choose a quiet time.

In the database and in any pool, allow 29 connections for each server on Docker Compose or 58 for each server on Kubernetes. Then, switch to either of these:

* **A direct connection:** Point your servers’ connection string (`database.url` on Kubernetes) at the database itself. Change both releases’ files so that a rollback connects directly too. Then, apply the change only to the release that’s running now.
* **Session mode:** Keep PgBouncer and change its mode.
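
The connection budget is the per-server number multiplied by your server count. This minimal sketch uses a hypothetical function name and counts only these servers, so add room for migrations and any other database clients. If you autoscale, passing your maximum replica count is the cautious assumption.

```bash
# Hypothetical helper. Arguments: platform (compose or kubernetes), server count.
# Counts only the servers' own connections.
connections_needed() {
  case $1 in
    compose) echo $((29 * $2)) ;;
    kubernetes) echo $((58 * $2)) ;;
    *) echo "unknown platform: $1" >&2; return 1 ;;
  esac
}

connections_needed kubernetes 3   # prints 174
```

Compare the result with `max_connections` in PostgreSQL and, if you keep PgBouncer, with its pool limits, such as `default_pool_size` and `max_client_conn`.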

If PgBouncer changes mode without a restart, some API requests fail, and sessions can stop answering for several minutes unless you restart your servers. To switch to session mode, follow these steps:

<Steps>
  <Step title="Set the mode">
    Set `pool_mode` to `session` in `pgbouncer.ini` or in your provider’s settings, including any override for your database or user.
  </Step>

  <Step title="Reconnect your servers">
    If you run PgBouncer yourself, stop it with its `SHUTDOWN` command and start it again.

    If you reload PgBouncer instead or your provider manages it, restart your servers right after the change:

    * **Kubernetes:** Run `kubectl -n cma-server rollout restart deployment -l anthropic.com/role=server`.
    * **Docker Compose:** In the running stack’s directory, run `docker compose restart cma-server` (`cma-onprem` on 0.15.0 or earlier).
  </Step>
</Steps>

After either switch, wait for any restart to finish. Then, [start a session](https://platform.claude.com/docs/en/managed-agents/self-hosted/call-the-api#start-a-session) to check that your servers work.
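
If you run PgBouncer yourself, an override for one database or user can keep the old mode after you change the global setting. The following sketch, with a hypothetical function name, lists such lines. It assumes that the whole configuration is in one file, so run it on each file that you pull in with `%include`.

```bash
# Hypothetical helper. Argument: path to pgbouncer.ini.
# Prints numbered lines that select a mode other than session. No output means none.
# Assumption: the file has no %include lines.
find_non_session_modes() {
  grep -nE "pool_mode[[:space:]]*=[[:space:]]*'?(transaction|statement)" "$1" \
    | grep -vE '^[0-9]+:[[:space:]]*[;#]' \
    || true
}
```

The second `grep` drops comment lines, which start with `;` or `#`.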

When you’re sure that you’ll keep 0.20.0, you can return to transaction mode on PgBouncer 1.26 or later.

### Connection strings

Check each connection string in your [database settings](https://platform.claude.com/docs/en/managed-agents/self-hosted/configuration-reference#database).

Whichever release you upgrade from, the server starts only if your strings follow these rules:

* **Host:** Name the host in the string, in its PostgreSQL service file, or in `PGHOST`.
* **Ports:** Give either a single port or one port for each host.
* **Username:** Don’t use `:` within it.
* **Password:** Put it only after the username in a URL, in the `password` key, or in `PGPASSWORD`. Don’t put `password=` inside another value.
* **Quotes in a `key=value` string:** If another key follows `password` or `sslpassword`, put the password in single quotes. Escape any quote or backslash in it with a backslash.
* **Repeated values in a URL:** The query (the part after the `?`) must not give a different user, password, host, port, or database from the rest of the URL. If it does, keep the query’s value and delete the other.
* **TLS:** Use the `sslmode` parameter instead of `ssl`.
* **Channel binding:** Delete `channel_binding=require` if the login uses a token or any other method besides a SCRAM password.
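
Some of these rules can be checked or applied mechanically. This sketch quotes a password for a `key=value` string and flags query parameters in a URL that need a second look. Both function names are hypothetical. It assumes that “quote” means the single quote, as in libpq connection strings, and it covers only part of the list.

```bash
# Hypothetical helper. Wraps a value in single quotes for a key=value string.
# Assumption: only backslashes and single quotes need escaping.
quote_value() {
  local escaped
  escaped=$(printf '%s\n' "$1" | sed -e 's/\\/\\\\/g' -e "s/'/\\\\'/g")
  printf "'%s'\n" "$escaped"
}

# Hypothetical helper. Prints one hint for each query parameter to review.
check_url_query() {
  case $1 in *\?*) ;; *) return 0 ;; esac
  printf '%s\n' "${1#*\?}" | tr '&' '\n' | while IFS='=' read -r key value; do
    case $key in
      ssl) echo "use sslmode instead of ssl" ;;
      channel_binding)
        if [ "$value" = require ]; then echo "keep channel_binding only for SCRAM logins"; fi ;;
      user | password | host | port | dbname)
        echo "check that $key agrees with the rest of the URL" ;;
    esac
  done
}

quote_value "it's"   # prints 'it\'s'
```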

If you upgrade from 0.17.0 or earlier, the migration or the server also fails in these cases:

* **The migration connects through a pooler in transaction mode:** Give it a direct connection in `migrate.database.url` in the server values file (Kubernetes) or in `store.migrate_database_url` (Docker Compose).
* **The strings reach different databases:** If you set `store.control_database_url` or `store.listen_database_url`, point each one at the same database as `store.database_url`.
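
Two strings with different hosts can still reach the same database, for example through a pooler. One way to compare them is to ask each connection for its cluster identifier, database name, and recovery state. This is a sketch with hypothetical function names, not the check that the server runs, and it assumes that your role can call `pg_control_system()`.

```bash
# Hypothetical helper. Prints cluster ID, database name, and whether it is a standby.
# Assumption: the role can call pg_control_system().
db_fingerprint() {
  psql -X -A -t -d "$1" -c \
    "SELECT system_identifier, current_database(), pg_is_in_recovery() FROM pg_control_system()"
}

# Hypothetical helper. Returns 0 on a match, 1 on a mismatch, 2 if a query fails.
same_database() {
  local first second
  first=$(db_fingerprint "$1") || return 2
  second=$(db_fingerprint "$2") || return 2
  [ "$first" = "$second" ]
}
```

The recovery state is included because a physical standby shares its primary’s cluster identifier.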

## Sign-in and access

### Your own authorization service

**Applies if:** Your own authorization service, also called a policy engine, controls access in place of the built-in roles.

Release 0.20.0 renames some of the actions that your rules allow or deny, and it splits others into narrower actions.

<Warning>
  Rules written for the old action names can silently grant more access than you intend. A rule that denies an old name doesn’t deny the new one.
</Warning>

To keep access the same, update your service before you upgrade your servers:

1. Add the new action names to your rules and grants. For the table of names, search the [documentation in the new archive](https://platform.claude.com/docs/en/managed-agents/self-hosted#where-to-start) for `authorizer@v1`.
2. Review each rule that matches actions by a pattern. For example, allowing every `list` action lets people read each other’s memories in 0.20.0.
3. In the new release’s settings (`server.config` on Kubernetes), change `auth.server/authorizer@v1` to `auth.server/authorizer@v2`. Release 0.20.0 doesn’t start with `@v1`, and the old release accepts only `@v1`.
4. If your service or its proxy checks the `X-Cma-Extension-Interface` header, have it accept both versions.

Keep the old action names in your rules for as long as you might roll back, because the old release still uses them.
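
A text search can catch new names that you haven’t added yet. This sketch assumes that you copy the table of names into a file with one `old new` pair on each line, repeating the old name for a split action, and that your rules are in a text file. The function name and file format are hypothetical.

```bash
# Hypothetical helper. Arguments: file of "old new" pairs, rules file.
# Prints pairs where the rules mention the old name but not the new one.
missing_actions() {
  local old new
  while read -r old new; do
    # Skip blank or incomplete lines.
    [ -n "$new" ] || continue
    if grep -qwF -- "$old" "$2" && ! grep -qwF -- "$new" "$2"; then
      echo "$old -> $new"
    fi
  done < "$1"
}
```

Empty output shows only that each name appears somewhere in the file. It doesn’t show that the new rule has the same effect, and it can’t review rules that match by a pattern.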

### An issuer that other organizations share

**Applies if:** You upgrade from 0.17.0 or earlier, and your identity provider has one `issuer_url` for all its customers. Google and GitHub Actions are examples.

People outside your organization can get valid tokens from such a provider, so only your `roles` entries keep them out. The new release refuses to start with some unsafe entries, but it doesn’t detect them all.

Change the provider’s [issuer entry](https://platform.claude.com/docs/en/managed-agents/self-hosted/configuration-reference#issuer-entries) to follow the rules in [Providers that other organizations share](https://platform.claude.com/docs/en/managed-agents/self-hosted/configure#shared-issuer).

### An issuer without HTTPS

**Applies if:** You upgrade from 0.17.0 or earlier, and an `issuer_url` starts with `http://`. The quickstart’s [mock sign-in provider](https://platform.claude.com/docs/en/managed-agents/self-hosted/quickstart#try-the-console-on-your-server) is exempt.

The new release doesn’t start until your [identity provider](https://platform.claude.com/docs/en/managed-agents/self-hosted/configure#single-sign-on) uses HTTPS. Your server records who owns a resource by the issuer entry’s `name` and the caller’s subject, which is the ID that `subject_claim` selects.

<Warning>
  Keep the same provider, entry `name`, and subjects. Otherwise, callers can lose access to their own resources or take over someone else’s.
</Warning>

To move the issuer to HTTPS, follow these steps:

1. Check that every caller has the same subject at the HTTPS address. If not, stop and follow the [documentation in the new archive](https://platform.claude.com/docs/en/managed-agents/self-hosted#where-to-start).

2. In your other services, add the HTTPS URL to every rule that matches the issuer’s URL. If you miss a deny rule, it silently stops applying. Check these places:

   * Your own authorization service’s rules and grants
   * Rules on the `actor_iss` claim of [agent tokens](https://platform.claude.com/docs/en/managed-agents/self-hosted/configuration-reference#agent-identity)
   * Rules on headers that you fill with `from: creator_issuer`
   * Rules on `principal.issuer` in callback requests for [short-lived tokens](https://platform.claude.com/docs/en/managed-agents/self-hosted/inference-provider#short-lived-tokens)

3. Change the provider’s `iss` claim and the running release’s `issuer_url` at the same time. While they differ, your server refuses all of that provider’s tokens.

4. Set the same `issuer_url` in the new release’s settings.
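
Steps 2 and 3 can be partly checked from a terminal. This sketch assumes that your rules are text files under one directory and that the provider publishes an OpenID Connect discovery document, whose `issuer` must equal the `iss` claim in its ID tokens. Both function names are hypothetical.

```bash
# Hypothetical helper. Arguments: old URL, new URL, directory of rule files.
# Prints files that mention the old URL but never the new one.
files_missing_new_issuer() {
  grep -rlF -- "$1" "$3" | while read -r file; do
    if ! grep -qF -- "$2" "$file"; then echo "$file"; fi
  done
}

# Hypothetical helper. Prints the issuer that the provider publishes.
# Assumption: the "issuer" key and its value are on the same line.
published_issuer() {
  curl -fsS "${1%/}/.well-known/openid-configuration" \
    | sed -n 's/.*"issuer"[[:space:]]*:[[:space:]]*"\([^"]*\)".*/\1/p' \
    | sed 's#\\/#/#g'
}
```

The first check works on whole files, so still read each rule in a file that contains both URLs. After step 3, the published issuer should equal your `issuer_url` exactly.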

### Agent token claims

**Applies if:** You upgrade from 0.17.0 or earlier, and one of your services [verifies agent tokens](https://platform.claude.com/docs/en/managed-agents/self-hosted/agent-identity#agent-identity).

The `sub` claim has a different format in the new release, so a deny rule on the old format silently stops applying. Match on `agent_id` instead. If your service trusts several issuers, match on `iss` too.

If a rule must use `sub`, have it match both the value that it matches today and the new format. The new format ends with `/issuers/<tenant>/agent/<agent-id>`, where `<tenant>` is normally `default`.

The new release also adds an `nbf` claim, set to 15 seconds before `iat`. If your service limits a token’s lifetime, measure it from `iat`. Don’t require `nbf` while you might still roll back, because the old release doesn’t send it.
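
The following sketch shows both rules on claims that your service has already verified and decoded. The function names and sample values are hypothetical, and it assumes that tokens carry a standard `exp` claim in seconds.

```bash
# Hypothetical helper. Arguments: sub claim, the sub value that your rule matches
# today, agent ID, and an optional tenant.
sub_names_agent() {
  local sub="$1" old_sub="$2" agent="$3" tenant="${4:-default}"
  case $sub in
    # Accept the old release's exact value or the new release's suffix.
    "$old_sub" | */issuers/"$tenant"/agent/"$agent") return 0 ;;
  esac
  return 1
}

# Hypothetical helper. Arguments: iat, exp. Assumption: both are in seconds.
token_lifetime() {
  echo $(($2 - $1))
}

token_lifetime 1000 1600   # prints 600
```

Measured from `nbf`, which would be 985 here, the same token would appear to last 615 seconds and could exceed a 600-second limit.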

## Keys and secrets

### Secrets that earlier releases could expose

A secret that an earlier release exposed stays valid until you replace it. You can fix these cases before you upgrade:

* **You gave `cma-server-admin` an environment key in place of an ID:** The key might be in the server log. Search your logs for environment keys (`sk-ant-oat01-...`) and [replace each environment key](https://platform.claude.com/docs/en/managed-agents/self-hosted/kubernetes#replace-an-environment-key-for-your-own-workers) that you find.
* **Your own worker has the server API key in an environment variable:** Agents can read the key. Remove it from the worker first. Then, replace it as you would the [sample server API key](https://platform.claude.com/docs/en/managed-agents/self-hosted/upgrade/special-cases#placeholder-key) and replace your environment keys.
* **Your own workers use the `srt` sandboxing script:** Sandbox code could read the environment key. Set up the script and its policy again from the [documentation in the new archive](https://platform.claude.com/docs/en/managed-agents/self-hosted#where-to-start). Then, replace the environment key.
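
A log search can expose a key again by printing it in full. This sketch, with a hypothetical function name, prints only the start of each match. It assumes that your logs are uncompressed text files and that keys contain only letters, digits, `_`, and `-` after the prefix.

```bash
# Hypothetical helper. Arguments: log files or directories.
# Prints file, line number, and the prefix plus at most six characters of each key.
# Assumption: the key continues with letters, digits, _ or -.
find_environment_keys() {
  grep -rHnoE 'sk-ant-oat01-[[:alnum:]_-]{1,6}' "$@"
}
```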

If you rotated the encryption key because it might have leaked, anyone with the earlier key and an old backup can still sign workers’ tokens. Replace the signing key during the upgrade, right after you [back up the database](https://platform.claude.com/docs/en/managed-agents/self-hosted/upgrade#back-up-the-database):

1. Make sure that every server has stopped. On Docker Compose, stay in the old Compose directory and run `docker compose stop cma-server` (`cma-onprem` on 0.15.0 or earlier).

2. Run `DELETE FROM store_config WHERE key = 'worker_token_key';` in your database. The new release creates another key when it starts. On Docker Compose, use this command:

   ```bash
   echo "DELETE FROM store_config WHERE key = 'worker_token_key';" \
     | docker compose exec -T postgres sh -c 'psql -U "$POSTGRES_USER" -d "$POSTGRES_DB"'
   ```

If you’ve already upgraded, first [stop running work](https://platform.claude.com/docs/en/managed-agents/self-hosted/upgrade#run-the-upgrade). Then, follow those two steps and [start the new release](https://platform.claude.com/docs/en/managed-agents/self-hosted/upgrade#start-the-new-release) again. On Docker Compose, use the running stack’s directory throughout.
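
On Kubernetes, the two steps can be combined so that the delete runs only after every server pod is gone. This is a minimal sketch with a hypothetical function name. It assumes that `psql` can reach your database directly and that the `anthropic.com/role=server` label selects all of your server pods.

```bash
# Hypothetical helper. Argument: a connection string for your database.
delete_signing_key() {
  local pods
  # Assumption: this label selects every server pod.
  pods=$(kubectl -n cma-server get pods -l anthropic.com/role=server -o name) || return 1

  if [ -n "$pods" ]; then
    echo "server pods still exist: $pods" >&2
    return 1
  fi

  psql -X -d "$1" -c "DELETE FROM store_config WHERE key = 'worker_token_key';"
}
```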

If you use the egress gateway, also look for `environment_variable` credentials whose value contains `%25` or ends in `%2`. Sandbox code could read those values. Replace them after you upgrade every egress gateway so that the replacements aren’t exposed too.
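
The test on those values can be sketched as a pattern match that prints names and never values. The function name is hypothetical, and the `NAME=value` input is an assumption about how you can export the credentials from your own records.

```bash
# Hypothetical helper. Reads NAME=value lines (assumed format) on stdin.
# Prints the names whose value contains %25 or ends in %2.
list_exposed_credentials() {
  local line
  while IFS= read -r line; do
    case ${line#*=} in
      *%25* | *%2) echo "${line%%=*}" ;;
    esac
  done
}
```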

The [documentation in the new archive](https://platform.claude.com/docs/en/managed-agents/self-hosted#where-to-start) covers what else to check after a leak.

### The sample server API key

**Applies if:** You upgrade from 0.17.0 or earlier, and your server API key is the sample value `<pick-a-strong-server-api-key>`.

That value is publicly known, and the new release doesn’t start with it. Replace it on the running release while no session is running. After you restart your servers, clients that still send the sample key get a `401` error.

<Tabs>
  <Tab title="Kubernetes">
    If a tool such as Argo CD manages your deployment, turn off its automated sync, or it can undo your changes and restart what you stop. Leave it off until everything runs again and the tool’s source matches what you deployed.

    Then, replace the key:

    1. Stop your clients and any workers of your own, as in steps 1 and 2 of [Stop running work](https://platform.claude.com/docs/en/managed-agents/self-hosted/upgrade#run-the-upgrade). Wait 1 minute longer than `sandbox.idleTimeout` so that sandboxes save their memory store files. By default, the wait is 6 minutes (31 on 0.15.0 or earlier).
    2. Generate a key with `openssl rand -hex 32`.
    3. Set it as `CMA_SERVER__API_KEY` in the `cma-server-keys` Secret. Change only that value, because the Secret also holds your encryption key. If your objects have the [earlier names](https://platform.claude.com/docs/en/managed-agents/self-hosted/upgrade/special-cases#object-names), the Secret is `cma-onprem-server`.
    4. Run `kubectl -n cma-server logs -l anthropic.com/role=server --prefix --tail=-1 > incident.log`. The restart erases the logs, which you need to check for misuse.
    5. Scale the server’s Deployment to zero. When its pods are gone, scale it back up.
    6. Give the key to your clients. Then, start them and your own workers again.
  </Tab>

  <Tab title="Docker Compose">
    Set up the terminal where you run Compose commands:

    * Run `unset ANTHROPIC_BASE_URL ANTHROPIC_API_KEY ANTHROPIC_AUTH_TOKEN`. Otherwise, Compose passes their values to your server, which uses them for model calls.
    * If your stack uses extra Compose files, list every file in `COMPOSE_FILE`, including `docker-compose.yml` and any `docker-compose.override.yml`. For example, run `export COMPOSE_FILE=docker-compose.yml:docker-compose.egress.yml`.
    * If your stack has a custom project name, export it as `COMPOSE_PROJECT_NAME`.

    Then, replace the key:

    1. Stop your clients and any workers of your own, as in steps 1 and 2 of [Stop running work](https://platform.claude.com/docs/en/managed-agents/self-hosted/upgrade#run-the-upgrade). Wait 1 minute longer than `CMA_SANDBOX_MAX_IDLE` in the running release’s `.env` so that sandboxes save their memory store files. By default, the wait is 2 minutes.
    2. Generate a key with `openssl rand -hex 32`.
    3. Set it as `CMA_SERVER__API_KEY` in both the old and the new `.env`.
    4. In the terminal where you run Compose commands, go to the running release’s Compose directory. After an upgrade, that’s the new directory. Run `docker compose logs --no-color > incident.log`. The restart erases the logs, which you need to check for misuse.
    5. Run `docker compose up -d` to restart the server.
    6. Give the key to your clients. Then, start them and your own workers again.
  </Tab>
</Tabs>

In case someone used the sample key, [revoke any environment key](https://platform.claude.com/docs/en/managed-agents/self-hosted/kubernetes#replace-an-environment-key-for-your-own-workers) that you don’t recognize. Check your agents and vault credentials for changes too. The [documentation in the new archive](https://platform.claude.com/docs/en/managed-agents/self-hosted#where-to-start) has further checks for a leaked key.
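
Step 3 of either procedure must change one value and leave the rest alone. The following sketch shows one way to do that on each platform. The function names are hypothetical. It assumes a hexadecimal key from `openssl rand -hex 32` and, for Docker Compose, an existing line that starts with `CMA_SERVER__API_KEY=`.

```bash
# Hypothetical helper for Kubernetes. Arguments: Secret name, new key.
# A merge patch leaves the Secret's other entries, such as the encryption key, unchanged.
set_key_in_secret() {
  printf '{"stringData":{"CMA_SERVER__API_KEY":"%s"}}' "$2" \
    | kubectl -n cma-server patch secret "$1" --type merge --patch-file /dev/stdin
}

# Hypothetical helper for Docker Compose. Arguments: .env file, new key.
# Assumption: the file already has a CMA_SERVER__API_KEY= line.
set_key_in_env_file() {
  local updated
  updated=$(NEW_KEY="$2" awk '
    /^CMA_SERVER__API_KEY=/ { $0 = "CMA_SERVER__API_KEY=" ENVIRON["NEW_KEY"] }
    { print }' "$1") || return 1

  # Writing to the existing file keeps its owner and mode.
  printf '%s\n' "$updated" > "$1"
}
```

On Docker Compose, call `set_key_in_env_file` once for the old `.env` and once for the new one, with the same key.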

## Network

### Proxies, firewalls, and model gateways

**Applies if:** You upgrade from 0.16.0 or earlier, and traffic to or from your server passes through a proxy, firewall, or model gateway.

#### Traffic to your server

<Warning>
  On Kubernetes, the dispatcher that manages sandboxes can delete sessions’ files if you change its proxy or `ANTHROPIC_BASE_URL` while it runs.
</Warning>

To change the dispatcher’s proxy or address on Kubernetes, follow these steps:

1. Follow [Stop running work](https://platform.claude.com/docs/en/managed-agents/self-hosted/upgrade#run-the-upgrade) through step 3, which stops the dispatcher and its sandboxes. Leave your servers running.
2. Set up the new proxy or address and read a session through it. Continue only when that request returns `200`.
3. Add any dispatcher settings to both releases’ sandbox values files. Apply them with the running release’s chart and [resolve any `.spec.replicas` conflict](https://platform.claude.com/docs/en/managed-agents/self-hosted/troubleshooting#replicas-conflict). After they apply, start each environment’s dispatcher with `kubectl -n cma scale deployment cma-dispatcher --replicas=1`, changing only the namespace.
4. Start your own workers and your clients again.
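
The check in step 2 and the restart in step 3 can be sketched as follows. The function names are hypothetical, and you supply the session URL and any authentication options for `curl`. The check doesn’t follow redirects, so an address that redirects fails it.

```bash
# Hypothetical helper. Arguments: session URL, then extra curl options such as headers.
# Succeeds only on HTTP 200. Without -L, a redirect reports its 3xx code.
expect_200() {
  local url="$1" code
  shift
  code=$(curl -s -o /dev/null -w '%{http_code}' "$@" "$url") || return 1
  if [ "$code" != 200 ]; then
    echo "got $code from $url" >&2
    return 1
  fi
}

# Hypothetical helper. Arguments: one namespace for each environment.
start_dispatchers() {
  local ns
  for ns in "$@"; do
    kubectl -n "$ns" scale deployment cma-dispatcher --replicas=1 || return 1
  done
}
```

Run the check from a place that uses the same network path as the dispatcher, or it might not test the new proxy.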

Requests to the new release can fail in these cases:

* **Your proxy or firewall has rules for `/cma-onprem/` paths:** Add the same rules for `/cma-server/`, which the new release calls. Keep the old rules too, because old sandboxes and the console on your server still use them.
* **A Kubernetes dispatcher’s `ANTHROPIC_BASE_URL` answers with a redirect:** Set it to your server’s final address, because the new dispatcher doesn’t follow redirects.

#### Traffic to your inference provider

Model calls from the new release can fail in these cases:

* **A proxy adds `cache_control` to model calls:** Turn off that behavior.
* **A proxy filters requests to the Claude API:** Allow the `anthropic-beta` header and the `thinking.block_binding` field. If you can’t, [turn off earlier thinking](https://platform.claude.com/docs/en/managed-agents/self-hosted/configuration-reference#earlier-thinking).
* **An `anthropic-messages` model gateway rejects streaming:** Set `inference.gateway.streaming` to `false`.
* **An `anthropic-messages` model gateway rejects web tools:** Delete every `web_tools` setting. Your server then refuses any agent that names a web tool and leaves it turned on. Other agents lose the web tools with no error.

### Custom headers and telemetry

Release 0.20.0 treats these settings differently from 0.18.0:

* **Custom headers:** The server reads an underscore in an `inference.headers` name as a hyphen, and it doesn’t start with a reserved or repeated name. For example, delete `x_api_key`, which becomes the reserved `x-api-key`. If two names differ only by `_` and `-`, keep one.
* **Trace export:** If you export traces, the server forwards a caller’s `tracestate` header along with `traceparent`. Allow `tracestate` on any MCP server or model gateway that rejects unknown headers.
* **Log export:** Unset `OTEL_LOGS_EXPORTER`, which 0.18.0 ignores, unless you want to export the server log. With `otlp`, the log goes to your OpenTelemetry collector, and its lines can identify people. With a value other than `otlp`, `console`, or `none`, the server doesn’t start.
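
The header and log settings can be checked before the upgrade. This sketch uses hypothetical function names and knows only one reserved name, `x-api-key`.

```bash
# Hypothetical helper. Reads one inference.headers name on each line.
# Only x-api-key is checked as reserved.
check_header_names() {
  tr '_' '-' | sort | uniq -c \
    | while read -r count name; do
        if [ "$count" -gt 1 ]; then echo "repeated: $name"; fi
        if [ "$name" = x-api-key ]; then echo "reserved: $name"; fi
      done
}

# Hypothetical helper. Succeeds if the variable is unset or has an accepted value.
logs_exporter_ok() {
  case ${OTEL_LOGS_EXPORTER-none} in
    otlp | console | none) return 0 ;;
  esac
  return 1
}
```

For example, the names `x_api_key`, `x-team`, and `x_team` produce one `reserved` line and one `repeated` line.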

## Next steps

<CardGroup cols={2}>
  <Card title="Upgrade self-hosted Claude Managed Agents" icon="arrows-clockwise" href="https://platform.claude.com/docs/en/managed-agents/self-hosted/upgrade">
    Return to the upgrade steps.
  </Card>

  <Card title="Self-hosted Claude Managed Agents troubleshooting" icon="tool" href="https://platform.claude.com/docs/en/managed-agents/self-hosted/troubleshooting">
    Fix an upgrade that hangs or fails.
  </Card>
</CardGroup>