---
title: Upgrade self-hosted Claude Managed Agents
url: https://platform.claude.com/docs/en/managed-agents/self-hosted/upgrade
description: Upgrade a self-hosted Claude Managed Agents deployment on Kubernetes or on Docker Compose to the current release from any earlier one.
---

<Note>
  To request access to self-hosted Claude Managed Agents, contact your Anthropic account team. If you belong to a Claude Console organization that already has access, [sign in to the Claude Console](https://platform.claude.com) and switch to that organization. Then reload this page.
</Note>

## Who needs to upgrade

Upgrade if you run a release of self-hosted Claude Managed Agents earlier than 0.20.0. Your release number is in the name of the archive that you installed from. You don’t need to install the releases in between.

Plan a maintenance window, because your server is unavailable while you switch releases.

The upgrade includes a migration, a change to the database schema that you can’t undo. To [roll back an upgrade](https://platform.claude.com/docs/en/managed-agents/self-hosted/roll-back), you might have to restore a backup, which loses everything written after that backup.

A patch release, where only the third number changes, has no migration. When you move to a patch release, you can skip the “From” sections and the backup. On Kubernetes, you can also leave your servers running.
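
If you script your upgrades, you can tell the two cases apart from the release numbers alone. This is a minimal sketch that assumes numbers of the form `major.minor.patch` and a target that’s newer than your release. The `upgrade_kind` helper and the release `0.20.1` are hypothetical.

```bash
# Hypothetical helper: prints what moving from release $1 to release $2 involves.
# Assumption: both numbers look like major.minor.patch, and $2 isn't older than $1.
upgrade_kind() {
  if [ "$1" = "$2" ]; then
    echo "none"
  elif [ "${1%.*}" = "${2%.*}" ]; then
    # Dropping the third number leaves the same prefix, so there's no migration.
    echo "patch"
  else
    echo "migration"
  fi
}

upgrade_kind 0.18.0 0.20.0   # prints "migration"
upgrade_kind 0.20.0 0.20.1   # prints "patch" (0.20.1 is a hypothetical release)
```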

## Before you begin

You need the following on the machine where you run the upgrade:

* **The new release’s archive:** Each release comes as a `.tar.gz` file.
* **`age`:** The backup commands use the [`age` encryption tool](https://age-encryption.org). Use version 1.4.0 or later.
* **`pg_dump`, if you deploy on Kubernetes:** Use the same major version as your database server (16 or later), or a restore can fail. Check that it can connect to your database. The default install keeps the password in the `cma-server-db` Secret.
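
One way to check both tool versions on Kubernetes is the following sketch. It assumes that `psql` is installed, that `sort` supports `-V`, and that `age --version` prints a plain version number with an optional leading `v`. The helper names are hypothetical.

```bash
# Hypothetical helper: succeeds if version $1 is at least version $2.
version_at_least() {
  [ "$(printf '%s\n%s\n' "$1" "$2" | sort -V | head -n 1)" = "$2" ]
}

# Hypothetical helper: $1 is your database connection string.
check_tools() {
  local age_version client_major server_num
  # Assumption: age prints a version such as v1.4.0 or 1.4.0.
  age_version=$(age --version) || return 1
  if ! version_at_least "${age_version#v}" 1.4.0; then
    echo "age $age_version is older than 1.4.0" >&2
    return 1
  fi
  # Keep the first number from output such as "pg_dump (PostgreSQL) 16.4".
  client_major=$(pg_dump --version | sed -E 's/^[^0-9]*([0-9]+).*/\1/')
  # server_version_num is 160004 for 16.4, so dividing by 10000 gives the major version.
  server_num=$(psql -d "$1" -Atc 'SHOW server_version_num') || return 1
  if [ "$client_major" != "$((server_num / 10000))" ]; then
    echo "pg_dump $client_major doesn't match server $((server_num / 10000))" >&2
    return 1
  fi
  echo "tools OK"
}
```

Run `check_tools '<connection-string>'`. Because it queries the database, it also shows that this machine can connect.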

## Prepare the new release

Before the maintenance window, extract the new release and give it a copy of your settings. Keep the old archive, images, and settings for a rollback.

<Tabs>
  <Tab title="Kubernetes">
    1. Extract the new archive.
    2. [Build and push the images](https://platform.claude.com/docs/en/managed-agents/self-hosted/kubernetes#build-and-push-the-images) from the new archive. Tag them with its release number. Leave the old sandbox image in your registry, because some existing sessions keep using it.
    3. Copy your server values file (`cma-server-values.yaml`) and each sandbox values file (such as `cma-values.yaml`) to the new archive’s top directory.
    4. In every copy, set `release: 0.20.0` at the top level. Without it, `helm upgrade` fails.
    5. If a copy sets `image.tag`, `image.reference`, or `image.references`, point it to the new images. Otherwise, the old images keep running even if Helm reports success.
    6. If you use the egress gateway, your own sandbox image, the Files API, or a separate database role for migrations, follow [Customized deployments](https://platform.claude.com/docs/en/managed-agents/self-hosted/upgrade/special-cases#customized-deployments).
  </Tab>

  <Tab title="Docker Compose">
    Set up the terminal where you run Compose commands:

    * Run `unset ANTHROPIC_BASE_URL ANTHROPIC_API_KEY ANTHROPIC_AUTH_TOKEN`. Otherwise, Compose passes their values to your server, which uses them for model calls.
    * If your stack uses extra Compose files, list every file in `COMPOSE_FILE`, including `docker-compose.yml` and any `docker-compose.override.yml`. For example, run `export COMPOSE_FILE=docker-compose.yml:docker-compose.egress.yml`.
    * If your stack has a custom project name, export it as `COMPOSE_PROJECT_NAME`.

    Then, prepare the files:

    1. Put the new archive in a permanent directory, because the new stack runs from there.

    2. If your umask is stricter than `022`, run `umask 022`. Otherwise, the new stack doesn’t start.

    3. With the old stack running, go to its Compose directory, which holds its `docker-compose.yml`.

    4. Extract the archive and copy your settings to the new Compose directory. Replace `<directory>` with the full path from step 1 and `<archive>` with the archive’s file name without `.tar.gz`:

       ```bash
       releases="<directory>"
       tar -xzf "$releases/<archive>.tar.gz" -C "$releases" &&
         sh "$releases/<archive>/compose/keep-names.sh" &&
         cp .env compose.config.yaml "$releases/<archive>/compose/"
       ```

       The `keep-names.sh` script records your database and volume names in `.env` so that the new stack finds your data. If a command fails, [resolve the error](https://platform.claude.com/docs/en/managed-agents/self-hosted/troubleshooting#prepare-fails) before you edit the new files.

    5. If you use agent identity or a separate database role for migrations, follow [Customized deployments](https://platform.claude.com/docs/en/managed-agents/self-hosted/upgrade/special-cases#customized-deployments).

    6. Copy over any other files that you added to the old Compose directory. In your own Compose files, check that relative paths still work.

    7. If you edited other files from the old archive, repeat those edits in the new files. Copying the old files would discard the new release’s changes.
  </Tab>
</Tabs>
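
On Kubernetes, a quick text check can catch a missing `release` value or a pinned image before the maintenance window. This sketch assumes block-style YAML with one key per line, so it can miss other layouts. The `check_values` helper is hypothetical.

```bash
# Hypothetical helper: checks each values file that you pass to it.
# Assumption: block-style YAML, with top-level keys at the start of the line.
check_values() {
  local file result=0
  for file in "$@"; do
    if ! grep -Eq '^release:[[:space:]]*"?0\.20\.0"?[[:space:]]*$' "$file"; then
      echo "$file: no top-level release: 0.20.0"
      result=1
    fi
    # List nested tag, reference, and references keys so that you can review them by hand.
    grep -HnE '^[[:space:]]+(tag|references?):' "$file" || true
  done
  return "$result"
}
```

From the new archive’s top directory, run `check_values cma-server-values.yaml cma-values.yaml`. Confirm that each listed image key points to the new images.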

## Make the changes for your release

Start with the first “From” section and stop after the one for your release. Unless an item says otherwise, act before the maintenance window and edit only the new release’s files. The old release fails to start if its files contain a setting that it doesn’t support.
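
The sections are cumulative, so an older release has more to read. This minimal sketch lists the sections for a release, assuming a `0.minor.patch` number. The `sections_for` helper is hypothetical.

```bash
# Hypothetical helper: lists what to read, in order, for release $1.
# Assumption: the release number looks like 0.minor.patch.
sections_for() {
  local minor
  minor=$(printf '%s\n' "$1" | cut -d. -f2)
  if [ "$minor" -lt 20 ]; then echo "From 0.18.0"; fi
  if [ "$minor" -le 17 ]; then echo "From 0.17.0"; fi
  if [ "$minor" -le 16 ]; then echo "From 0.16.0"; fi
  if [ "$minor" -le 15 ]; then echo "From 0.15.0 or earlier"; fi
  if [ "$minor" -lt 13 ]; then echo "CHANGELOG.md in the 0.13.0 archive"; fi
}

sections_for 0.17.0   # prints "From 0.18.0" and then "From 0.17.0"
```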

[Server settings](https://platform.claude.com/docs/en/managed-agents/self-hosted/configuration-reference#where-settings-go) go under `server.config` in the server values file (Kubernetes) or in `compose.config.yaml` (Docker Compose). Items marked Kubernetes name chart values, which go outside `server.config`.

For less common changes, read each later release’s entry in the new archive’s `CHANGELOG.md`. Look for security fixes that call for replacing keys. Use this page’s upgrade procedure in place of the changelog’s.

### From 0.18.0

<Warning>
  [Dynamic workflows](https://platform.claude.com/docs/en/managed-agents/self-hosted/dynamic-workflows) are on by default in 0.20.0. After the first workflow run, you can roll back only by restoring a backup, which loses later writes. Set `workflows.enabled` to `false` until you’re sure that you’ll keep 0.20.0.
</Warning>
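
As an example of where a server setting goes, this sketch prints the fragment that turns workflows off on each platform. It assumes that a dotted name such as `workflows.enabled` maps to nested YAML keys, so confirm the layout in the configuration reference. The `workflows_off` helper is hypothetical.

```bash
# Hypothetical helper: prints the YAML fragment for "kubernetes" or "compose".
# Assumption: workflows.enabled is written as nested YAML keys.
workflows_off() {
  case "$1" in
    kubernetes)
      # Server values file: server settings go under server.config.
      cat <<'EOF'
server:
  config:
    workflows:
      enabled: false
EOF
      ;;
    compose)
      # Assumption: compose.config.yaml holds server settings at its top level.
      cat <<'EOF'
workflows:
  enabled: false
EOF
      ;;
    *)
      echo "usage: workflows_off kubernetes|compose" >&2
      return 1
      ;;
  esac
}

workflows_off kubernetes
```

Merge the fragment into the keys that your file already has. Appending it could leave two `server` keys in one file, which YAML doesn’t allow.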

Some requests that work in 0.18.0 fail in 0.20.0:

* **`web_fetch` refuses some URLs:** It [fetches only URLs from certain sources](https://platform.claude.com/docs/en/managed-agents/self-hosted/web-tools#considerations). If a URL comes from elsewhere, such as a system prompt, send it in a user message.

* **Skill names must be unique:** You can’t create a session if an agent and its subagents have two different skills with the same `name`. Remove or rename one.

* **A request can send at most 50 events:** Larger batches return a `400` error, so split them.

* **Removing an MCP server from a session takes two changes:** Remove the MCP server and its toolset in the same update. Otherwise, the update returns a `400` error, and the agent keeps its access.

* **Four routes under `/cma-server/` need another beta header value:** Add `self-hosted-2026-12-01` to the `anthropic-beta` header of each such request, not to your client’s defaults. If you run 0.17.0 or earlier, add it after the upgrade. Without the value, reads from these routes return a `400` error:

  * `sessions/{id}/sandbox`
  * `sessions/{id}/egress`
  * `environments/{id}/sandbox_options`
  * `admin/model_requests/{message_id}`

* **The old admin CLI’s `find-message` command fails:** Use `cma-server-admin` from the new archive.
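
Two of these changes are mechanical: adding the beta value only for the four routes and capping each batch at 50 events. This sketch assumes request paths without a query string and an events file with one event per line. The helper names, `my-existing-beta`, and `sess_1` are hypothetical.

```bash
# Hypothetical helper: prints the anthropic-beta value for request path $1.
# $2 is the comma-separated value that your client already sends (it can be empty).
# Assumption: $1 has no query string.
beta_for_request() {
  case "$1" in
    */cma-server/sessions/*/sandbox | */cma-server/sessions/*/egress | \
    */cma-server/environments/*/sandbox_options | */cma-server/admin/model_requests/*)
      echo "${2:+$2,}self-hosted-2026-12-01"
      ;;
    *)
      # Every other route keeps the client's defaults.
      echo "$2"
      ;;
  esac
}

# Hypothetical helper: splits file $1 into files of at most 50 lines, named with prefix $2.
# Assumption: the file holds one event per line.
split_events() {
  split -l 50 "$1" "$2"
}

# Hypothetical beta value and session ID.
beta_for_request /cma-server/sessions/sess_1/sandbox my-existing-beta
# prints "my-existing-beta,self-hosted-2026-12-01"
```

`split` names its output files in sequence, so sending them in name order keeps the events in their original order.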

Clients that answer tool calls might need changes:

* **A repeated answer might get no idle event:** Don’t wait for `session.status_idle` after you approve, deny, or send a result for a call that’s already closed.

Agents can also spend more:

* **Fetches cost more:** Each `web_fetch` call makes an extra model request, which your inference provider bills.
* **MCP tools can cost more:** Each model request can carry up to 256 KiB more of the tools’ input schemas. A request that overflows the context window ends the session, so [enable only the MCP tools that an agent needs](https://platform.claude.com/docs/en/managed-agents/mcp-connector#configure-which-mcp-tools-are-available).
* **A workflow run can start up to 1,000 agents:** An agent whose `multiagent` type is `multiagent_20261001` can start a run without being asked. If you leave workflows on, [limit what a run spends](https://platform.claude.com/docs/en/managed-agents/self-hosted/dynamic-workflows#limit-spend).
* **Turns can run without a limit:** A turn that calls sandbox or custom tools doesn’t stop at 500 model replies. Give every unattended session a [session budget](https://platform.claude.com/docs/en/managed-agents/budgets).

Check these security risks:

* **An impostor host can collect your database password:** Check that every connection string that uses a password has `sslmode=verify-full` or `require_auth=scram-sha-256`. The second works only if your database and any pooler support SCRAM authentication. The Compose stack’s own string needs no change.
* **Earlier releases could expose secrets:** [Check which secrets to replace](https://platform.claude.com/docs/en/managed-agents/self-hosted/upgrade/special-cases#exposed-secrets).
* **On Kubernetes, sandboxes might be able to send data out in pings:** Some network plugins let pings bypass network policies, so [check that pings are blocked](https://platform.claude.com/docs/en/managed-agents/self-hosted/kubernetes#check-pings).
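
To check a connection string for the impostor-host risk, you can look for either parameter. This sketch assumes a URL or an unquoted `key=value` string, and it doesn’t see settings that come from environment variables. The helper name and the example host are hypothetical.

```bash
# Hypothetical helper: succeeds if connection string $1 has either protective parameter.
# Assumption: URL form (?a=b&c=d) or unquoted keyword form (a=b c=d).
password_is_protected() {
  printf '%s\n' "$1" |
    grep -Eq '(^|[?& ])(sslmode=verify-full|require_auth=scram-sha-256)($|[& ])'
}

# db.example.com is a hypothetical host.
if password_is_protected 'postgres://cma@db.example.com/cma?sslmode=require'; then
  echo "protected"
else
  echo "needs a change"
fi
# prints "needs a change"
```

The example fails because `sslmode=require` encrypts the connection without checking the server’s hostname.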

The remaining changes depend on your setup:

| If you have | What to do |
| ----- | ----- |
| PgBouncer in transaction mode, including Azure’s built-in one | [Change how your servers connect](https://platform.claude.com/docs/en/managed-agents/self-hosted/upgrade/special-cases#pgbouncer) before you upgrade, or sessions can end permanently. |
| Database connection strings that you wrote | [Check your connection strings](https://platform.claude.com/docs/en/managed-agents/self-hosted/upgrade/special-cases#database-connections) for forms that stop your server from starting. |
| Your own authorization service | [Update its rules and your settings](https://platform.claude.com/docs/en/managed-agents/self-hosted/upgrade/special-cases#authorization-service). Otherwise, your server doesn’t start, or the rules allow more than you intend. |
| A service that trusts session metadata in headers or agent tokens | Keep the `developer` role only for people that you trust. In 0.20.0, a `developer` can set that metadata to pose as someone else. |
| Vaults or credentials that you archived before 0.20.0 | Delete them before or after the upgrade, or their secrets can stay in your database or secret manager. |
| Sessions with [Git repositories](https://platform.claude.com/docs/en/managed-agents/self-hosted/git-repositories) | Check who can commit, because 0.20.0 tells agents to follow the skills in a repository’s `.claude/skills`. |
| Sandbox code that uses the egress gateway | Write hostnames in lowercase, or its requests can be refused. |
| `inference.headers`, exported traces, or `OTEL_LOGS_EXPORTER` | [Check your headers and telemetry](https://platform.claude.com/docs/en/managed-agents/self-hosted/upgrade/special-cases#headers-and-telemetry). Otherwise, your server might not start, might export its log, or might have MCP and model calls rejected. |
| Plans to keep skills in a bucket with `skills.store` | Wait until you’re sure that you’ll keep 0.20.0. After your servers run with it, 0.18.0 and earlier don’t start on your database. |
| Kubernetes with an egress gateway whose certificate authority isn’t self-signed | If a tool such as cert-manager writes the certificate, remove that certificate from the tool permanently. After step 3 of [Stop running work](https://platform.claude.com/docs/en/managed-agents/self-hosted/upgrade#run-the-upgrade), [renew the certificate](https://platform.claude.com/docs/en/managed-agents/self-hosted/agent-identity#renew-the-certificate), which creates a self-signed authority. Otherwise, the egress gateway doesn’t start. |
| Kubernetes with a quota or policy that caps memory | Allow 6 GiB for each server, or it doesn’t start. To keep the old limits on memory and session size instead, set `server.resources.limits.memory` to `4Gi`. |
| A Google Kubernetes Engine (GKE) cluster or sandbox chart that [still uses `v1alpha1`](https://platform.claude.com/docs/en/managed-agents/self-hosted/kubernetes#choose-your-path) | [Hold cluster upgrades](https://platform.claude.com/docs/en/managed-agents/self-hosted/kubernetes#hold-upgrades), which can break sandboxes, and rehearse the steps for your GKE version. On 1.36.3-gke.1767000 or later, you run them in step 3 of [Start the new release](https://platform.claude.com/docs/en/managed-agents/self-hosted/upgrade#start-the-new-release). On an earlier version, see [when to move to `v1beta1`](https://platform.claude.com/docs/en/managed-agents/self-hosted/kubernetes#move-to-v1beta1). |
| GKE 1.36.3-gke.1767000 or later | Use Helm 3, or use Helm 4.1.1 or later. The sandbox chart can refuse Helm 4.0.0 through 4.1.0. |
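
For the Helm requirement on newer GKE versions, a version check might look like this sketch. It assumes that `sort` supports `-V` and that you pass a stable version number. The `helm_ok_for_gke` helper is hypothetical.

```bash
# Hypothetical helper: succeeds for Helm 3 or for Helm 4.1.1 and later.
# Assumption: $1 is a stable version such as v4.1.1, with an optional leading v.
helm_ok_for_gke() {
  local version="${1#v}"
  case "$version" in
    3.*) return 0 ;;
  esac
  # 4.1.1 sorts first only if the version is 4.1.1 or later.
  [ "$(printf '%s\n4.1.1\n' "$version" | sort -V | head -n 1)" = "4.1.1" ]
}

helm_ok_for_gke v4.1.0 || echo "change Helm version"   # prints "change Helm version"
```

To check your own install, run `helm_ok_for_gke "$(helm version --template '{{.Version}}')"`.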

If you run 0.18.0 or any later release, skip to [Stop running work](https://platform.claude.com/docs/en/managed-agents/self-hosted/upgrade#run-the-upgrade).

### From 0.17.0

<Warning>
  On Kubernetes, 0.17.0 and earlier can delete files that a session still needs if `dispatcher.retentionDays` is more than `0`. Before you upgrade, set it to `0` and apply the change to the old release, through Argo CD or a similar tool if you use one.
</Warning>

If you’ve paused an agent on Kubernetes, keep `dispatcher.retentionDays` at `0` until that agent’s sessions have run again.

Releases after 0.17.0 change what your agents and clients can do:

* **Custom tool names can’t start with `ant__`:** An agent with such a tool can’t start sessions. Rename the tool in a new agent version and point coordinators and clients to it. Have clients handle both names until existing sessions end.
* **Skill versions must match:** Sessions don’t start if a coordinator and its subagents write the same skill’s version differently. Even `latest` counts as different from the newest version number. Use one value and point the coordinator to the updated subagents.
* **Event streams close 1 minute after a single sign-on token expires:** The turn continues, and the client gets no error. Have clients reconnect with a fresh token and [list past events](https://platform.claude.com/docs/en/managed-agents/events-and-streaming#list-past-events) to fill the gap.
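
To find skill versions that don’t match, you can compare what each agent writes. This sketch assumes that you’ve already listed one coordinator and its subagents as `agent skill version` lines. The helper, agent names, skill names, and version values are hypothetical.

```bash
# Hypothetical helper: reads "agent skill version" lines and prints each skill
# whose version is written in more than one way.
mismatched_skills() {
  # Appending "" makes awk compare text, so 1 and 1.0 count as different.
  awk '!($2 in seen) { seen[$2] = ($3 ""); next }
       seen[$2] != ($3 "") && !($2 in reported) { print $2; reported[$2] = 1 }'
}

# Hypothetical agents, skills, and versions.
printf '%s\n' \
  'coordinator reports latest' \
  'researcher reports 3' \
  'coordinator charts 2' \
  'researcher charts 2' | mismatched_skills   # prints "reports"
```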

The new release fails to start if you have any of these settings:

| If you have | What to do |
| ----- | ----- |
| `admin` for everyone through `default_role` or a group pattern such as `*` | Give `admin` only to named groups. Callers with [a lower role](https://platform.claude.com/docs/en/managed-agents/self-hosted/configure#what-each-role-can-do) see only what they created. |
| An `issuer_url` that starts with `http://` | Follow the [steps to move an issuer to HTTPS](https://platform.claude.com/docs/en/managed-agents/self-hosted/upgrade/special-cases#issuer-https). |
| A secret manager address that starts with `http://` | Use `https://`, including in variables such as `AWS_ENDPOINT_URL`. |
| The sample server API key, `<pick-a-strong-server-api-key>` | [Replace the sample key](https://platform.claude.com/docs/en/managed-agents/self-hosted/upgrade/special-cases#placeholder-key), which is publicly known. |
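
A text search can find some of these settings in your copied files. This sketch assumes that each key and its value share a line. It doesn’t check role assignments or secret manager addresses other than `AWS_ENDPOINT_URL`, so review those by hand. The `find_blocked_settings` helper is hypothetical.

```bash
# Hypothetical helper: prints matching lines with file names and line numbers.
# Assumption: each key and its value are on the same line.
# The pattern http:// doesn't match https://, so fixed lines stay out of the output.
find_blocked_settings() {
  grep -HniE \
    -e 'issuer_url.*http://' \
    -e 'AWS_ENDPOINT_URL.*http://' \
    -e '<pick-a-strong-server-api-key>' \
    "$@"
}
```

For example, run `find_blocked_settings .env compose.config.yaml` in the new Compose directory. No output means that none of the three patterns matched.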

The remaining changes depend on your setup:

| If you have | What to do |
| ----- | ----- |
| An issuer that other organizations share, such as Google or GitHub Actions | [Limit who gets a role](https://platform.claude.com/docs/en/managed-agents/self-hosted/upgrade/special-cases#shared-issuer). Otherwise, your server might not start, or strangers might be able to sign in. |
| A service that verifies agent tokens | [Update its rules for the new claims](https://platform.claude.com/docs/en/managed-agents/self-hosted/upgrade/special-cases#agent-token-claims). Otherwise, a deny rule on `sub` lets tokens through. |
| A connection pooler or connection strings that you wrote | [Check your connection strings](https://platform.claude.com/docs/en/managed-agents/self-hosted/upgrade/special-cases#database-connections) for forms that stop the migration or your server. |
| A model gateway, proxy, or inference provider that refuses compaction requests | Under `compaction.summary_triggers`, list each model ID with a token count that’s 60% of its context window. Otherwise, long sessions fail. |
| Kubernetes with `egress.gateway.internalCIDRs` | Delete IPv6 entries, which the chart refuses. Check that the egress gateway reaches the Kubernetes API, DNS, and your server without that list. |
| Kubernetes with the egress gateway | Set `egress.gateway.resources.limits.memory` to `1Gi` if you pass `--reuse-values` or if your sandbox values file has a lower limit. With less, the egress gateway can run out of memory and cut off your sandboxes. |
| Docker Compose with a dotless hostname, such as `proxy`, in an `issuer_url`, a vault credential, or a URL that an existing session uses | The name stops resolving, but don’t change it, because tokens and credentials depend on it. Instead, in `docker-compose.yml`, map it to its address under `extra_hosts` for `cma-server`. Do the same for any `cma-egress` service. |
| Docker Compose with any other dotless name for an outside host | Use the fully qualified name. |
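
For `compaction.summary_triggers`, each token count is 60% of the model’s context window. This sketch computes the counts and prints each one next to its model ID. The helper, model IDs, and window sizes are hypothetical.

```bash
# Hypothetical helper: reads "model_id context_window" lines and prints each model ID with its token count.
summary_triggers() {
  local model window
  while read -r model window; do
    # Multiply before dividing so that integer arithmetic keeps its precision.
    echo "$model $((window * 60 / 100))"
  done
}

# Hypothetical model IDs and context windows.
printf '%s\n' 'example-model-a 200000' 'example-model-b 1000000' | summary_triggers
# The two lines hold 120000 and 600000.
```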

If you run 0.17.0, skip to [Stop running work](https://platform.claude.com/docs/en/managed-agents/self-hosted/upgrade#run-the-upgrade).

### From 0.16.0

<Warning>
  On Kubernetes, the upgrade can permanently delete the `/workspace` volumes of sessions that were deleted or lost in a restore. While the old release still runs, [copy any files that you need](https://platform.claude.com/docs/en/managed-agents/self-hosted/upgrade/special-cases#deleted-sessions-volumes).
</Warning>

Releases after 0.16.0 need these changes in your clients:

* **Outcomes aren’t available:** A `user.define_outcome` event returns a `400` error, so send the task in a `user.message`. Let open outcomes finish before you upgrade, or they get no verdict.
* **Event streams close after 10 minutes without an event:** The client gets no error, and the turn might still be running. Have clients reconnect and list past events. Until they do, raise `limits.event_stream_idle_timeout`.
* **Numbers for a memory store’s `access` swap meanings:** A client that sends a number gets the other permission with no error. Send `read_only` or `read_write` instead.

The remaining changes depend on your setup:

| If you have | What to do |
| ----- | ----- |
| A session with hundreds of megabytes of events (10,000 turns take about 140 MB) | Raise `limits.max_event_read_bytes` past that size and add server memory, or the session can end permanently. |
| Agents that use MCP servers | Set `mcp.max_result_bytes` to `102400` to keep the old 100 KiB limit on a stored result. After a rollback, a larger result can end its session permanently. Remove the setting when you’re sure that you’ll keep 0.20.0 and your servers have enough memory for results of up to 8 MiB. |
| Agents that use fast mode with Claude Opus 4.8, or with any model on Amazon Bedrock, Microsoft Foundry, or a `bedrock-invoke` model gateway | Update them to meet the [requirements for fast mode](https://platform.claude.com/docs/en/managed-agents/self-hosted/inference-provider/feature-support#fast-mode). Otherwise, existing agents run at standard speed with no error. You also can’t save such an agent or override a session’s model with fast mode. |
| A proxy, a firewall with path rules, or a model gateway | Follow [Proxies, firewalls, and model gateways](https://platform.claude.com/docs/en/managed-agents/self-hosted/upgrade/special-cases#proxies) before you upgrade or change a proxy. Otherwise, requests can fail, and sessions can lose files. |
| An `@` after the host in your server’s `ANTHROPIC_BASE_URL`, AWS endpoint, or credential profile’s `base_url` | Write it as `%40`, or your server doesn’t start. |
| An `@` after the host in an `issuer_url` | Get an address without one from your identity provider, or your server doesn’t start. |
| `claude-opus-4-6` or `claude-opus-4-7` through a model gateway or Amazon Bedrock | If requests for 128,000 output tokens are refused or throttled there, set `max_tokens: 64000` for those models under `models.settings`. |
| Kubernetes with `egress.mode` set to `closed` or `gateway` | [Run the startup checks yourself](https://platform.claude.com/docs/en/managed-agents/self-hosted/kubernetes#test-an-address) and close any open route. Sandboxes don’t start if they can reach the internet over IPv6 or reach node-level DNS, such as NodeLocal DNSCache. |
| Kubernetes with images preloaded on nodes | Set `image.pullPolicy` to `IfNotPresent` in every sandbox values file, or sandboxes don’t start. |
| Docker Compose | Leave disk space for each session’s `/workspace`, which usually stays for 7 idle days. To shorten that, set `CMA_SANDBOX_WORKSPACE_KEEP` in `.env` to a value such as `3d`. |
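
To rewrite an `@` that comes after the host, encode only the part of the URL that follows the host. This sketch assumes that the host ends at the first `/` after the scheme. The helper name and the example URL are hypothetical.

```bash
# Hypothetical helper: writes each @ after the host in URL $1 as %40.
# Assumption: the host ends at the first / after the scheme.
encode_at_after_host() {
  local scheme rest authority suffix
  scheme="${1%%://*}"
  rest="${1#*://}"
  authority="${rest%%/*}"          # The host, plus any user information and port.
  suffix="${rest#"$authority"}"    # Everything from the first / onward.
  printf '%s://%s%s\n' "$scheme" "$authority" "$(printf '%s' "$suffix" | sed 's/@/%40/g')"
}

# Hypothetical URL.
encode_at_after_host 'https://gateway.example.com/team@prod/v1'
# prints "https://gateway.example.com/team%40prod/v1"
```

Don’t use it on an `issuer_url`, which needs an address without an `@` from your identity provider.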

If you run 0.16.0, skip to [Stop running work](https://platform.claude.com/docs/en/managed-agents/self-hosted/upgrade#run-the-upgrade).

### From 0.15.0 or earlier

Releases after 0.15.0 use different names and defaults:

* **`cma-onprem` becomes `cma-server`:** Update the scripts, imports, and alerts that name a command or an SDK helper package.
* **On Kubernetes, `helm upgrade` requires `earlierNames`:** In the server values file, set it to `true` if your server’s Deployment is named `cma-onprem` or `false` if it’s named `cma-server`. Keep it for later upgrades. With `true`, use the [earlier object names](https://platform.claude.com/docs/en/managed-agents/self-hosted/upgrade/special-cases#object-names) in commands.
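
The value of `earlierNames` follows from the Deployment’s name, as in this sketch. The `earlier_names_line` helper is hypothetical.

```bash
# Hypothetical helper: prints the line for server Deployment name $1.
earlier_names_line() {
  case "$1" in
    cma-onprem) echo "earlierNames: true" ;;
    cma-server) echo "earlierNames: false" ;;
    *)
      # Fail on an empty or unexpected name instead of guessing.
      echo "unexpected Deployment name: '$1'" >&2
      return 1
      ;;
  esac
}

earlier_names_line cma-onprem   # prints "earlierNames: true"
```

To get the name, run `kubectl -n cma-server get deployment -l anthropic.com/role=server` against the old release.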

Other changes depend on your setup:

| If you have | What to do |
| ----- | ----- |
| `inference.attribution` or `CMA_INFERENCE__ATTRIBUTION` | Delete it, or your server doesn’t start. Every model call to the Claude API [includes session, agent, and environment IDs](https://platform.claude.com/docs/en/managed-agents/self-hosted-data-and-access#what-the-server-sends-to-its-inference-provider). |
| Kubernetes with `egress.mode: gateway` | [Name your server’s Services](https://platform.claude.com/docs/en/managed-agents/self-hosted/upgrade/special-cases#gateway-services) in the sandbox values file, or `helm upgrade` fails. |
| Kubernetes with agents that leave processes running | Set `sandbox.idleTimeout` to `30m`, the old default, in every sandbox values file. Otherwise, an idle sandbox and its processes end after about 5 minutes. |
| Docker Compose with your own Compose files or mounted files | Update the [earlier Compose paths](https://platform.claude.com/docs/en/managed-agents/self-hosted/upgrade/special-cases#compose-paths), or the new stack doesn’t find your files. |

If you run 0.14.0 or earlier, these changes also apply:

* **Your server needs an encryption key to start:** Set `CMA_STORE__CREDENTIALS_ENCRYPTION_KEY`, one of the [database settings](https://platform.claude.com/docs/en/managed-agents/self-hosted/configuration-reference#database). If you had no encryption key, stored credentials don’t work until you run `cma-server reseal` after the upgrade.
* **Web tools are off by default:** If agents use `web_search` or `web_fetch`, [turn on web tools](https://platform.claude.com/docs/en/managed-agents/self-hosted/web-tools#turn-on-web-tools). Otherwise, an agent that names either tool and leaves it enabled can’t start sessions, and other agents lose the tools with no error.
* **Sessions paused individually in 0.14.0 can run again:** To keep one stopped, [pause its agent](https://platform.claude.com/docs/en/managed-agents/self-hosted/pause-an-agent) before you upgrade. That stops all of the agent’s sessions.
* **On Kubernetes, `helm upgrade` requires `egress.mode`:** Set it in every sandbox values file. To keep the old default, use `publicInternet` with `egress.clusterCIDRs` and `egress.cmaServer`, as in [Deploy on Kubernetes](https://platform.claude.com/docs/en/managed-agents/self-hosted/kubernetes#install-the-stack).
* **On Docker Compose, port 8400 listens only on `127.0.0.1`:** To serve remote clients, put a TLS proxy on the Docker host.

If your release is earlier than 0.13.0, also follow `CHANGELOG.md` in the 0.13.0 archive.

## Stop running work

Your maintenance window starts here. Stop sandboxes while your server is still running, or they lose any [memory store](https://platform.claude.com/docs/en/managed-agents/memory) files that they haven’t saved.

<Tabs>
  <Tab title="Kubernetes">
    If a tool such as Argo CD manages your deployment, turn off its automated sync, or it can undo your changes and restart what you stop. Leave it off until everything runs again and the tool’s source matches what you deployed.

    Set `$server` to the name of your server’s Deployment:

    ```bash
    server=$(kubectl -n cma-server get deployment -l anthropic.com/role=server -o jsonpath='{.items[*].metadata.name}')
    echo "$server"
    ```

    If the output is empty, check that `kubectl` points to the right cluster.

    Then, let sessions finish and stop the old release:

    1. Stop your clients from sending messages. In a second terminal that [points to your server](https://platform.claude.com/docs/en/managed-agents/self-hosted/call-the-api#point-your-client-at-your-server), run `ant beta:sessions list --status running` until no session is running. If one doesn’t finish, [interrupt the agent](https://platform.claude.com/docs/en/managed-agents/events-and-streaming#interrupt-the-agent).

    2. If you run workers outside the sandbox chart, [stop each of their sessions gracefully](https://platform.claude.com/docs/en/managed-agents/self-hosted-sandboxes-operations#stop-a-session-gracefully). Send those requests to your server, not to `api.anthropic.com`. Wait until no work item is `stopping`.

    3. In your first terminal, stop the dispatcher, which manages sandboxes, and end the sandbox pods. Repeat for each environment, changing only the namespace after `-n`:

       ```bash
       kubectl -n cma scale deployment cma-dispatcher --replicas=0
       kubectl -n cma wait --for=delete pod -l anthropic.com/role=dispatcher \
         --field-selector=status.phase=Running --timeout=2m
       kubectl -n cma delete pod -l anthropic.com/role=sandbox
       ```

    4. Stop your servers:

       ```bash
       kubectl -n cma-server scale "deployment/$server" --replicas=0
       kubectl -n cma-server wait --for=delete pod -l anthropic.com/role=server --timeout=90s
       ```
  </Tab>

  <Tab title="Docker Compose">
    Set up the terminal where you run Compose commands:

    * Run `unset ANTHROPIC_BASE_URL ANTHROPIC_API_KEY ANTHROPIC_AUTH_TOKEN`. Otherwise, Compose passes their values to your server, which uses them for model calls.
    * If your stack uses extra Compose files, list every file in `COMPOSE_FILE`, including `docker-compose.yml` and any `docker-compose.override.yml`. For example, run `export COMPOSE_FILE=docker-compose.yml:docker-compose.egress.yml`.
    * If your stack has a custom project name, export it as `COMPOSE_PROJECT_NAME`.

    Then, let sessions finish and stop the sandboxes:

    1. Stop your clients from sending messages. In a second terminal that [points to your server](https://platform.claude.com/docs/en/managed-agents/self-hosted/call-the-api#point-your-client-at-your-server), run `ant beta:sessions list --status running` until no session is running. If one doesn’t finish, [interrupt the agent](https://platform.claude.com/docs/en/managed-agents/events-and-streaming#interrupt-the-agent).

    2. If you run workers outside the stack, [stop each of their sessions gracefully](https://platform.claude.com/docs/en/managed-agents/self-hosted-sandboxes-operations#stop-a-session-gracefully). Send those requests to your server, not to `api.anthropic.com`. Wait until no work item is `stopping`.

    3. Let idle sandboxes save their memory store files. Wait 1 minute longer than `CMA_SANDBOX_MAX_IDLE` in the old `.env`. By default, the wait is 2 minutes.

    4. In your first terminal, go to the old Compose directory and run `docker compose stop sandbox`. If you use the egress gateway, add `cma-egress` to that command.

    Leave the rest of the stack running, because the backup needs its database.
  </Tab>
</Tabs>

## Back up the database

A database dump holds all session history in plain text, so you encrypt it with a backup key. If you don’t have one, create it:

```bash
age-keygen -o cma-backup.agekey
age-keygen -y cma-backup.agekey > cma-backup.agepub
```

Store the private key, `cma-backup.agekey`, apart from your backups. You can’t restore without it. Keep the public key, `cma-backup.agepub`, in the directory where you run the backup commands.

Then, make the backup under an unused file name, because `age` overwrites existing files.

<Tabs>
  <Tab title="Kubernetes">
    Take the connection string from `migrate.database.url` in your server values file. If that isn’t set, use `database.url`. Leave out any password, because the command prompts for it. Point any certificate path at a copy on this machine.

    Run these commands with the old release’s number in place of `<old-version>`:

    ```bash
    set -o pipefail
    PGSSLMODE=require pg_dump -d '<connection-string>' -Fc \
      | age -r "$(cat cma-backup.agepub)" -o "cma_server-<old-version>.dump.age"
    ```
  </Tab>

  <Tab title="Docker Compose">
    Run these commands in the old Compose directory. Replace `<old-version>` with the old release’s number and leave the variables as they are:

    ```bash
    set -o pipefail
    docker compose exec -T postgres sh -c 'pg_dump -U "$POSTGRES_USER" -d "$POSTGRES_DB" -Fc' \
      | age -r "$(cat cma-backup.agepub)" -o "cma_server-<old-version>.dump.age"
    ```
  </Tab>
</Tabs>

If you see any error, the backup isn’t usable. Fix the cause and make the backup again before you continue. To confirm that it loads, you can [test the backup](https://platform.claude.com/docs/en/managed-agents/self-hosted/restore-a-backup#test-a-backup).
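
If you script the backup, a small wrapper can refuse to overwrite a file and discard the output of a failed run. This sketch assumes Bash and `cma-backup.agepub` in the current directory. The `encrypted_backup` helper is hypothetical.

```bash
# Hypothetical helper: $1 is the output file, and the rest is the dump command.
# Assumption: cma-backup.agepub is in the current directory.
encrypted_backup() {
  local out="$1"
  shift
  if [ -e "$out" ]; then
    echo "$out already exists, so choose another name" >&2
    return 1
  fi
  # The subshell keeps pipefail local. With it, a failed dump fails the whole pipeline.
  if (set -o pipefail; "$@" | age -r "$(cat cma-backup.agepub)" -o "$out"); then
    echo "wrote $out"
  else
    rm -f -- "$out"   # Remove the partial file so that nobody restores from it.
    echo "backup failed" >&2
    return 1
  fi
}
```

On Kubernetes, you might run `encrypted_backup cma_server-0.18.0.dump.age env PGSSLMODE=require pg_dump -d '<connection-string>' -Fc`. The wrapper sees only exit statuses, so still read the output for errors.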

If you ever rotated the encryption key because it might have leaked, [replace the signing key](https://platform.claude.com/docs/en/managed-agents/self-hosted/upgrade/special-cases#exposed-secrets) now.

## Start the new release

The new release migrates the database and then starts your server.

<Tabs>
  <Tab title="Kubernetes">
    1. In your database, check that `pg_stat_activity` shows no long-running query or transaction. Either one can block the migration.

    2. From the new archive’s top directory, upgrade the server chart. If your database is larger than a few gigabytes, add `--timeout 30m` so that Helm waits for the migration.

       If you use autoscaling, the usual `helm upgrade` doesn’t start stopped servers. To start them, follow the two steps in [Autoscaled servers](https://platform.claude.com/docs/en/managed-agents/self-hosted/upgrade/special-cases#autoscaling).

       ```bash
       helm upgrade cma-server kubernetes/server/chart --namespace cma-server -f cma-server-values.yaml --wait
       ```

    3. After that command succeeds, upgrade the sandbox chart, which starts the dispatcher again.

       On GKE 1.36.3-gke.1767000 or later with sandboxes on the `v1alpha1` API, follow the [steps for your GKE version](https://platform.claude.com/docs/en/managed-agents/self-hosted/kubernetes#choose-your-path). On any other cluster, run this command for each environment with its Helm release name, namespace, and sandbox values file:

       ```bash
       helm upgrade cma kubernetes/chart --namespace cma -f cma-values.yaml --wait
       ```

    4. If you reach your server through `kubectl port-forward`, restart that command.
  </Tab>

  <Tab title="Docker Compose">
    <Warning>
      Don’t add `-v` to `docker compose down`. That option deletes your database.
    </Warning>

    To switch stacks, run these commands with the full path of the new archive’s `compose` directory as `<new-directory>`:

    1. From the old Compose directory, check that the new `.env` exists and stop the old stack:

       ```bash
       ls "<new-directory>/.env" && docker compose down
       ```

    2. Build and start the new stack. The command waits until your server is healthy:

       ```bash
       cd "<new-directory>" && docker compose up --build -d
       ```
  </Tab>
</Tabs>
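
For the `pg_stat_activity` check on Kubernetes, one possible query is in this sketch. It assumes that `psql` is installed and treats 1 minute as long-running, which is a threshold to adjust for your database. The `long_running` helper is hypothetical.

```bash
# Hypothetical helper: $1 is your database connection string.
# Assumption: anything open for more than 1 minute counts as long-running.
long_running() {
  # A running query has a transaction too, so xact_start covers both cases.
  psql -d "$1" -c "
    SELECT pid, usename, state, now() - xact_start AS open_for, left(query, 80) AS query
    FROM pg_stat_activity
    WHERE datname = current_database()
      AND pid <> pg_backend_pid()
      AND xact_start < now() - interval '1 minute'
    ORDER BY xact_start"
}
```

Run `long_running '<connection-string>'` before `helm upgrade` and look for an empty result. Use a role that can see other roles’ activity, such as a member of `pg_read_all_stats`. Otherwise, PostgreSQL hides those columns and the query can miss rows.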

## Check the result

[Start a session](https://platform.claude.com/docs/en/managed-agents/self-hosted/call-the-api#start-a-session) and ask the agent to run a command. If the command runs, your clients can send messages again. Then, finish any changes that had to wait for the upgrade, such as replacing exposed secrets.

On Docker Compose, the old and new directories control the same stack, so `docker compose down -v` in either one deletes your database.

If the new release doesn’t start or the command doesn’t run, [troubleshoot the upgrade](https://platform.claude.com/docs/en/managed-agents/self-hosted/troubleshooting#upgrades). If you can’t fix the cause, [roll back the upgrade](https://platform.claude.com/docs/en/managed-agents/self-hosted/roll-back).

## Next steps

<CardGroup cols={2}>
  <Card title="Differences from the hosted service" icon="arrows-left-right" href="https://platform.claude.com/docs/en/managed-agents/self-hosted/differences">
    See which features work differently on your server.
  </Card>
</CardGroup>
