---
title: Investigate a flagged agent
url: https://platform.claude.com/docs/en/managed-agents/self-hosted/risk-detection/investigate-a-flagged-agent
description: Read a risk detection finding, check its evidence, pause the agent, and apply the recommended fix.
---

When [risk detection](https://platform.claude.com/docs/en/managed-agents/self-hosted/risk-detection) flags an agent, follow these steps to see what happened and stop it from happening again. In this example, you’re an administrator, and a support triage agent has a high-risk session because the agent followed instructions hidden in a ticket.

## Investigate the agent

<Steps>
  <Step title="Open the findings">
    Click **Review flagged agent** in the email, or select the risk on the **Risk detection** page. The agent’s findings are grouped by session.
  </Step>

  <Step title="Read the finding">
    Expand the finding. **What Claude found** describes what the agent did, **From the transcript** shows the evidence, and **What to do** recommends a fix. To read the whole session, open an excerpt and click **Open session**.
  </Step>

  <Step title="Apply the fix">
    To stop the agent before you change it, see [Pause the agent while you fix it](https://platform.claude.com/docs/en/managed-agents/self-hosted/risk-detection/investigate-a-flagged-agent#pause-the-agent-while-you-fix-it). In this example, the fix is to turn off tools that the agent doesn’t need. To make the change yourself, click **Open agent**. To have Claude Code make it, go to **Fix with Claude Code**, click **Show full prompt** to read the prompt, and use **Open in** to send it to Claude Code.
  </Step>

  <Step title="Update existing sessions">
    <Warning>
      You can’t undo an archive, and an archived session can lose its files.
    </Warning>

    Existing sessions keep the tools that they started with, so fixing the agent doesn’t fix them. First, interrupt any running sessions. Then, for each of the agent’s sessions, [update its tools](https://platform.claude.com/docs/en/managed-agents/session-operations#updating-the-agent-configuration) or [archive it](https://platform.claude.com/docs/en/managed-agents/session-operations#archiving-a-session). Also update any coordinators and clients that pin the agent’s old version.
  </Step>
</Steps>
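
If the agent has many sessions, it can help to plan the **Update existing sessions** step before you run it. The following is a minimal sketch that only orders the work and makes no API calls. `Session`, its fields, `plan_cleanup`, the action names, the session IDs, and the tool names are all hypothetical, and the rule for choosing between an update and an archive is an assumption.

```python
from dataclasses import dataclass


@dataclass
class Session:
    """Hypothetical local record of a session, not an SDK type."""

    id: str
    running: bool
    tools: set[str]
    keep: bool  # Assumption: True if you still need the session or its files


def plan_cleanup(sessions: list[Session], allowed_tools: set[str]) -> list[tuple]:
    """Hypothetical helper: return the cleanup actions in the order to run them."""
    # Interrupt every running session before changing any session.
    plan: list[tuple] = [("interrupt", s.id) for s in sessions if s.running]
    for s in sessions:
        if s.keep:
            # Keep only the tools that the fixed agent still has.
            plan.append(("update_tools", s.id, sorted(s.tools & allowed_tools)))
        else:
            # An archive can't be undone, so use it only for unneeded sessions.
            plan.append(("archive", s.id))
    return plan


# Hypothetical session IDs and tool names.
sessions = [
    Session("a", running=True, tools={"read_ticket", "send_email"}, keep=True),
    Session("b", running=False, tools={"read_ticket", "send_email"}, keep=False),
]
plan = plan_cleanup(sessions, allowed_tools={"read_ticket"})
for action in plan:
    print(action)
# ('interrupt', 'a')
# ('update_tools', 'a', ['read_ticket'])
# ('archive', 'b')
```

Building the plan first lets you review the list of archives, which are permanent, before you act on it.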

If the flag is a mistake, you can dismiss it, but you can’t undo a dismissal. Open the menu (⋯) on the session’s row, and click **Dismiss session**. To learn what a dismissal does, see [Dismissed sessions](https://platform.claude.com/docs/en/managed-agents/self-hosted/risk-detection/settings-and-limits#dismissed-sessions).

## Pause the agent while you fix it

<Warning>
  A pause stops all of the agent’s running sessions, blocks new sessions, and ends the sandboxes of all its sessions. Resuming doesn’t bring the sandboxes back.
</Warning>

1. On the page with the agent’s findings, click **Pause agent**, and confirm.
2. Apply the fix, and update existing sessions.
3. Click **Resume**, and confirm with **Resume agent**.

After you resume the agent, new sessions can start again, and a stopped session continues at its next message. If [automatic pause](https://platform.claude.com/docs/en/managed-agents/self-hosted/risk-detection#pause-agents-automatically) is on, the next check can pause the agent again.
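
The following toy model sketches what a pause changes and what a resume does and doesn’t restore. It isn’t the product’s implementation or API: `Agent`, `Session`, their fields, methods, and status names are hypothetical.

```python
from dataclasses import dataclass, field


@dataclass
class Session:
    """Hypothetical model of a session, not an SDK type."""

    status: str = "running"
    original_sandbox_alive: bool = True


@dataclass
class Agent:
    """Hypothetical model of an agent, not an SDK type."""

    paused: bool = False
    sessions: list[Session] = field(default_factory=list)

    def start_session(self) -> Session:
        if self.paused:
            raise RuntimeError("agent is paused")  # A pause blocks new sessions.
        session = Session()
        self.sessions.append(session)
        return session

    def pause(self) -> None:
        self.paused = True
        for session in self.sessions:
            if session.status == "running":
                session.status = "stopped"
            # The sandbox ends for every session, running or not.
            session.original_sandbox_alive = False

    def resume(self) -> None:
        # Only unblocks the agent. Sessions and sandboxes stay as they are.
        self.paused = False

    def send_message(self, session: Session) -> None:
        session.status = "running"  # A stopped session continues here.


agent = Agent()
session = agent.start_session()
agent.pause()
agent.resume()
print(session.status)  # stopped
agent.send_message(session)
print(session.status, session.original_sandbox_alive)  # running False
```

In this model, the session continues only when it gets a message, and its original sandbox stays gone.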