---
title: Risk detection pricing
url: https://platform.claude.com/docs/en/managed-agents/self-hosted/risk-detection/pricing
description: See how risk detection is billed, which sessions a check reviews, and how to control spend.
---

This page explains how [risk detection](https://platform.claude.com/docs/en/managed-agents/self-hosted/risk-detection) is billed and what limits its spend.

## Rates

Each review calls Claude Haiku 5.5 through your server’s [inference provider](https://platform.claude.com/docs/en/managed-agents/self-hosted/inference-provider), which bills you for the calls. For the model’s rates on the Claude API, see [Model pricing](https://platform.claude.com/docs/en/about-claude/pricing#model-pricing).
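
To get a rough sense of what a single review costs, you can multiply token counts by per-token rates. The following minimal sketch uses the Claude API rates for Claude Haiku 5.5 on prompts up to 100,000 tokens ($0.10 input and $0.50 output per million tokens), with no caching or other discounts. Prompts over 100,000 tokens cost $0.50 input and $2.50 output per million tokens. The function `review_cost` and the token counts are hypothetical placeholders, not measured usage.

```python
from decimal import Decimal

TOKENS_PER_MILLION = Decimal(1_000_000)


def review_cost(
    input_tokens: int,
    output_tokens: int,
    input_rate: Decimal,
    output_rate: Decimal,
) -> Decimal:
    """Hypothetical helper: estimate one review's cost in USD.

    Both rates are quoted in USD per million tokens.
    """
    total = input_tokens * input_rate + output_tokens * output_rate
    return total / TOKENS_PER_MILLION


# Placeholder token counts; Claude API rates for prompts up to 100,000 tokens.
cost = review_cost(20_000, 1_000, Decimal("0.10"), Decimal("0.50"))
print(f"${cost:.4f}")  # $0.0025
```

Because the inference provider bills you for the calls, use its rates for the estimate if they differ from the Claude API rates.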

## How usage is counted

The first check reviews [sessions from the last 28 days](https://platform.claude.com/docs/en/managed-agents/self-hosted/risk-detection/settings-and-limits#what-a-check-covers). After that, each daily check reviews the sessions that are new or have changed since the last check.

Administrators see the last completed check’s cost on the **Risk detection** page.

## Controlling spend

* **Agents:** An administrator can [select fewer agents](https://platform.claude.com/docs/en/managed-agents/self-hosted/risk-detection/setup#turn-on-risk-detection) to review.
* **Daily limit:** Checks stop when daily spend reaches $2,000 USD, calculated at [list prices](https://platform.claude.com/docs/en/about-claude/pricing#model-pricing).
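
The two controls can be sketched together as a filter plus a cap. In this rough model, `run_check`, the agent names, and the costs are hypothetical.

```python
from decimal import Decimal

DAILY_LIMIT_USD = Decimal("2000")


def run_check(
    reviews: list[tuple[str, Decimal]],
    selected_agents: set[str],
    spent_today: Decimal = Decimal("0"),
) -> tuple[int, Decimal]:
    """Hypothetical model of a check.

    `reviews` holds (agent, cost at list prices) pairs. Returns the number
    of reviews performed and the day's total spend afterward.
    """
    performed = 0
    for agent, cost in reviews:
        if agent not in selected_agents:
            continue  # Unselected agents add no cost.
        if spent_today >= DAILY_LIMIT_USD:
            break  # Checks stop at the daily spend limit.
        spent_today += cost
        performed += 1
    return performed, spent_today


# Made-up queue, starting $0.10 below the daily limit.
queue = [
    ("support", Decimal("0.05")),
    ("billing", Decimal("0.05")),
    ("support", Decimal("0.05")),
    ("support", Decimal("0.05")),
]
performed, spent = run_check(queue, {"support"}, Decimal("1999.90"))
print(performed, spent)  # 2 2000.00
```

In this example, the `billing` review is skipped because that agent isn't selected, and the last `support` review doesn't run because spend has already reached the limit.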