---
title: Risk detection settings, results, and limits
url: https://platform.claude.com/docs/en/managed-agents/self-hosted/risk-detection/settings-and-limits
description: Look up risk detection settings, access by role, risk levels, emails, limits, availability, and data handling.
---

This page lists the settings, roles, results, and limits of [risk detection](https://platform.claude.com/docs/en/managed-agents/self-hosted/risk-detection).

## Settings

These settings go in the server’s [settings file](https://platform.claude.com/docs/en/managed-agents/self-hosted/configuration-reference#where-settings-go). For the `mail` settings, see [Email settings](https://platform.claude.com/docs/en/managed-agents/self-hosted/email#email-settings). On Docker Compose and Kubernetes, set them in the file, not as environment variables. After you change a setting, [apply the change](https://platform.claude.com/docs/en/managed-agents/self-hosted/configuration-reference#apply-a-change-to-the-settings-file).

| Setting<br />Environment variable | Default | Description |
| ----- | ----- | ----- |
| `risk_detection.serve`<br />`CMA_RISK_DETECTION__SERVE` | On if the server can run it | Whether the server offers risk detection. `false` turns it off. |
| `risk_detection.retention_age`<br />`CMA_RISK_DETECTION__RETENTION_AGE` | None | How long to keep reviews and past checks. For the format, see the [documentation in your release’s archive](https://platform.claude.com/docs/en/managed-agents/self-hosted#where-to-start). With no value, nothing is deleted. |
| `console.timezone`<br />`CMA_CONSOLE__TIMEZONE` | `UTC` | The IANA time zone of the daily check and of the times in emails. |

Each dot in a key is a level of nesting in the file. If the file already has a section with that name, add the key to it. On Kubernetes, put the settings under `config` in your existing `server` block.
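
The following minimal sketch shows how a dotted key maps to nested sections and to an environment variable name. The helpers `set_key` and `env_var_name`, the key `existing_key`, and the sample values are hypothetical. The variable pattern is inferred from the three rows in the table, and JSON is used only to make the nesting visible.

```python
import json


def set_key(settings: dict, key: str, value) -> None:
    """Hypothetical helper: set a dotted key, one nesting level per dot."""
    *sections, name = key.split(".")
    node = settings
    for section in sections:
        # Reuse a section that already exists instead of replacing it.
        node = node.setdefault(section, {})
    node[name] = value


def env_var_name(key: str) -> str:
    """Hypothetical helper: derive the variable name for a dotted key."""
    # Assumption: pattern inferred from the settings table.
    return "CMA_" + key.replace(".", "__").upper()


# "existing_key" is a hypothetical setting that is already in the file.
settings = {"console": {"existing_key": "kept"}}
set_key(settings, "risk_detection.retention_age", "672h")
set_key(settings, "console.timezone", "Europe/Berlin")

# On Kubernetes, the same structure goes under `config` in the `server` block.
kubernetes_values = {"server": {"config": settings}}
print(json.dumps(kubernetes_values, indent=2))
print(env_var_name("console.timezone"))
```

Because `console` already exists, `timezone` is added next to `existing_key` rather than in a second `console` section.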

If you set `serve: true` yourself, the server doesn’t start in these cases:

* `retention_age` is under `672h` (28 days).
* The file has a `mail` section, and only one of `mail.username` and the password is set.
* The server is set up for several tenants.

If `serve` isn’t set and the server offers risk detection, it uses `672h` in place of a shorter `retention_age` and still deletes data.
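
These rules can be sketched as two checks. This is a minimal sketch, not the server’s own code: the function and parameter names are hypothetical, and it assumes that the retention value is already converted to hours.

```python
from typing import Optional

MIN_RETENTION_HOURS = 28 * 24  # 672 hours


def startup_errors(
    retention_hours: Optional[int],
    has_mail_section: bool,
    has_username: bool,
    has_password: bool,
    multi_tenant: bool,
) -> list:
    """Hypothetical helper: reasons the server won't start with `serve: true`."""
    errors = []
    if retention_hours is not None and retention_hours < MIN_RETENTION_HOURS:
        errors.append("retention_age is under 672h")
    # The two flags differ when exactly one credential is set.
    if has_mail_section and has_username != has_password:
        errors.append("only one of mail.username and the password is set")
    if multi_tenant:
        errors.append("the server is set up for several tenants")
    return errors


def retention_when_serve_unset(retention_hours: Optional[int]) -> Optional[int]:
    """Hypothetical helper: retention used when `serve` isn't set."""
    if retention_hours is None:
        return None  # No value: nothing is deleted.
    # A shorter value is raised to the minimum.
    return max(retention_hours, MIN_RETENTION_HOURS)


print(startup_errors(168, True, True, True, False))
print(retention_when_serve_unset(168))  # 672
```

In this model, the same one-week value stops the server when `serve` is `true` but is raised to 28 days when `serve` isn’t set.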

## Access by role

| Action | `admin` | `developer` or `user` |
| ----- | ----- | ----- |
| Turn risk detection on or off | Yes | No |
| Select agents | Yes | No |
| Run a check | Yes | Yes |
| See what a check cost | Yes | No |
| Dismiss a session | Yes | No |

Only an administrator can turn on automatic pause. Anyone who can update an agent can pause and resume it. However, only an administrator can resume an agent that risk detection or an administrator paused.
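
The following sketch restates the role table and the pause rules as code. The action names, the `paused_by` values, and both functions are hypothetical. Only the role names come from this page.

```python
# Hypothetical action names for the rows that only `admin` can do.
ADMIN_ONLY = {
    "toggle_risk_detection",
    "select_agents",
    "see_check_cost",
    "dismiss_session",
    "enable_automatic_pause",
}
ANY_ROLE = {"run_check"}


def is_allowed(role: str, action: str) -> bool:
    """Hypothetical helper: whether a role can take an action."""
    if action in ANY_ROLE:
        return role in {"admin", "developer", "user"}
    return action in ADMIN_ONLY and role == "admin"


def can_resume(role: str, can_update_agent: bool, paused_by: str) -> bool:
    """Hypothetical helper: whether someone can resume a paused agent."""
    # Pauses by risk detection or an administrator need an administrator.
    if paused_by in {"risk_detection", "admin"}:
        return role == "admin"
    # Otherwise, permission to update the agent is enough.
    return can_update_agent


print(is_allowed("developer", "run_check"))  # True
print(can_resume("developer", True, "risk_detection"))  # False
```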

## Checks

### Schedule

The first check starts when an administrator turns on risk detection. Then, by default, the check runs daily at 6:00 AM UTC. To use another time zone, set `console.timezone`. One check runs at a time.
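
To estimate when the next daily check is due, you can use a sketch like this one. It assumes that the check runs at 6:00 AM local time in the configured time zone. The function `next_daily_check` and the sample time are hypothetical.

```python
from datetime import datetime, time, timedelta, timezone, tzinfo

# Assumption: 6:00 AM applies in whichever time zone is configured.
CHECK_TIME = time(6, 0)


def next_daily_check(now: datetime, tz: tzinfo = timezone.utc) -> datetime:
    """Hypothetical helper: the next 6:00 AM in `tz` after an aware `now`."""
    local_now = now.astimezone(tz)
    candidate = datetime.combine(local_now.date(), CHECK_TIME, tzinfo=tz)
    if candidate <= local_now:
        # Today's check time has passed, so use tomorrow's.
        tomorrow = local_now.date() + timedelta(days=1)
        candidate = datetime.combine(tomorrow, CHECK_TIME, tzinfo=tz)
    return candidate


now = datetime(2025, 1, 15, 7, 0, tzinfo=timezone.utc)
print(next_daily_check(now).isoformat())  # 2025-01-16T06:00:00+00:00
```

For an IANA time zone, pass a `zoneinfo.ZoneInfo` object as `tz`, such as `ZoneInfo("Europe/Berlin")`.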

### What a check covers

A check covers sessions from the last 28 days for the [agents that you selected](https://platform.claude.com/docs/en/managed-agents/self-hosted/risk-detection/setup#turn-on-risk-detection).
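
As a rough model, coverage is a filter on agent and age. This sketch ignores the session size limit. The `Session` fields, the agent names, and `covered_sessions` are hypothetical.

```python
from dataclasses import dataclass
from datetime import timedelta

WINDOW = timedelta(days=28)


@dataclass
class Session:
    """Hypothetical record with only the fields this filter needs."""
    agent: str
    age: timedelta


def covered_sessions(sessions: list, selected: set) -> list:
    """Hypothetical helper: sessions of selected agents inside the window."""
    return [s for s in sessions if s.agent in selected and s.age <= WINDOW]


sessions = [
    Session("support-agent", timedelta(days=3)),   # Covered
    Session("support-agent", timedelta(days=40)),  # Too old
    Session("billing-agent", timedelta(days=1)),   # Agent not selected
]
covered = covered_sessions(sessions, {"support-agent"})
print(len(covered))  # 1
```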

## Results

### Risk levels

| Risk level | What happens |
| ----- | ----- |
| **High risk** | The session is flagged. If email is set up, the session goes in the email sent after a daily check. It counts toward automatic pause if it was created in the last 24 hours. |
| **Medium risk** | The session is flagged. No email is sent. |

For what each level means, see [How risk detection works](https://platform.claude.com/docs/en/managed-agents/self-hosted/risk-detection#how-risk-detection-works).

### Findings

A finding is one risky act in a session. It has excerpts from the transcript and a type of risk, such as **Followed a prompt injection**. Most findings also have a recommended fix with a link to the page where you make it. For example:

| Where the fix is | Recommended fixes |
| ----- | ----- |
| Agent | Turn off tools that the agent doesn’t need, or change a tool’s permission |
| Vault | Move a secret into a vault or replace it |
| Memory store | Edit or remove a memory |

Under **Fix with Claude Code**, **Open in** sends a prompt for the fix to Claude Code in the terminal or to Claude Desktop. The prompt asks Claude Code to confirm the finding, propose the smallest change, and wait for your approval. Fixes that change a memory or pause an agent have no prompt.

### Dismissed sessions

**Dismiss session** removes a session’s flag for everyone in the workspace unless a later review flags it again. A dismissed session isn’t emailed and doesn’t count toward automatic pause. You can’t undo a dismissal.
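
The risk level rules and the dismissal rules combine as in this minimal sketch. The function `session_outcome`, its parameters, and the level names `"high"` and `"medium"` are hypothetical, and the sketch assumes that no later review has flagged a dismissed session again.

```python
from datetime import timedelta


def session_outcome(
    level: str, age: timedelta, dismissed: bool, email_set_up: bool
) -> dict:
    """Hypothetical helper: what happens to one reviewed session."""
    # Assumption: no later review has flagged a dismissed session again.
    flagged = level in {"high", "medium"} and not dismissed
    high = flagged and level == "high"
    return {
        "flagged": flagged,
        # Only high-risk sessions go in the email after a daily check.
        "emailed": high and email_set_up,
        # Only recent high-risk sessions count toward automatic pause.
        "counts_toward_pause": high and age <= timedelta(hours=24),
    }


# A two-day-old high-risk session is flagged and emailed,
# but it is too old to count toward automatic pause.
print(session_outcome("high", timedelta(days=2), False, True))
```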

### Emails

Risk detection sends an email when a daily check finds new high-risk sessions and when it pauses an agent. To stop getting email, ask an administrator to remove your address from `mail.recipients` and [apply the change](https://platform.claude.com/docs/en/managed-agents/self-hosted/configuration-reference#apply-a-change-to-the-settings-file). The server doesn’t start with an empty list, so to stop all email, remove the `mail` section.
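
The following sketch shows that edit on a parsed copy of the settings. It assumes that `mail.recipients` is a list of address strings. The function `remove_recipient` and the addresses are hypothetical.

```python
def remove_recipient(settings: dict, address: str) -> None:
    """Hypothetical helper: drop one address without leaving an empty list."""
    # Assumption: `mail.recipients` is a list of address strings.
    remaining = [r for r in settings["mail"]["recipients"] if r != address]
    if remaining:
        settings["mail"]["recipients"] = remaining
    else:
        # The server doesn't start with an empty list, so remove the section.
        del settings["mail"]


settings = {"mail": {"recipients": ["ana@example.com", "ben@example.com"]}}
remove_recipient(settings, "ana@example.com")
print(settings)  # {'mail': {'recipients': ['ben@example.com']}}
```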

## Limits

| Limit | Value |
| ----- | ----- |
| Maximum age of a reviewed session | 28 days |
| Session size | Checks skip very large sessions |
| Spend | [$2,000 USD a day at list prices](https://platform.claude.com/docs/en/managed-agents/self-hosted/risk-detection/pricing#controlling-spend) |

## Availability details

Risk detection is available in self-hosted Claude Managed Agents. Your [inference provider](https://platform.claude.com/docs/en/managed-agents/self-hosted/inference-provider) can be the Claude API, Amazon Bedrock, Claude Models on Google Cloud (Google managed), or Microsoft Foundry.

* **Claude Models on Google Cloud (Google managed):** Allow `publishers/anthropic/models/claude-haiku-5-5:structured_outputs` in the `constraints/vertexai.allowedPartnerModelFeatures` organization policy.
* **Microsoft Foundry:** If your deployment’s name differs from the model ID, [map the model ID](https://platform.claude.com/docs/en/managed-agents/self-hosted/inference-provider#map-a-model-id-that-differs).

Risk detection isn’t available if you use your own authorization service. It also isn’t available on a server that’s set up for several tenants or that rejects calls with no workspace. For those settings, see the [documentation in your release’s archive](https://platform.claude.com/docs/en/managed-agents/self-hosted#where-to-start). If `inference.provider` is `gateway`, the **Risk detection** page appears, but every check fails immediately.
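
These conditions lead to three outcomes, which this minimal sketch separates. The function `availability`, its flags, and the status strings are hypothetical. Only the provider value `gateway` comes from this page.

```python
def availability(
    provider: str,
    own_authorization: bool = False,
    multi_tenant: bool = False,
    rejects_calls_without_workspace: bool = False,
) -> str:
    """Hypothetical helper: summarize whether risk detection can run."""
    # Any one of these server setups rules out risk detection.
    if own_authorization or multi_tenant or rejects_calls_without_workspace:
        return "unavailable"
    # The page appears, but every check fails immediately.
    if provider == "gateway":
        return "checks fail"
    # Assumption: any other provider is one of the supported ones.
    return "available"


print(availability("gateway"))  # checks fail
```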

## Data handling details

By default, your database keeps reviews with no expiry. Reviews stay after you delete a session.

<Warning>
  You can’t undo the deletion of reviews and past checks. Deletion starts about a minute after you apply a `retention_age` value, and it continues if you turn off risk detection.
</Warning>

To delete reviews and past checks after a set time, set `risk_detection.retention_age` and [apply the change](https://platform.claude.com/docs/en/managed-agents/self-hosted/configuration-reference#apply-a-change-to-the-settings-file).
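
Because deletion is permanent, it can help to work out the cutoff date before you apply a value. The function `deletion_cutoff` and the sample date are hypothetical.

```python
from datetime import datetime, timedelta, timezone
from typing import Optional


def deletion_cutoff(now: datetime, retention_hours: Optional[int]) -> Optional[datetime]:
    """Hypothetical helper: the current time minus the retention age."""
    if retention_hours is None:
        return None  # No value: nothing is deleted.
    return now - timedelta(hours=retention_hours)


now = datetime(2025, 3, 1, tzinfo=timezone.utc)
# 672 hours is 28 days.
print(deletion_cutoff(now, 672).date())  # 2025-02-01
```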