---
title: Risk detection troubleshooting
url: https://platform.claude.com/docs/en/managed-agents/self-hosted/risk-detection/troubleshooting
description: Fix risk detection checks that don't run or finish, and emails that don't arrive.
---

This page lists what the console on your server, the emails, and the server log show when [risk detection](https://platform.claude.com/docs/en/managed-agents/self-hosted/risk-detection) doesn’t work, and how to fix each problem.

## Before you change anything

Search the server log before you restart the server. On Docker Compose, run `docker compose logs migrate cma-server`. On Kubernetes, run `kubectl -n cma-server logs -l anthropic.com/role=server --tail=-1 --prefix`.
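
To search the same log several times, you can save a copy first. This minimal sketch wraps the two commands above. The `save_server_log` function and the output file name are hypothetical.

```shell
# save_server_log is a hypothetical helper, not part of the server.
# Usage: save_server_log compose|kubernetes OUTPUT_FILE
save_server_log() {
  case "$1" in
    compose)
      # 2>&1 keeps error output in the same file.
      docker compose logs migrate cma-server > "$2" 2>&1
      ;;
    kubernetes)
      kubectl -n cma-server logs -l anthropic.com/role=server \
        --tail=-1 --prefix > "$2" 2>&1
      ;;
    *)
      echo "usage: save_server_log compose|kubernetes OUTPUT_FILE" >&2
      return 2
      ;;
  esac
}
```

For example, run `save_server_log compose server.log`, and then search `server.log` with `grep -F`.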

Run `docker compose up` only in a terminal that has no proxy variables set and no variables that start with `ANTHROPIC_`, `CMA_`, or `SSL_CERT_`. Use the same `COMPOSE_FILE` value or `-f` options that started the stack.
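
One way to follow this rule is to check the environment before you start the stack. In this sketch, `compose_up_clean` is a hypothetical helper, and it assumes that proxy variable names end in `_proxy` or `_PROXY`.

```shell
# compose_up_clean is a hypothetical helper, not part of the server.
# Usage: compose_up_clean [-f FILE ...]
compose_up_clean() {
  # Keep only the names, so that no values (such as passwords) are printed.
  # Assumption: proxy variable names end in _proxy, in either case.
  found=$(env | cut -d= -f1 |
    grep -i -E '^(ANTHROPIC_|CMA_|SSL_CERT_)|_proxy$' || true)

  if [ -n "$found" ]; then
    printf 'Unset these variables first:\n%s\n' "$found" >&2
    return 1
  fi

  # Any -f options go before the up subcommand.
  docker compose "$@" up -d
}
```

The function stops instead of unsetting the variables, so the rest of your terminal session doesn’t change.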

## Checks

### Risk detection isn’t in the console

Check these causes:

* **Authorization service:** Risk detection is off if you use your own authorization service.
* **Tenants:** Risk detection is off on a server that’s set up for several tenants or to reject calls with no workspace. The startup log has `risk_detection.serve stays off`.
* **Release:** [Upgrade your server](https://platform.claude.com/docs/en/managed-agents/self-hosted/upgrade) to a release that includes risk detection.
* **Setting:** If `risk_detection.serve` is `false`, remove it from the settings file, and [apply the change](https://platform.claude.com/docs/en/managed-agents/self-hosted/configuration-reference#apply-a-change-to-the-settings-file). On Docker Compose, if `.env` sets `CMA_RISK_DETECTION__SERVE`, delete that line, and follow the [Docker Compose restart step](https://platform.claude.com/docs/en/managed-agents/self-hosted/email#set-up-email).
* **Database tables:** If the startup log has `the database has not applied`, run the migration again. On Kubernetes, [apply the change](https://platform.claude.com/docs/en/managed-agents/self-hosted/configuration-reference#apply-a-change-to-the-settings-file), which runs the migration. On Docker Compose, run `docker compose up -d` and then `docker compose restart cma-server`. On other deployments, run `cma-server migrate`, and restart the servers.
* **Database privileges:** If the startup log has `lacks privileges` or `could not be checked`, the servers’ database role needs privileges on the new tables. On Kubernetes, set `migrate.grantTo` in your values file to the role’s name, and [apply the change](https://platform.claude.com/docs/en/managed-agents/self-hosted/configuration-reference#apply-a-change-to-the-settings-file). If you run `cma-server migrate` yourself, set `CMA_STORE__MIGRATE_GRANT_TO` to the servers’ role, and run the command as the role that owns the tables. Then, restart the servers.
* **Proxy:** Configure every proxy to forward requests for `/cma-server/console/features`, including the caller’s `Authorization` header.
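
You can script some of these checks. This sketch matches a saved copy of the startup log against the messages in the list. The function name is hypothetical.

```shell
# diagnose_startup is a hypothetical helper.
# It prints the cause from the list for each message found in LOG_FILE.
# Usage: diagnose_startup LOG_FILE
diagnose_startup() {
  if grep -q -F 'risk_detection.serve stays off' "$1"; then
    echo 'Tenants'
  fi
  if grep -q -F 'the database has not applied' "$1"; then
    echo 'Database tables'
  fi
  if grep -q -F -e 'lacks privileges' -e 'could not be checked' "$1"; then
    echo 'Database privileges'
  fi
}
```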

### The page says “Last check couldn’t start”

The server’s setup stopped the check, for example because `inference.provider` is `gateway`. Look in the server log for the reason, and see the [availability details](https://platform.claude.com/docs/en/managed-agents/self-hosted/risk-detection/settings-and-limits#availability-details). If an earlier check completed, the page shows **Failed** instead.

### The page says “Failed” or “Last check didn’t finish”

Click **Run check**, or wait for the next check. If it fails again, search the server log for `call failed`. In those lines, `status` is the response from your inference provider. Check that the server’s inference credential can call `claude-haiku-5-5`, and that you’ve met the [provider’s requirements](https://platform.claude.com/docs/en/managed-agents/self-hosted/risk-detection/settings-and-limits#availability-details).

A check also fails if the server shuts down while it runs. If the **Failed** label’s tooltip says that the server’s setup stopped the check, look in the server log for the reason.

### The page says “Risk detection limit reached”

Wait until 12:00 AM UTC, when the [daily spend limit](https://platform.claude.com/docs/en/managed-agents/self-hosted/risk-detection/pricing#controlling-spend) resets. Then, click **Run check**, or wait for the daily check. The page can also show **Couldn’t check any sessions**. To stay under the limit, an administrator can select fewer agents.
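
To find how long the wait is from any time zone, you can use Unix time, where each day has 86,400 seconds and starts at 12:00 AM UTC. The `time_until_reset` function in this sketch is hypothetical.

```shell
# time_until_reset is a hypothetical helper.
# Usage: time_until_reset [UNIX_SECONDS]   (default: the current time)
time_until_reset() {
  now=${1:-$(date +%s)}
  # Seconds left in the current UTC day.
  left=$((86400 - now % 86400))
  printf '%dh %02dm\n' $((left / 3600)) $((left % 3600 / 60))
}
```

For example, at 11:00 PM UTC, the function prints `1h 00m`.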

### A check never finishes

Wait for the check to clear. If the server crashes during a check, that check blocks new checks until it clears, 20 hours after it started. Turning risk detection off and on doesn’t clear it. While the check blocks new ones, the server log can show `waits for an open run`.
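
This sketch adds 20 hours to the check’s start time to estimate when it clears. The `clears_at` function is hypothetical, and it assumes a 24-hour `HH:MM` time in a zone with no clock change during the wait, such as UTC.

```shell
# clears_at is a hypothetical helper.
# Assumption: the start time is 24-hour HH:MM with no clock change (use UTC).
# Usage: clears_at HH:MM
clears_at() {
  echo "$1" | awk -F: '{
    # Minutes since midnight, plus 20 hours.
    m = $1 * 60 + $2 + 20 * 60
    printf "%02d:%02d%s\n", int(m / 60) % 24, m % 60, (m >= 1440 ? " next day" : "")
  }'
}
```

For example, `clears_at 06:00` prints `02:00 next day`.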

### Some sessions weren’t reviewed

Search the server log for `call failed`, `no usable reply`, `session not reviewed`, and `session left out`. These lines name the sessions. The page shows only a count, such as **Last checked 6 of 9 sessions**. If the gap grows, the server might have lost access to the model. Sessions are also left out if they’re too large or the check reached a limit.
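
A count for each message can show which cause is the most common. This sketch reads a saved copy of the server log, and `count_unreviewed` is a hypothetical name.

```shell
# count_unreviewed is a hypothetical helper.
# It counts log lines, not sessions.
# Usage: count_unreviewed LOG_FILE
count_unreviewed() {
  for msg in 'call failed' 'no usable reply' \
    'session not reviewed' 'session left out'; do
    printf '%s: %s\n' "$msg" "$(grep -c -F "$msg" "$1")"
  done
}
```

To see which sessions a message names, run `grep -F` with that message on the same file.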

## Email

### No email arrives for a flagged session

Risk detection sends email about flagged sessions only when a daily check finds new high-risk ones. These rules also apply:

* A check that fails or reaches the spend limit sends no email.
* Risk detection never sends email about sessions that a daily check found while the server had no `mail` settings.
* Risk detection sends email about a session that you dismissed only if a later review flags it again.
* If a restart causes a daily check to fail, the email waits for the next daily check.

If an email was due, [send a test email](https://platform.claude.com/docs/en/managed-agents/self-hosted/email#check-the-result), and search the server log for `risk detection email` and `refused some addresses`.
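
This sketch restates the main rules as one condition and searches a saved copy of the log for both messages. It’s a reading of this page, not the server’s own logic. The function names and argument values are hypothetical.

```shell
# email_due is a hypothetical helper. It succeeds if an email was due.
# All argument values are hypothetical labels for this sketch.
# Usage: email_due daily|manual completed|failed|limit NEW_HIGH_RISK yes|no
email_due() {
  # Daily check, completed, found new high-risk sessions, mail was set up.
  [ "$1" = daily ] &&
    [ "$2" = completed ] &&
    [ "$3" -gt 0 ] &&
    [ "$4" = yes ]
}

# email_log_lines is a hypothetical helper that prints the matching lines.
# Usage: email_log_lines LOG_FILE
email_log_lines() {
  grep -F -e 'risk detection email' -e 'refused some addresses' "$1"
}
```

For example, `email_due daily completed 2 yes` succeeds, and `email_due manual completed 2 yes` fails. Count a dismissed session as new only if a later review flagged it again.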

### Emails have no link to the console

Set `console.url`, and [apply the change](https://platform.claude.com/docs/en/managed-agents/self-hosted/configuration-reference#apply-a-change-to-the-settings-file). See [Email settings](https://platform.claude.com/docs/en/managed-agents/self-hosted/email#email-settings).
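
The value must be an `https` address with only the scheme, host, and port. This sketch checks a value before you apply it. The function name is hypothetical.

```shell
# check_console_url is a hypothetical helper, not the server's validation.
# Usage: check_console_url URL
check_console_url() {
  case "$1" in
    https://?*) ;;
    *) echo 'Use an https address.'; return 1 ;;
  esac

  # Flag anything after the scheme, host, and port.
  case "${1#https://}" in
    */* | *\?* | *\#*)
      echo 'Give only the scheme, host, and port.'
      return 1
      ;;
  esac

  echo 'ok'
}
```

For example, with a placeholder host, `check_console_url https://console.example.com:8443` prints `ok`.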

## Paused agents

### An agent is paused again after you resume it

The agent still meets the rule in [Pause agents automatically](https://platform.claude.com/docs/en/managed-agents/self-hosted/risk-detection#pause-agents-automatically), so the next check can pause it again.

### You can’t resume an agent

Ask an administrator. Only an administrator can resume an agent that risk detection or an administrator paused. If the agent’s page has no **Resume**, risk detection might be off on the server. See [Risk detection isn’t in the console](https://platform.claude.com/docs/en/managed-agents/self-hosted/risk-detection/troubleshooting#risk-detection-isnt-in-the-console).

## Settings errors

The server log shows messages that contain the text in this table. The `check-mail` command also shows the mail messages. After a fix, restart the server as in [Set up email](https://platform.claude.com/docs/en/managed-agents/self-hosted/email#set-up-email).

| Message | Fix |
| ----- | ----- |
| `mail.port: 465 is a port for TLS from the first byte` | Use port `587`. |
| `mail.username is set and the mail password is not` | Set `CMA_MAIL__PASSWORD`, or remove `mail.username`. |
| `the CMA_MAIL__PASSWORD environment variable is set and mail.username is not` | Set `mail.username`, or remove the variable. |
| `must be one plain email address` | Write `local@domain` with no display name. |
| `the server does not offer the upgrade` | Use a mail server or port that offers STARTTLS. |
| `the certificate is signed by an authority this host does not trust` | Use a certificate from an authority that your server trusts. To trust your own, see [Trust your own certificate authority](https://platform.claude.com/docs/en/managed-agents/self-hosted/email#trust-your-own-certificate-authority). |
| `the certificate is not valid for the configured host` | Set `mail.host` to a name on the certificate. |
| `the server offers no sign-in form this sender can use` | Turn on `PLAIN` or `LOGIN` sign-in on the mail server. |
| `the server answered 535` | Fix `mail.username` or the password. |
| `i/o timeout`, `connection refused`, or `lookup` | Check `mail.host` and `mail.port`, and that your server can reach them directly. |
| `a key is written twice` | Merge the two sections with the same name in the settings file. |
| `console.url is not an https URL` | Use an `https` address. |
| `console.url carries a path` | Give only the scheme, host, and port. |
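
To narrow down the connection, STARTTLS, and certificate errors in the table, you can test the mail server with OpenSSL. This sketch assumes OpenSSL 1.1.0 or later, and `check_starttls` is a hypothetical name. The result can differ from the server’s if you run it on a host with another network path or other trusted authorities.

```shell
# check_starttls is a hypothetical helper. Assumption: OpenSSL 1.1.0 or later.
# Usage: check_starttls MAIL_HOST MAIL_PORT [CA_FILE]
check_starttls() {
  # Connect, upgrade with STARTTLS, and fail if the certificate chain or the
  # host name doesn't verify. CA_FILE, if given, lists the authorities to trust.
  openssl s_client -starttls smtp -connect "$1:$2" -servername "$1" \
    -verify_hostname "$1" -verify_return_error -brief \
    ${3:+-CAfile "$3"} < /dev/null
}
```

Pass your `mail.host` and `mail.port` values. The function doesn’t sign in, so it doesn’t test `mail.username` or the password.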