---
title: Turn on risk detection for your agents
url: https://platform.claude.com/docs/en/managed-agents/self-hosted/risk-detection/setup
description: Choose the agents that risk detection reviews, run your first check, see the results, and turn on automatic pause.
---

<Note>
  To request access to self-hosted Claude Managed Agents, contact your Anthropic account team. If you belong to a Claude Console organization that already has access, [sign in to the Claude Console](https://platform.claude.com) and switch to that organization. Then reload this page.
</Note>

Turn on [risk detection](https://platform.claude.com/docs/en/managed-agents/self-hosted/risk-detection) in the console on your server, and choose the agents that it reviews. To get email alerts, [set up email](https://platform.claude.com/docs/en/managed-agents/self-hosted/email) on the server first.

## Before you begin

* **A self-hosted Claude Managed Agents release that includes risk detection:** To move to one, [upgrade your server](https://platform.claude.com/docs/en/managed-agents/self-hosted/upgrade).
* **The `admin` role:** Sign in to the console as a user who has this role. To set up sign-in, see [Use the console on your server](https://platform.claude.com/docs/en/managed-agents/self-hosted/console).
* **Claude Haiku 5.5 at your inference provider:** The server’s inference credential must be able to call `claude-haiku-5-5`. For each provider’s requirements, see the [risk detection availability details](https://platform.claude.com/docs/en/managed-agents/self-hosted/risk-detection/settings-and-limits#availability-details).

## Turn on risk detection

<Steps>
  <Step title="Open Risk detection">
    In the console, select **Risk detection** and click **Turn on risk detection**.
  </Step>

  <Step title="Choose agents">
    Uncheck any agents that you don’t want risk detection to review.
  </Step>

  <Step title="Start the first check">
    Click **Turn on for all agents**.
  </Step>
</Steps>

<Warning>
  The first check starts immediately. It sends the content of recent sessions to your inference provider, and the calls are billed to you.
</Warning>

For the cost of checks, see [Risk detection pricing](https://platform.claude.com/docs/en/managed-agents/self-hosted/risk-detection/pricing).

To change which agents are reviewed later, go to the **Risk detection** page, click **More actions** (⋯), and then click **Select agents**.

## Check the result

The **Risk detection** page shows **Check running** until the check ends, which can take several minutes. The page then lists one row for each combination of risk and agent, with high-risk rows first. Select a risk and then a session to see the finding, the evidence, and a recommended fix, as described in [Investigate a flagged agent](https://platform.claude.com/docs/en/managed-agents/self-hosted/risk-detection/investigate-a-flagged-agent).
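
As a rough mental model of that layout, this sketch groups per-session findings into one row for each risk and agent, and sorts high-risk rows first. It isn’t the server’s code: `Finding` and `build_rows` are the sketch’s own names.

```python
from dataclasses import dataclass

# Risk levels: high risk and medium risk.
SEVERITY_RANK = {"high": 0, "medium": 1}


@dataclass(frozen=True)
class Finding:
    """Hypothetical record for one flagged session."""

    risk: str
    agent: str
    session: str
    severity: str


def build_rows(findings: list[Finding]) -> list[tuple[tuple[str, str], list[Finding]]]:
    """Return one row per (risk, agent) pair, high-risk rows first."""
    groups: dict[tuple[str, str], list[Finding]] = {}
    for finding in findings:
        # Sessions with the same risk and agent share one row.
        groups.setdefault((finding.risk, finding.agent), []).append(finding)
    # High risk first.
    return sorted(
        groups.items(),
        key=lambda row: min(SEVERITY_RANK[f.severity] for f in row[1]),
    )
```

In this model, one agent can appear in several rows, once for each risk found, and each row leads to the sessions behind it.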

If the page shows an error, see [Risk detection troubleshooting](https://platform.claude.com/docs/en/managed-agents/self-hosted/risk-detection/troubleshooting).

## Turn on automatic pause

To learn which agents get paused, see [Pause agents automatically](https://platform.claude.com/docs/en/managed-agents/self-hosted/risk-detection#pause-agents-automatically).

<Warning>
  A pause stops all of the agent’s running sessions, blocks new sessions, and ends the sandboxes of all its sessions. Resuming doesn’t bring the sandboxes back.
</Warning>

On the **Risk detection** page, click **More actions**, turn on **Auto-pause**, and confirm. To resume a paused agent, an administrator clicks **Resume** on the agent’s page. The next check can pause the agent again.
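
The effects of a pause and a resume can be sketched as a small state model. It’s an illustration, not the server’s implementation: the `Agent` and `Session` classes and their methods are hypothetical.

```python
from dataclasses import dataclass, field


@dataclass
class Session:
    """Hypothetical session state."""

    running: bool = True
    has_sandbox: bool = True


@dataclass
class Agent:
    """Hypothetical agent state."""

    sessions: list[Session] = field(default_factory=list)
    paused: bool = False

    def start_session(self) -> Session:
        # A paused agent can't start new sessions.
        if self.paused:
            raise RuntimeError("agent is paused")
        session = Session()
        self.sessions.append(session)
        return session

    def pause(self) -> None:
        self.paused = True
        for session in self.sessions:
            session.running = False  # Running sessions stop.
            session.has_sandbox = False  # Every session loses its sandbox.

    def resume(self) -> None:
        # Lifts the block on new sessions. Ended sandboxes stay ended.
        self.paused = False
```

In this model, `resume()` isn’t the inverse of `pause()`: the agent can start new sessions again, but the sandboxes of its earlier sessions are gone.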

## Turn off risk detection

To stop the checks, go to the **Risk detection** page, click **More actions**, and then click **Turn off risk detection**.

To turn off the feature on the server too, first resume any paused agents that you want to run again, because the console can’t resume them after the feature is off. Then, set `serve: false` under `risk_detection` in the [settings file](https://platform.claude.com/docs/en/managed-agents/self-hosted/configuration-reference#where-settings-go), and [apply the change](https://platform.claude.com/docs/en/managed-agents/self-hosted/configuration-reference#apply-a-change-to-the-settings-file).

On Docker Compose, a `CMA_RISK_DETECTION__SERVE` line in `.env` overrides the settings file. Delete that line, and follow the [Docker Compose restart step](https://platform.claude.com/docs/en/managed-agents/self-hosted/email#set-up-email).
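
If you script the Docker Compose cleanup, this minimal sketch deletes the override line and leaves the rest of `.env` in place. It assumes plain `KEY=value` lines in a UTF-8 file, and the `remove_serve_override` helper is hypothetical.

```python
from pathlib import Path

OVERRIDE_KEY = "CMA_RISK_DETECTION__SERVE"


def remove_serve_override(env_path: Path) -> bool:
    """Hypothetical helper: delete the override line and report whether it existed."""
    lines = env_path.read_text(encoding="utf-8").splitlines(keepends=True)
    # Assumption: each setting is a plain KEY=value line.
    # Compare the whole key so that similarly named variables are kept.
    kept = [line for line in lines if line.split("=", 1)[0].strip() != OVERRIDE_KEY]
    if len(kept) == len(lines):
        return False  # No override found, so the file is left untouched.
    env_path.write_text("".join(kept), encoding="utf-8")
    return True
```

For example, call `remove_serve_override(Path(".env"))` from the directory that holds your `.env` file. The helper only edits the file, so you still need the restart step for the change to take effect.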
