---
title: Dynamic workflows for self-hosted Claude Managed Agents
url: https://platform.claude.com/docs/en/managed-agents/self-hosted/dynamic-workflows
description: See where workflow scripts run on your server, limit what a run spends, end a run, or turn dynamic workflows off.
---

<Note>
  To request access to self-hosted Claude Managed Agents, contact your Anthropic account team. If you belong to a Claude Console organization that already has access, [sign in to the Claude Console](https://platform.claude.com) and switch to that organization. Then reload this page.
</Note>

With [dynamic workflows](https://platform.claude.com/docs/en/managed-agents/multiagent-orchestration#dynamic-workflows), an agent takes on a large task by writing a script that starts many agents and combines their results. Your self-hosted Claude Managed Agents server runs the script in the background as a workflow run. Dynamic workflows are in beta.

## When to adjust dynamic workflows

Adjust dynamic workflows when you:

* Need to limit what one task can spend on model requests
* Have background work that you need to stop
* Don’t allow agent-written code to run outside a sandbox

Dynamic workflows are on by default. Keep them on if your organization accepts agent-written code that runs outside a sandbox.

An agent whose multiagent type is `multiagent_20261001` can use workflows unless its definition turns them off. Such an agent can start a run on its own, without being asked.

<Warning>
  After the first workflow run, even a failed one, releases that predate dynamic workflows can’t start on your database. To [roll back](https://platform.claude.com/docs/en/managed-agents/self-hosted/roll-back#choose-how-to-roll-back) to one, you must restore a backup from before that run and lose later changes. To prevent a first run, [turn off dynamic workflows](https://platform.claude.com/docs/en/managed-agents/self-hosted/dynamic-workflows#turn-off).
</Warning>

## How workflows run on your server

For example, to review hundreds of documents, an agent might write a script that starts one agent for each document. The script and the agents it starts have different access:

* **The script runs inside your server’s process:** It’s the only agent-written code that does. An interpreter keeps it from reaching files, the network, other programs, environment variables, credentials, and other sessions. There is no sandbox around the interpreter.
* **The agents run as threads of the same session:** An agent that the script defines has the tools, credentials, and permission policies of the session’s agent.

## Limit what a run spends

By default, one run can start up to 1,000 agents and last about a day. To limit the cost, have your clients set a [session budget](https://platform.claude.com/docs/en/managed-agents/budgets) on each session whose agent has workflows.

When a session reaches its budget, each running agent still finishes its current model request. Because many agents can be mid-request at that moment, a run can spend several times the amount of a small budget.
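
The following sketch gives a rough estimate of that overrun. It assumes that every running agent has one request in progress when the budget is reached and that each request costs about the same. The function name and all numbers are hypothetical, not defaults or prices.

```bash
# Hypothetical helper: rough worst-case spend, in cents.
# Assumption: each live agent finishes one more request of similar cost.
estimate_worst_case_cents() {
  local budget=$1 live_agents=$2 request_cost=$3
  echo $(( budget + live_agents * request_cost ))
}

# Illustrative values: a 500-cent budget, 64 live agents, 25 cents per request.
estimate_worst_case_cents 500 64 25   # prints 2100
```

Under these assumptions, the overrun grows with the number of agents that work at once, not with the size of the budget.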

To limit spending further, lower these [dynamic workflow settings](https://platform.claude.com/docs/en/managed-agents/self-hosted/configuration-reference#dynamic-workflows-on-your-server) in the [settings file](https://platform.claude.com/docs/en/managed-agents/self-hosted/configuration-reference#where-settings-go) and [apply the change](https://platform.claude.com/docs/en/managed-agents/self-hosted/configuration-reference#apply-a-change-to-the-settings-file):

* **For a smaller overrun:** Let fewer agents work at once. Lower `workflows.max_live_threads_per_run`, which applies to each new run, and `workflows.max_live_threads`, which applies across all of a session’s runs.
* **For smaller runs:** Lower `workflows.max_agents_per_run`, the number of agents that each new run can start.
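
As a minimal sketch, the three settings might look like this in the settings file. It assumes that they nest under `workflows` the same way that `workflows.enabled` does. The values are illustrative, not recommendations, so compare them with the defaults in the configuration reference.

```yaml
workflows:
  # Illustrative values only. Choose limits that fit your budgets.
  max_live_threads_per_run: 8   # agents working at once in each new run
  max_live_threads: 16          # agents working at once across a session's runs
  max_agents_per_run: 100       # agents that each new run can start
```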

## End a run

A run that you end can’t be resumed. First, list the open runs to find the session ID and the run ID:

<Tabs>
  <Tab title="Kubernetes">
    ```bash
    kubectl -n cma-server exec deployment/cma-server -- /usr/local/bin/cma-server sched -config /etc/cma-server/config.yaml runs
    ```

    If your server values file sets `earlierNames: true`, use the [earlier object names](https://platform.claude.com/docs/en/managed-agents/self-hosted/upgrade/special-cases#object-names) in this command.
  </Tab>

  <Tab title="Docker Compose">
    Run this command from the directory that holds `docker-compose.yml`:

    ```bash
    docker compose exec cma-server sh -ec '
      case "$(uname -m)" in x86_64) plat=linux_amd64 ;; aarch64) plat=linux_arm64 ;; esac
      exec "/opt/cma-server/bin/$plat/cma-server" sched -config /etc/cma-server/config.yaml runs'
    ```
  </Tab>
</Tabs>

Then run the same command again, replacing `runs` with one of the following:

* **To end one run:** `end-run <session-id> <run-id>`
* **To end all of a session’s runs:** `end-run <session-id> --all`
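
If you end runs often, you can wrap the command so that you only type the part that changes. This is a minimal sketch that reuses the commands on this page. The function names `cma_sched_k8s` and `cma_sched_compose` are hypothetical, and the Kubernetes version assumes the current object names.

```bash
# Hypothetical wrapper for Kubernetes: passes its arguments to "sched".
cma_sched_k8s() {
  kubectl -n cma-server exec deployment/cma-server -- \
    /usr/local/bin/cma-server sched -config /etc/cma-server/config.yaml "$@"
}

# Hypothetical wrapper for Docker Compose. Run it from the directory that
# holds docker-compose.yml. The trailing "sh" fills $0 of the inner shell,
# so the remaining arguments become its "$@".
cma_sched_compose() {
  docker compose exec cma-server sh -ec '
    case "$(uname -m)" in
      x86_64) plat=linux_amd64 ;;
      aarch64) plat=linux_arm64 ;;
      *) echo "unsupported architecture" >&2; exit 1 ;;
    esac
    exec "/opt/cma-server/bin/$plat/cma-server" sched -config /etc/cma-server/config.yaml "$@"' sh "$@"
}
```

For example, run `cma_sched_k8s runs` to list the open runs, and then run `cma_sched_k8s end-run <session-id> <run-id>` with the IDs from that list.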

The session’s agent can still start another run. To prevent that, save any files that you need and then [archive the session](https://platform.claude.com/docs/en/managed-agents/session-operations#archiving-a-session).

## Turn off dynamic workflows

While dynamic workflows are off on your server, you can’t start a session with an agent whose definition still has workflows turned on. To turn them off and keep those agents working, follow these steps:

1. List your agents and find those whose multiagent type is `multiagent_20261001`. Have their owners turn workflows off in the [agent’s workflow settings](https://platform.claude.com/docs/en/managed-agents/multiagent-orchestration#turn-on-dynamic-workflows).

2. If a [scheduled deployment](https://platform.claude.com/docs/en/managed-agents/self-hosted/scheduled-deployments) or a client uses an earlier version of one of those agents, ask the creator of that deployment or client to switch to the new version.

3. Add this setting to the [settings file](https://platform.claude.com/docs/en/managed-agents/self-hosted/configuration-reference#where-settings-go) (not to `.env`) and [apply the change](https://platform.claude.com/docs/en/managed-agents/self-hosted/configuration-reference#apply-a-change-to-the-settings-file):

   ```yaml
   workflows:
     enabled: false
   ```

4. To check the result, try to create an agent with this multiagent configuration:

   ```json
   { "type": "multiagent_20261001", "workflows": { "type": "enabled" } }
   ```

   If the setting took effect, your server returns a `400` error that includes `this server runs no workflows`.
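
The check in step 4 can be scripted. This is a sketch under a few assumptions: `check_workflows_off` is a hypothetical name, your server creates agents through a JSON `POST` request, and you supply the endpoint URL, a request file that contains the step 4 configuration, and any authentication headers.

```bash
# Hypothetical helper.
# Usage: check_workflows_off <create-agent-url> <request-file> [curl options]
check_workflows_off() {
  local url=$1 request_file=$2 response http_status
  shift 2

  # Assumption: the endpoint accepts a JSON POST. --data implies POST, and
  # -w appends the HTTP status code on its own last line.
  response=$(curl -sS -w '\n%{http_code}' \
    -H 'content-type: application/json' \
    --data "@$request_file" "$@" "$url") || return 2
  http_status=$(printf '%s\n' "$response" | tail -n 1)

  # Require both the status and the message, because a malformed request
  # can also return 400.
  if [ "$http_status" = 400 ] &&
    printf '%s\n' "$response" | grep -qF 'this server runs no workflows'; then
    echo "workflows are off"
  else
    echo "unexpected response (HTTP $http_status)" >&2
    return 1
  fi
}
```

If dynamic workflows are still on, the request can succeed and create an agent, so use a throwaway agent definition for this check.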

Runs that are already open continue until they finish or you [end them](https://platform.claude.com/docs/en/managed-agents/self-hosted/dynamic-workflows#end-a-run).

## Considerations

With the default `scheduler.max_concurrent_turns`, each server runs up to 128 workflow agents at once, in addition to 128 other turns. If your runs often approach 128 workflow agents, give each server 4 vCPUs and 8 GiB of memory, plus 1 GiB if you use the Files API.

On Kubernetes, set `requests.cpu` and `limits.memory` under `server.resources` in the server values file. On Docker Compose, size the host to provide those resources.
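
As a minimal sketch, the Kubernetes sizing might look like this in the server values file. It assumes that `server.resources` takes standard Kubernetes resource quantities.

```yaml
server:
  resources:
    # Assumption: standard Kubernetes resource quantities.
    requests:
      cpu: "4"      # 4 vCPUs
    limits:
      memory: 8Gi   # use 9Gi if you use the Files API
```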

## Next steps

<CardGroup cols={2}>
  <Card title="Workflow runs" icon="play" href="https://platform.claude.com/docs/en/managed-agents/workflow-runs">
    Follow a run’s states and events from your client.
  </Card>
</CardGroup>