---
title: Files API for self-hosted Claude Managed Agents
url: https://platform.claude.com/docs/en/managed-agents/self-hosted/files
description: Give your server a file store so that clients can give files to an agent and download the files that it writes.
---

<Note>
  To request access to self-hosted Claude Managed Agents, contact your Anthropic account team. If you belong to a Claude Console organization that already has access, [sign in to the Claude Console](https://platform.claude.com) and switch to that organization. Then reload this page.
</Note>

The Files API lets your clients upload an image or a document once and then show it to an agent in any message by referring to its ID. On a self-hosted Claude Managed Agents server, the Files API is in preview, and it’s off until you provide a file store. The store is a bucket or, if your servers run on one host, a directory.

## When to use the Files API

Use the Files API when you:

* Have images or documents that you want an agent to read
* Want an agent to work on files in its sandbox and return the results
* Want to reuse a file across messages or sessions without uploading it again

## What works on your server

Clients can upload files, list them, read their metadata, and delete them, but they can’t download an uploaded file. When a message uses a file in an `image` or `document` block, your server includes the file in the session’s model requests.
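
The following is a minimal sketch of message content that refers to an uploaded file. It assumes that your server accepts the same `source` shape as the hosted Files API, with a `type` of `file` and a `file_id`. The `file_block` helper is hypothetical, and the file ID is a sample value.

```python
import json


def file_block(kind: str, file_id: str) -> dict:
    """Hypothetical helper: build a block that points at an uploaded file."""
    if kind not in ("image", "document"):
        raise ValueError(f"unsupported block type: {kind}")
    # Assumption: the source shape matches the hosted Files API
    return {"type": kind, "source": {"type": "file", "file_id": file_id}}


# The message carries only the ID, so the same upload can appear in many messages
content = [
    file_block("document", "file_local_011CfRCGw1uK5pYh3mVb8TqD"),
    {"type": "text", "text": "Summarize this document."},
]
print(json.dumps(content, indent=2))
```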

Your server can also copy files in and out of sandboxes:

* **Files in:** A file that you attach as a session resource appears under `/mnt/session/uploads`, where it’s read-only.
* **Files out:** Clients can [download the files](https://platform.claude.com/docs/en/managed-agents/self-hosted/files#download-outputs) that an agent writes under `/mnt/session/outputs`. Your server tells the agent about that directory.

On Docker Compose, copying starts when you turn on the Files API. On Kubernetes, you also [turn on copying](https://platform.claude.com/docs/en/managed-agents/self-hosted/files#copy-on-kubernetes). Workers that you start yourself need another way to [move data in and out](https://platform.claude.com/docs/en/managed-agents/self-hosted/sandbox-files#move-data).
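
As a sketch of how the two directories work together, code in the sandbox could read attached files and write a result for clients to download. The directories come from this page. The `write_size_report` function and the `sizes.tsv` file name are hypothetical.

```python
from pathlib import Path

UPLOADS = Path("/mnt/session/uploads")  # Read-only attached files
OUTPUTS = Path("/mnt/session/outputs")  # Files that clients can download


def write_size_report(uploads: Path = UPLOADS, outputs: Path = OUTPUTS) -> Path:
    """Hypothetical task: record the size in bytes of every attached file."""
    rows = [
        f"{path.relative_to(uploads).as_posix()}\t{path.stat().st_size}\n"
        for path in sorted(uploads.rglob("*"))
        if path.is_file()
    ]
    # Write under the outputs directory, because the uploads are read-only
    outputs.mkdir(parents=True, exist_ok=True)
    report = outputs / "sizes.tsv"  # Hypothetical file name
    report.write_text("".join(rows), encoding="utf-8")
    return report
```

Calling `write_size_report()` with no arguments inside the sandbox uses the two session directories.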

## Turn on the Files API

The file store holds each file’s contents. A database backup doesn’t include them, and your server doesn’t encrypt them. Back up and encrypt the store yourself.

Give only this deployment access to the store. If a server that runs on a copy of your database, such as a staging server, can reach the store, it can delete your files.

<Tabs>
  <Tab title="Kubernetes">
    To store files in a bucket, follow these steps:

    1. Create a private bucket that holds nothing else. Don’t give it rules that delete, archive, or lock objects. On AWS, create it in the same account as your server’s identity.

    2. Give your server’s [workload identity](https://platform.claude.com/docs/en/managed-agents/self-hosted/inference-provider#give-the-server-a-cloud-credential) the following access to the bucket:

       * **Amazon S3:** Permission to get, put, delete, and list objects, and to abort multipart uploads
       * **Google Cloud Storage:** The Storage Object User role
       * **Azure Blob Storage:** The Storage Blob Data Contributor role

    3. In the `server` block of your server values file, name the store and add 1 GiB of memory. This example uses Azure Blob Storage and starts from the chart’s default memory:

       ```yaml
       server:
         resources:
           requests: {memory: 2560Mi}
           limits: {memory: 7Gi}
         config:
           files:
             store:
               backend: azure
               azure: {account: acmecmafiles, container: files}
       ```

       For another cloud, replace the value of `store`:

       * **Amazon S3:** `{backend: s3, s3: {bucket: <bucket>, region: <region>}}`
       * **Google Cloud Storage:** `{backend: gcs, gcs: {bucket: <bucket>}}`

    4. [Apply the change](https://platform.claude.com/docs/en/managed-agents/self-hosted/configuration-reference#apply-a-change-to-the-settings-file).

    5. Print the result of the store test that each server runs when it starts:

       ```bash
       kubectl -n cma-server logs -l anthropic.com/role=server --tail=-1 | grep 'file store'
       ```
  </Tab>

  <Tab title="Docker Compose">
    Set up the terminal where you run Compose commands:

    * Run `unset ANTHROPIC_BASE_URL ANTHROPIC_API_KEY ANTHROPIC_AUTH_TOKEN`. Otherwise, Compose passes their values to your server, which uses them for model calls.
    * If your stack uses extra Compose files, list every file in `COMPOSE_FILE`, including `docker-compose.yml` and any `docker-compose.override.yml`. For example, run `export COMPOSE_FILE=docker-compose.yml:docker-compose.egress.yml`.
    * If your stack has a custom project name, export it as `COMPOSE_PROJECT_NAME`.

    To store files in the stack’s `files` volume, follow these steps:

    1. Check that the host has 1 GiB of memory to spare.

    2. Add this setting to `compose.config.yaml`:

       ```yaml
       files:
         store: {backend: directory, directory: {path: /srv/files}}
       ```

    3. Stop your clients. From a separate terminal, check that no session is `running`. Then wait 1 minute longer than `CMA_SANDBOX_MAX_IDLE` so that idle sandboxes save their memory store files. If you haven’t set that variable, wait 2 minutes.

    4. In your Compose terminal, restart the server and the sandbox service:

       ```bash
       docker compose stop sandbox
       docker compose up -d --force-recreate cma-server sandbox
       ```

    5. Print the result of the store test that your server runs when it starts:

       ```bash
       docker compose logs cma-server | grep 'file store'
       ```

    6. Check that `docker compose logs sandbox` shows `sessions get their files under /mnt/session`.

    After both checks pass, start your clients again. Repeat steps 3–6 whenever you change `files.store`. Running `docker compose down -v` deletes the `files` volume and every file in it.
  </Tab>
</Tabs>
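
For Amazon S3, the permissions in the Kubernetes steps could map to an IAM policy like this sketch. The mapping from the listed permissions to IAM action names is an assumption, and the function and bucket names are hypothetical.

```python
import json


def s3_file_store_policy(bucket: str) -> dict:
    """Hypothetical helper: build an IAM policy scoped to one bucket."""
    bucket_arn = f"arn:aws:s3:::{bucket}"
    return {
        "Version": "2012-10-17",
        "Statement": [
            # Listing applies to the bucket itself
            {"Effect": "Allow", "Action": ["s3:ListBucket"], "Resource": bucket_arn},
            # Assumption: these actions cover get, put, delete, and abort
            {
                "Effect": "Allow",
                "Action": [
                    "s3:GetObject",
                    "s3:PutObject",
                    "s3:DeleteObject",
                    "s3:AbortMultipartUpload",
                ],
                "Resource": f"{bucket_arn}/*",
            },
        ],
    }


# Hypothetical bucket name
print(json.dumps(s3_file_store_policy("acme-cma-files"), indent=2))
```

The policy has two statements because S3 checks listing against the bucket’s ARN and checks object actions against object ARNs.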

If the store is ready, the log output from step 5 says `the file store works: the server wrote, read and deleted an object`. If it says `the file store failed its check`, that line’s `error` field gives the cause. If neither line appears, [read the logs](https://platform.claude.com/docs/en/managed-agents/self-hosted/troubleshooting#read-the-logs) to check that your server started.
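
To automate this check, a deployment script could sort the log output into those three cases. This sketch matches only the two messages quoted on this page and assumes that each appears unchanged within a log line. The `store_status` function is hypothetical.

```python
WORKS = "the file store works"
FAILED = "the file store failed its check"


def store_status(log_text: str) -> str:
    """Hypothetical helper: return "failed", "ready", or "missing"."""
    # Assumption: each message appears verbatim somewhere in a log line
    lines = log_text.splitlines()
    # Check for failures first, so one failing server isn't hidden by the others
    if any(FAILED in line for line in lines):
        return "failed"
    if any(WORKS in line for line in lines):
        return "ready"
    return "missing"
```

Pass it the output of the `kubectl logs` or `docker compose logs` command. An old failure that’s still in the log also counts as `failed`.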

## Turn on copying on Kubernetes

If your sandboxes run on Kubernetes, each sandbox pod needs an extra container to copy files in and out. The container adds 0.5 CPU and 128 MiB of memory to the pod’s limits.

<Warning>
  Before you turn on copying, build every sandbox image, including your own, with the scripts and `ant` version in your release’s archive. With an earlier image, new sandbox pods can’t run any session.
</Warning>

To add the container, follow these steps in the top directory of the archive for the release that you’re running:

<Steps>
  <Step title="Set the build variables">
    Set `$REGISTRY`, `$TAG`, and `$PLATFORM` as you did to [build the other images](https://platform.claude.com/docs/en/managed-agents/self-hosted/kubernetes#build-and-push-the-images).
  </Step>

  <Step title="Build the image">
    Build and push the container’s image:

    ```bash
    docker buildx build --platform "$PLATFORM" -f kubernetes/filesync/Dockerfile -t "$REGISTRY/cma-filesync:$TAG" --push .
    ```
  </Step>

  <Step title="Turn on copying in the values file">
    In each environment’s sandbox values file, set `sandbox.files.enabled` to `true`. Set `sandbox.workspace.size` high enough to hold a session’s attached files, outputs, and working directory.
  </Step>

  <Step title="Upgrade the sandbox chart">
    For each environment, run this command, substituting that environment’s Helm release name, namespace, and values files, and adding any `--set` options that it uses:

    ```bash
    helm upgrade cma kubernetes/chart --namespace cma -f cma-values.yaml --wait
    ```
  </Step>
</Steps>

Sessions that already have a sandbox don’t get copying, so start a new session to use it. At each upgrade, build the image again from the new archive, because sandbox pods can’t start without it.

## Upload a file

Clients [upload files](https://platform.claude.com/docs/en/managed-agents/files#uploading-files) as they do on the hosted service, but they must also send the `self-hosted-files-2026-12-09` beta. Your server returns a `400` error if a request uploads, lists, reads, downloads, or uses a file without that beta.

Send the beta only to your server, because the hosted service refuses it. How you send it depends on the client:

* **cURL:** Add it to the `anthropic-beta` header.
* **The SDK:** Pass it with each call instead of setting it once on the client. Session calls add the Managed Agents beta for you.
* **The `ant` CLI:** Pass it with `--beta`. On session commands, also pass `--beta managed-agents-2026-04-01`.
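
With the Python SDK, an upload that passes the beta on the call might look like this sketch. It assumes that `client.beta.files.upload` takes the same arguments against your server as against the hosted service. The `upload_file` function is hypothetical.

```python
import mimetypes
from pathlib import Path
from typing import TYPE_CHECKING

if TYPE_CHECKING:
    from anthropic import Anthropic

FILES_BETA = "self-hosted-files-2026-12-09"


def upload_file(client: "Anthropic", path: Path) -> str:
    """Hypothetical helper: upload a file and return its ID."""
    # Guess the media type from the extension, with a generic fallback
    media_type = mimetypes.guess_type(path.name)[0] or "application/octet-stream"
    with path.open("rb") as body:
        # Assumption: same arguments as on the hosted service
        uploaded = client.beta.files.upload(
            file=(path.name, body, media_type),
            betas=[FILES_BETA],  # Sent on this call only
        )
    return uploaded.id
```

For example, call `upload_file(Anthropic(), Path("report.pdf"))` with a client that points at your server, where `report.pdf` is any local file.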

## Download an agent’s files

<Note>
  File events such as `session.files_synced` are in preview and subject to change. They require the `self-hosted-files-2026-12-09` beta in the `anthropic-beta` header.
</Note>

A session can go idle before your server has stored its outputs, and deleting a session deletes its outputs. To download all of them, [point your client at your server](https://platform.claude.com/docs/en/managed-agents/self-hosted/call-the-api#point-your-client-at-your-server) and follow these steps after the agent’s turn ends:

<Steps>
  <Step title="Wait for the outputs to sync">
    Your server sends a `session.files_synced` event when it finishes copying a turn’s outputs. This request returns only the newest tool result or sync event, so a sync event from before the last tool result doesn’t count. Repeat the request until it returns the sync event instead of the last tool result. Set a time limit, such as 5 minutes, because the event doesn’t arrive if the turn changed no outputs.

    <CodeGroup>
      ```bash cURL
      # Repeat until the event's type is session.files_synced, for up to 5 minutes
      curl -sS --fail-with-body -G "$ANTHROPIC_BASE_URL/v1/sessions/sesn_local_011CZkZAtmR3yMPDzynEDxu7/events" \
        -H "x-api-key: $ANTHROPIC_API_KEY" \
        -H "anthropic-version: 2026-10-21" \
        -H "anthropic-beta: managed-agents-2026-04-01,self-hosted-files-2026-12-09" \
        -d "types[]=user.tool_result" \
        -d "types[]=session.files_synced" \
        -d "order=desc" \
        -d "limit=1"
      ```

      ```bash CLI
      # Repeat until the event's type is session.files_synced, for up to 5 minutes
      ant beta:sessions:events list --session-id sesn_local_011CZkZAtmR3yMPDzynEDxu7 \
        --type user.tool_result --type session.files_synced \
        --order desc --max-items 1 \
        --beta managed-agents-2026-04-01 \
        --beta self-hosted-files-2026-12-09
      ```

      ```python Python
      import os
      import time

      from anthropic import Anthropic

      client = Anthropic()
      session_id = os.environ["SESSION_ID"]
      betas = ["managed-agents-2026-04-01", "self-hosted-files-2026-12-09"]
      # The SDK has no type for session.files_synced
      event_types: list = ["user.tool_result", "session.files_synced"]

      # Check every 5 seconds for up to 5 minutes
      for _ in range(60):
          events = client.beta.sessions.events.list(
              session_id, types=event_types, order="desc", limit=1, betas=betas
          )
          if events.data and events.data[0].type == "session.files_synced":
              print("Files synced")
              break
          time.sleep(5)
      ```

      ```typescript TypeScript
      import Anthropic from "@anthropic-ai/sdk";

      const client = new Anthropic();
      const sessionId = process.env.SESSION_ID!;
      const betas = ["managed-agents-2026-04-01", "self-hosted-files-2026-12-09"];
      // The SDK has no type for session.files_synced
      const filesSynced =
        "session.files_synced" as Anthropic.Beta.Sessions.BetaManagedAgentsSessionEventType;

      // Check every 5 seconds for up to 5 minutes
      for (let attempt = 0; attempt < 60; attempt++) {
        const events = await client.beta.sessions.events.list(sessionId, {
          types: ["user.tool_result", filesSynced],
          order: "desc",
          limit: 1,
          betas
        });
        if (events.data[0]?.type === filesSynced) {
          console.log("Files synced");
          break;
        }
        await new Promise((resolve) => setTimeout(resolve, 5000));
      }
      ```

      ```csharp C#
      using Anthropic;

      AnthropicClient client = new();
      var sessionId = Environment.GetEnvironmentVariable("SESSION_ID")!;
      string[] betas = ["managed-agents-2026-04-01", "self-hosted-files-2026-12-09"];

      // Check every 5 seconds for up to 5 minutes
      for (var attempt = 0; attempt < 60; attempt++)
      {
          var events = await client.Beta.Sessions.Events.List(sessionId, new()
          {
              Types = ["user.tool_result", "session.files_synced"],
              Order = "desc",
              Limit = 1,
              Betas = [.. betas],
          });
          if (events.Items is [var latest] && latest.Type.Raw() == "session.files_synced")
          {
              Console.WriteLine("Files synced");
              break;
          }
          await Task.Delay(TimeSpan.FromSeconds(5));
      }
      ```

      ```go Go
      package main

      import (
      	"context"
      	"fmt"
      	"os"
      	"time"

      	"github.com/anthropics/anthropic-sdk-go/v2"
      )

      func main() {
      	client := anthropic.NewClient()
      	ctx := context.Background()
      	sessionID := os.Getenv("SESSION_ID")
      	betas := []anthropic.AnthropicBeta{"managed-agents-2026-04-01", "self-hosted-files-2026-12-09"}

      	// Check every 5 seconds for up to 5 minutes
      	for range 60 {
      		events, err := client.Beta.Sessions.Events.List(ctx, sessionID, anthropic.BetaSessionEventListParams{
      			Types: []anthropic.BetaManagedAgentsSessionEventType{"user.tool_result", "session.files_synced"},
      			Order: anthropic.BetaSessionEventListParamsOrderDesc,
      			Limit: anthropic.Int(1),
      			Betas: betas,
      		})
      		if err != nil {
      			panic(err)
      		}
      		if len(events.Data) > 0 && events.Data[0].Type == "session.files_synced" {
      			fmt.Println("Files synced")
      			break
      		}
      		time.Sleep(5 * time.Second)
      	}
      }
      ```

      ```java Java
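      import com.anthropic.client.AnthropicClient;
      import com.anthropic.client.okhttp.AnthropicOkHttpClient;
      import com.anthropic.models.beta.AnthropicBeta;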
      import com.anthropic.models.beta.sessions.events.BetaManagedAgentsSessionEventType;
      import com.anthropic.models.beta.sessions.events.EventListParams;

      void main() throws Exception {
          AnthropicClient client = AnthropicOkHttpClient.fromEnv();
          var sessionId = System.getenv("SESSION_ID");
          var betas = List.of(
              AnthropicBeta.of("managed-agents-2026-04-01"),
              AnthropicBeta.of("self-hosted-files-2026-12-09")
          );

          // Check every 5 seconds for up to 5 minutes
          for (var attempt = 0; attempt < 60; attempt++) {
              var events = client.beta().sessions().events().list(sessionId, EventListParams.builder()
                  .addType(BetaManagedAgentsSessionEventType.USER_TOOL_RESULT)
                  .addType(BetaManagedAgentsSessionEventType.of("session.files_synced"))
                  .order(EventListParams.Order.DESC)
                  .limit(1)
                  .betas(betas)
                  .build()).data();
              if (!events.isEmpty() && events.getFirst().type().asString().equals("session.files_synced")) {
                  IO.println("Files synced");
                  break;
              }
              Thread.sleep(Duration.ofSeconds(5));
          }
      }
      ```

      ```php PHP
      <?php

      require_once __DIR__ . '/vendor/autoload.php';

      use Anthropic\Client;

      $client = new Client();
      $sessionId = (string) getenv('SESSION_ID');
      $betas = ['managed-agents-2026-04-01', 'self-hosted-files-2026-12-09'];

      // Check every 5 seconds for up to 5 minutes
      for ($attempt = 0; $attempt < 60; $attempt++) {
          $events = $client->beta->sessions->events->list(
              $sessionId,
              types: ['user.tool_result', 'session.files_synced'],
              order: 'desc',
              limit: 1,
              betas: $betas,
          )->getItems();
          if ($events && $events[0]->type === 'session.files_synced') {
              echo "Files synced\n";
              break;
          }
          sleep(5);
      }
      ```

      ```ruby Ruby
      require "anthropic"

      client = Anthropic::Client.new
      session_id = ENV.fetch("SESSION_ID")
      betas = ["managed-agents-2026-04-01", "self-hosted-files-2026-12-09"]

      # Check every 5 seconds for up to 5 minutes
      60.times do
        events = client.beta.sessions.events.list(
          session_id,
          types: ["user.tool_result", "session.files_synced"],
          order: :desc,
          limit: 1,
          betas:
        )
        # The SDK has no type for session.files_synced
        if events.data.first&.type.to_s == "session.files_synced"
          puts "Files synced"
          break
        end
        sleep 5
      end
      ```

      ```rust Rust
      let client = Client::from_env()?;
      let session_id = std::env::var("SESSION_ID")?;
      let betas = ["managed-agents-2026-04-01", "self-hosted-files-2026-12-09"];

      // Check every 5 seconds for up to 5 minutes
      for _ in 0..60 {
          let params = EventListParams::new(&session_id)
              .types([
                  BetaManagedAgentsSessionEventType::UserToolResult,
                  BetaManagedAgentsSessionEventType::from_raw("session.files_synced"),
              ])
              .order(BetaManagedAgentsListOrder::Desc)
              .limit(1)
              .betas(betas);
          let events = client.beta().sessions().events().list(params).await?;
          if let Some(event) = events.data.first()
              && event.kind() == "session.files_synced"
          {
              println!("Files synced");
              break;
          }
          tokio::time::sleep(Duration::from_secs(5)).await;
      }
      ```
    </CodeGroup>
  </Step>

  <Step title="Check for errors">
    [List the session’s events](https://platform.claude.com/docs/en/managed-agents/events-and-streaming#list-past-events) with the same two betas and the type `session.error`. These events report any outputs that your server couldn’t store.
  </Step>

  <Step title="List and download the files">
    List the session’s files and download each one that’s marked downloadable. The list also includes your own uploads, which you can’t download. File names can repeat, so save each output under its ID:

    <CodeGroup>
      ```bash cURL
      # List the session's files. If next_page isn't null, repeat with &page=<next_page>
      curl -sS --fail-with-body "$ANTHROPIC_BASE_URL/v1/files?scope_id=sesn_local_011CZkZAtmR3yMPDzynEDxu7" \
        -H "x-api-key: $ANTHROPIC_API_KEY" \
        -H "anthropic-version: 2026-10-21" \
        -H "anthropic-beta: managed-agents-2026-04-01,self-hosted-files-2026-12-09"

      # Repeat for each downloadable file, with its ID
      curl -fsS "$ANTHROPIC_BASE_URL/v1/files/file_local_011CfRCGw1uK5pYh3mVb8TqD/content" \
        -H "x-api-key: $ANTHROPIC_API_KEY" \
        -H "anthropic-version: 2026-10-21" \
        -H "anthropic-beta: managed-agents-2026-04-01,self-hosted-files-2026-12-09" \
        -o file_local_011CfRCGw1uK5pYh3mVb8TqD
      ```

      ```bash CLI
      # List the session's files
      ant beta:files list --scope-id sesn_local_011CZkZAtmR3yMPDzynEDxu7 \
        --beta managed-agents-2026-04-01 \
        --beta self-hosted-files-2026-12-09

      # Repeat for each downloadable file, with its ID
      ant beta:files download --file-id file_local_011CfRCGw1uK5pYh3mVb8TqD \
        --output file_local_011CfRCGw1uK5pYh3mVb8TqD \
        --beta managed-agents-2026-04-01 \
        --beta self-hosted-files-2026-12-09
      ```

      ```python Python
      import os

      from anthropic import Anthropic

      client = Anthropic()
      session_id = os.environ["SESSION_ID"]
      betas = ["managed-agents-2026-04-01", "self-hosted-files-2026-12-09"]

      for file in client.beta.files.list(scope_id=session_id, betas=betas):
          if file.downloadable:
              with client.beta.files.with_streaming_response.download(
                  file.id, betas=betas
              ) as content:
                  content.stream_to_file(file.id)
              print(f"Saved {file.filename} as {file.id}")
      ```

      ```typescript TypeScript
      import { writeFile } from "node:fs/promises";
      import Anthropic from "@anthropic-ai/sdk";

      const client = new Anthropic();
      const sessionId = process.env.SESSION_ID!;
      const betas = ["managed-agents-2026-04-01", "self-hosted-files-2026-12-09"];

      for await (const file of client.beta.files.list({ scope_id: sessionId, betas })) {
        if (file.downloadable) {
          const content = await client.beta.files.download(file.id, { betas });
          await writeFile(file.id, content.body!);
          console.log(`Saved ${file.filename} as ${file.id}`);
        }
      }
      ```

      ```csharp C#
      using Anthropic;

      AnthropicClient client = new();
      var sessionId = Environment.GetEnvironmentVariable("SESSION_ID")!;
      string[] betas = ["managed-agents-2026-04-01", "self-hosted-files-2026-12-09"];

      var files = await client.Beta.Files.List(new() { ScopeID = sessionId, Betas = [.. betas] });
      await foreach (var file in files.Paginate())
      {
          if (file.Downloadable is true)
          {
              using var content = await client.Beta.Files.Download(file.ID, new() { Betas = [.. betas] });
              await using var output = File.Create(file.ID);
              await (await content.ReadAsStream()).CopyToAsync(output);
              Console.WriteLine($"Saved {file.Filename} as {file.ID}");
          }
      }
      ```

      ```go Go
      package main

      import (
      	"context"
      	"fmt"
      	"io"
      	"os"

      	"github.com/anthropics/anthropic-sdk-go/v2"
      )

      func main() {
      	client := anthropic.NewClient()
      	ctx := context.Background()
      	sessionID := os.Getenv("SESSION_ID")
      	betas := []anthropic.AnthropicBeta{"managed-agents-2026-04-01", "self-hosted-files-2026-12-09"}

      	files := client.Beta.Files.ListAutoPaging(ctx, anthropic.BetaFileListParams{
      		ScopeID: anthropic.String(sessionID),
      		Betas:   betas,
      	})
      	for file := range files.All() {
      		if !file.Downloadable {
      			continue
      		}
      		resp, err := client.Beta.Files.Download(ctx, file.ID, anthropic.BetaFileDownloadParams{Betas: betas})
      		if err != nil {
      			panic(err)
      		}
      		out, err := os.Create(file.ID)
      		if err != nil {
      			panic(err)
      		}
      		if _, err := io.Copy(out, resp.Body); err != nil {
      			panic(err)
      		}
      		resp.Body.Close()
      		out.Close()
      		fmt.Printf("Saved %s as %s\n", file.Filename, file.ID)
      	}
      	if err := files.Err(); err != nil {
      		panic(err)
      	}
      }
      ```

      ```java Java
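      import com.anthropic.client.AnthropicClient;
      import com.anthropic.client.okhttp.AnthropicOkHttpClient;
      import com.anthropic.models.beta.AnthropicBeta;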
      import com.anthropic.models.beta.files.FileDownloadParams;
      import com.anthropic.models.beta.files.FileListParams;

      void main() throws Exception {
          AnthropicClient client = AnthropicOkHttpClient.fromEnv();
          var sessionId = System.getenv("SESSION_ID");
          var betas = List.of(
              AnthropicBeta.of("managed-agents-2026-04-01"),
              AnthropicBeta.of("self-hosted-files-2026-12-09")
          );

          var files = client.beta().files().list(FileListParams.builder()
              .scopeId(sessionId)
              .betas(betas)
              .build());
          for (var file : files.autoPager()) {
              if (file.downloadable().orElse(false)) {
                  var params = FileDownloadParams.builder()
                      .betas(betas)
                      .build();
                  try (var content = client.beta().files().download(file.id(), params)) {
                      Files.copy(content.body(), Path.of(file.id()), StandardCopyOption.REPLACE_EXISTING);
                  }
                  IO.println("Saved " + file.filename() + " as " + file.id());
              }
          }
      }
      ```

      ```php PHP
      <?php

      require_once __DIR__ . '/vendor/autoload.php';

      use Anthropic\Client;

      $client = new Client();
      $sessionId = (string) getenv('SESSION_ID');
      $betas = ['managed-agents-2026-04-01', 'self-hosted-files-2026-12-09'];

      $files = $client->beta->files->list(scopeID: $sessionId, betas: $betas);
      foreach ($files->pagingEachItem() as $file) {
          if ($file->downloadable) {
              $content = $client->beta->files->download($file->id, betas: $betas);
              file_put_contents($file->id, $content);
              echo "Saved {$file->filename} as {$file->id}\n";
          }
      }
      ```

      ```ruby Ruby
      require "anthropic"

      client = Anthropic::Client.new
      session_id = ENV.fetch("SESSION_ID")
      betas = ["managed-agents-2026-04-01", "self-hosted-files-2026-12-09"]

      client.beta.files.list(scope_id: session_id, betas:).auto_paging_each do |file|
        if file.downloadable
          content = client.beta.files.download(file.id, betas:)
          IO.copy_stream(content, file.id)
          puts "Saved #{file.filename} as #{file.id}"
        end
      end
      ```

      ```rust Rust
      let client = Client::from_env()?;
      let session_id = std::env::var("SESSION_ID")?;
      let betas = ["managed-agents-2026-04-01", "self-hosted-files-2026-12-09"];

      let params = FileListParams::new().scope_id(&session_id).betas(betas);
      let mut files = client.beta().files().list(params).auto_pager();
      while let Some(file) = files.try_next().await? {
          if file.downloadable == Some(true) {
              let params = FileDownloadParams::new(&file.id).betas(betas);
              let content = client.beta().files().download(params).await?;
              content.save_to(&file.id).await?;
              println!("Saved {} as {}", file.filename, file.id);
          }
      }
      ```
    </CodeGroup>
  </Step>
</Steps>
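
The error check in the second step can be sketched with the same events call as the first step. This assumes that iterating over the result fetches every page, as it does for the file list. The `session_errors` function is hypothetical.

```python
from typing import TYPE_CHECKING

if TYPE_CHECKING:
    from anthropic import Anthropic

BETAS = ["managed-agents-2026-04-01", "self-hosted-files-2026-12-09"]


def session_errors(client: "Anthropic", session_id: str) -> list:
    """Hypothetical helper: return every session.error event in the session."""
    events = client.beta.sessions.events.list(
        session_id, types=["session.error"], betas=BETAS
    )
    # Assumption: iterating over the result follows pagination
    return list(events)
```

Read each returned event to see whether it concerns an output that your server couldn’t store.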

If the wait reached its time limit, your server might still be copying outputs. Check that you have every file before you delete the session.
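
A minimal sketch of that check compares the names that you expect with the outputs that you saved. It assumes that you know which file names the agent should write and that you saved each output under its ID. The `missing_outputs` function and its parameters are hypothetical.

```python
from collections import Counter
from pathlib import Path
from typing import TYPE_CHECKING

if TYPE_CHECKING:
    from anthropic import Anthropic

BETAS = ["managed-agents-2026-04-01", "self-hosted-files-2026-12-09"]


def missing_outputs(
    client: "Anthropic", session_id: str, expected: list, download_dir: Path
) -> list:
    """Hypothetical helper: return expected names that have no saved copy."""
    saved = Counter(
        file.filename
        for file in client.beta.files.list(scope_id=session_id, betas=BETAS)
        # Assumption: each output was saved in download_dir under its ID
        if file.downloadable and (download_dir / file.id).is_file()
    )
    # Count names instead of using a set, because file names can repeat
    return sorted((Counter(expected) - saved).elements())
```

Delete the session only when the function returns an empty list.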

## Considerations

* **A bucket on Docker Compose needs its own credential:** [Pass the server a credential](https://platform.claude.com/docs/en/managed-agents/self-hosted/configuration-reference#pass-a-credential-to-the-compose-stack) instead of using the host’s cloud role. Code in a session could take that role and reach every file.
* **Access depends on the role:** Administrators and the server API key reach every file. People with the `developer` or `user` role reach only their own uploads and the files of sessions that they can read. If you use [your own authorization service](https://platform.claude.com/docs/en/managed-agents/self-hosted/upgrade/special-cases#authorization-service), it needs rules for the `file:` actions, such as `file:get` and `file:attach`.
* **Files stay in their first store:** If you change stores, keep the earlier one. Your server can still read an earlier bucket that it has access to. Files in an earlier directory return a `500` error until you change back.
* **Proxies must allow large, slow uploads:** For `POST /v1/files`, allow 500 MB bodies and 50-minute requests. Turn off buffering and set an idle timeout longer than 10 minutes.
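
If your proxy is nginx, which is an assumption here, the upload settings could map to directives like the ones that this sketch prints. The `upload_location` function is hypothetical.

```python
def upload_location(upstream: str, idle_minutes: int = 11) -> str:
    """Hypothetical helper: render an nginx location block for /v1/files."""
    if idle_minutes <= 10:
        raise ValueError("the idle timeout must be longer than 10 minutes")
    directives = [
        f"proxy_pass {upstream}",
        "client_max_body_size 500m",  # 500 MiB, slightly more than 500 MB
        "proxy_http_version 1.1",  # Lets chunked bodies pass without buffering
        "proxy_request_buffering off",
        "proxy_buffering off",
        f"client_body_timeout {idle_minutes}m",
        f"proxy_send_timeout {idle_minutes}m",
        f"proxy_read_timeout {idle_minutes}m",
    ]
    body = "".join(f"    {directive};\n" for directive in directives)
    return "location = /v1/files {\n" + body + "}\n"


# The server speaks plain HTTP on port 8400
print(upload_location("http://cma-server:8400"))
```

These nginx timeouts apply between successive reads or writes, not to the whole request, so they don’t cut off a 50-minute upload that keeps sending data. Check any load balancer in front of the proxy for a limit on total request time.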

## Next steps

<CardGroup cols={2}>
  <Card title="Call the API on a self-hosted server" icon="code" href="https://platform.claude.com/docs/en/managed-agents/self-hosted/call-the-api">
    Start a session and send it a message.
  </Card>
</CardGroup>