---
title: Git repositories for self-hosted Claude Managed Agents
url: https://platform.claude.com/docs/en/managed-agents/self-hosted/git-repositories
description: Choose which Git hosts your agents can clone from and which branches they can push to.
---

<Note>
  To request access to self-hosted Claude Managed Agents, contact your Anthropic account team. If you belong to a Claude Console organization that already has access, [sign in to the Claude Console](https://platform.claude.com) and switch to that organization. Then reload this page.
</Note>

A session can start with your Git repository cloned in its sandbox, so the agent can read your code and push changes. Your self-hosted Claude Managed Agents server relays the Git traffic and adds your access token as it does so, which keeps the token out of the sandbox. Sessions can use only the Git hosts that you allow.

## When to use Git repositories

Use Git repositories when you:

* Want an agent to review your code or answer questions about it
* Want an agent’s changes on a branch that your team can review

For files that aren’t in a repository, [move data in and out of a session](https://platform.claude.com/docs/en/managed-agents/self-hosted/sandbox-files#move-data) instead.

## Allow a Git host

<Warning>
  Agents can force push to any branch that you allow, which can erase that branch’s history. Only your Git host can block a force push, so protect important branches there.
</Warning>

To let agents clone from and push to GitHub or another Git host, follow these steps:

1. In your [settings file](https://platform.claude.com/docs/en/managed-agents/self-hosted/configuration-reference#where-settings-go), list the host and the branches that agents can push to:

   ```yaml
   git:
     allowed_hostnames:
       - github.com
     allowed_push_refs:
       - refs/heads/agent/
   ```

   An entry that ends in `/` covers every branch under it, so this example allows `agent/fix-tests` but not `main`. For read-only access, leave out `allowed_push_refs`.

2. If the hostname resolves to a private address and you control its DNS records, also add the hostname to `git.private_hostnames`, without a port. If it resolves to a private address but someone else controls the DNS records, use the host’s IP address instead of its hostname, both in step 1 and in repository URLs.

3. If the host uses a private certificate authority, [trust that authority](https://platform.claude.com/docs/en/managed-agents/self-hosted/mcp-servers#private-certificate-authority).

4. [Apply the change](https://platform.claude.com/docs/en/managed-agents/self-hosted/configuration-reference#apply-a-change-to-the-settings-file).
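
The rules in steps 1 and 2 can be sketched as two small checks. This is a minimal model of the rules as described on this page, not your server’s implementation. The function names, `git.example.internal`, and `10.0.0.12` are hypothetical. An entry without a trailing `/` allows only that one branch.

```python
def push_allowed(ref: str, allowed_push_refs: list[str]) -> bool:
    """Hypothetical helper: does `ref` match an allowed_push_refs entry?"""
    for entry in allowed_push_refs:
        if entry.endswith("/"):
            # A trailing slash covers every branch under the entry.
            if ref.startswith(entry):
                return True
        elif ref == entry:
            # Any other entry allows that one branch.
            return True
    # An empty list allows no pushes, which gives read-only access.
    return False


def host_settings(
    hostname: str, address: str, private: bool, control_dns: bool
) -> dict:
    """Hypothetical helper: the host entries to put under `git:`.

    `hostname` has no port, `address` is the IP it resolves to, and
    `private` says whether that address is private.
    """
    if not private:
        return {"allowed_hostnames": [hostname]}
    if control_dns:
        return {
            "allowed_hostnames": [hostname],
            "private_hostnames": [hostname],
        }
    # Someone else controls the DNS records, so allow the IP address.
    return {"allowed_hostnames": [address]}


refs = ["refs/heads/agent/"]
print(push_allowed("refs/heads/agent/fix-tests", refs))  # True
print(push_allowed("refs/heads/main", refs))  # False
print(
    host_settings(
        "git.example.internal", "10.0.0.12", private=True, control_dns=True
    )
)
```

The trailing `/` matters under this model: `refs/heads/agent/` doesn’t cover a branch named `agent-old`, because that ref doesn’t start with the full entry.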

## Attach a repository to a session

<Warning>
  Anyone who can commit to a repository can instruct the agent through the skills in its `.claude/skills` directory. Check who can commit before you attach it.
</Warning>

When you create a session, add a `github_repository` resource with the repository’s HTTPS URL and an access token. Despite its name, use this resource type for any Git host, not only GitHub. The requests in [Accessing GitHub](https://platform.claude.com/docs/en/managed-agents/github), including token rotation, also work on your server.
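
As a rough sketch, the resource might be built like this. The `type`, `url`, and `authorization_token` fields match the requests in Accessing GitHub. The helper name, the repository URL, and the `GIT_ACCESS_TOKEN` variable are hypothetical.

```python
import os
from urllib.parse import urlparse


def repository_resource(url: str, token: str) -> dict:
    """Hypothetical helper: build the resource for a create-session request."""
    # Agents can't use SSH, so reject anything that isn't an HTTPS URL.
    if urlparse(url).scheme != "https":
        raise ValueError(f"expected an HTTPS URL, got {url!r}")
    return {
        "type": "github_repository",
        "url": url,
        "authorization_token": token,
    }


# Read the token from a hypothetical environment variable, not from source code.
resource = repository_resource(
    "https://git.example.internal/team/service.git",
    os.environ.get("GIT_ACCESS_TOKEN", ""),
)
print(resource["type"])  # github_repository
```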

In your prompt, tell the agent which branch to push to. The agent learns which branches are allowed only after your server refuses one of its pushes.

Your server doesn’t refresh a session’s clone. If the agent needs commits made after the clone, tell it to fetch them.
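
One way to cover both points is to add them to every prompt. In this sketch, the helper name, the wording, and the task are hypothetical.

```python
def task_prompt(task: str, branch: str) -> str:
    """Hypothetical helper: wrap a task with fetch and push instructions."""
    return "\n".join(
        [
            # The clone isn't refreshed, so ask for newer commits first.
            "Fetch newer commits before you start.",
            task,
            # Name the branch so that the first push isn't refused.
            f"Commit your changes and push them to the `{branch}` branch.",
        ]
    )


print(task_prompt("Fix the failing tests.", "agent/fix-tests"))
```

Choose a branch name that your `allowed_push_refs` entries cover, such as `agent/fix-tests` for `refs/heads/agent/`.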

## Confirm a push

Check the branch on your Git host before you treat an agent’s work as saved. Don’t rely on your server’s logs for this: the `git push ref` log line can show an `outcome` of `ok` for a push that the host rejected.
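
One way to check is to ask the host for the branch’s current commit with `git ls-remote` and compare it with the commit that the agent reports. This is a minimal sketch with hypothetical helper names. It assumes that you run it on a machine with `git` installed and your own credentials for the host, and that you have the full commit hash, such as the output of `git rev-parse HEAD` in the sandbox.

```python
import subprocess
from typing import Optional


def find_commit(ls_remote_output: str, ref: str) -> Optional[str]:
    """Hypothetical helper: the commit listed for `ref`, or None."""
    for line in ls_remote_output.splitlines():
        # Each line is "<commit hash><TAB><ref name>".
        commit, _, name = line.partition("\t")
        # ls-remote patterns match the end of a ref, so compare exactly.
        if name == ref:
            return commit
    return None


def push_landed(url: str, branch: str, expected_commit: str) -> bool:
    """Hypothetical helper: is `branch` on the host at `expected_commit`?"""
    ref = f"refs/heads/{branch}"
    # Assumption: git is installed and can authenticate to the host.
    result = subprocess.run(
        ["git", "ls-remote", url, ref],
        capture_output=True,
        text=True,
        check=True,
    )
    return find_commit(result.stdout, ref) == expected_commit
```

Comparing commits is stricter than checking that the branch exists, because a rejected push leaves an existing branch at its earlier commit.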

## Considerations

* **Agents can always read a repository’s skills:** Setting `git.repository_skills` to `false` only stops your server from pointing agents to the skills. It doesn’t prevent agents from reading them.
* **Your server connects to the Git host directly:** Git traffic doesn’t use `HTTPS_PROXY`, so your network must allow the connection.
* **Some Git features aren’t available:** Agents can’t use SSH or Git LFS, push tags, or delete branches. Check your repositories against the [Git settings and limits](https://platform.claude.com/docs/en/managed-agents/self-hosted/configuration-reference#git-repositories).
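
Some of these considerations can be checked in a local clone before you attach a repository. This sketch uses hypothetical helper names and covers only SSH URLs, Git LFS, and skills, so it doesn’t replace the full list of settings and limits. It assumes that Git LFS use appears as `filter=lfs` in a `.gitattributes` file, which is what `git lfs track` writes.

```python
from pathlib import Path


def uses_lfs(gitattributes: str) -> bool:
    """Hypothetical helper: does any pattern set filter=lfs?"""
    for line in gitattributes.splitlines():
        fields = line.split()
        # Skip blank lines and comments. The first field is the pattern.
        if fields and not fields[0].startswith("#"):
            if "filter=lfs" in fields[1:]:
                return True
    return False


def preflight(url: str, clone: Path) -> list[str]:
    """Hypothetical helper: things to review before you attach a repository."""
    findings = []
    if not url.startswith("https://"):
        findings.append("Use an HTTPS URL: agents can't use SSH.")
    # Assumption: LFS is configured through .gitattributes files in the clone.
    if any(uses_lfs(p.read_text()) for p in clone.rglob(".gitattributes")):
        findings.append("The repository uses Git LFS.")
    if (clone / ".claude" / "skills").is_dir():
        findings.append("Review .claude/skills: agents can read it.")
    return findings
```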

## Next steps

<CardGroup cols={2}>
  <Card title="Accessing GitHub" icon="github-logo" href="https://platform.claude.com/docs/en/managed-agents/github">
    Attach repositories and rotate tokens from your client.
  </Card>

  <Card title="Self-hosted Claude Managed Agents troubleshooting" icon="tool" href="https://platform.claude.com/docs/en/managed-agents/self-hosted/troubleshooting#repository-missing">
    Find out why a repository is missing from the sandbox.
  </Card>
</CardGroup>