---
title: MCP servers for self-hosted Claude Managed Agents
url: https://platform.claude.com/docs/en/managed-agents/self-hosted/mcp-servers
description: Choose which MCP servers your agents can connect to, including MCP servers on your private network.
---

<Note>
  To request access to self-hosted Claude Managed Agents, contact your Anthropic account team. If you belong to a Claude Console organization that already has access, [sign in to the Claude Console](https://platform.claude.com) and switch to that organization. Then reload this page.
</Note>

Model Context Protocol (MCP) servers give agents tools for working in other systems, such as an issue tracker. Your self-hosted Claude Managed Agents server connects to them from inside your network, so agents can use internal tools without an [MCP tunnel](https://platform.claude.com/docs/en/agents-and-tools/mcp-tunnels/overview). Your server connects only to hosts on your allowlist, which starts empty.

## When to use MCP servers

Use MCP servers when you:

* Want agents to read or update data in a service that your team uses
* Have internal tools that are reachable only from your network

## Allow an MCP server

To give an agent an MCP server’s tools, allow the host before you save the agent:

1. In your [settings file](https://platform.claude.com/docs/en/managed-agents/self-hosted/configuration-reference#where-settings-go), add the MCP server’s exact hostname to `mcp.allowed_hostnames`. An entry doesn’t cover subdomains of that hostname. If the file already has an `mcp` section, edit that one.

   ```yaml
   mcp:
     allowed_hostnames:
       - mcp.example.com
   ```

2. If the host runs other services, add the port to the entry, as in `mcp.example.com:443`. Without a port, anyone who can save an agent can point it at any port on that host.

3. [Apply the change](https://platform.claude.com/docs/en/managed-agents/self-hosted/configuration-reference#apply-a-change-to-the-settings-file).

4. Add the MCP server’s URL to the agent with the [MCP connector](https://platform.claude.com/docs/en/managed-agents/mcp-connector). The URL must use HTTPS unless the host is a loopback address.
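
As a minimal sketch of steps 1 and 2, the following settings allow one host on a single port and list one of its subdomains separately. Both hostnames are placeholders.

```yaml
mcp:
  allowed_hostnames:
    # Placeholder host, limited to port 443.
    - mcp.example.com:443
    # Placeholder subdomain. The entry above doesn't cover it.
    - tools.mcp.example.com:443
```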

If the host isn’t on the allowlist, saving the agent returns a `400` error with `MCP server URL host "{host}" is not allowed`.
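
To catch a mismatch before you save, you can approximate the matching rules locally. This sketch uses a hypothetical `host_is_allowed` helper that isn’t part of the server. It assumes that a URL without a port uses `443`, and it doesn’t handle IPv6 literals or URLs that contain credentials.

```bash
# Hypothetical helper that approximates the allowlist rules.
# Usage: host_is_allowed URL ENTRY...
host_is_allowed() {
  local url="$1" authority host port entry
  shift
  authority="${url#*://}"         # Drop the scheme.
  authority="${authority%%[/?]*}" # Drop the path and query, leaving host[:port].
  host="${authority%%:*}"
  case "$authority" in
    *:*) port="${authority##*:}" ;; # The URL names a port.
    *) port=443 ;;                  # Assumption: the HTTPS default applies.
  esac
  for entry in "$@"; do
    # An entry matches the exact host on any port, or the exact host and port.
    if [ "$entry" = "$host" ] || [ "$entry" = "$host:$port" ]; then
      return 0
    fi
  done
  return 1
}

host_is_allowed https://mcp.example.com/mcp mcp.example.com:443 && echo allowed || echo blocked      # allowed
host_is_allowed https://mcp.example.com:8443/mcp mcp.example.com:443 && echo allowed || echo blocked # blocked
host_is_allowed https://api.mcp.example.com/mcp mcp.example.com && echo allowed || echo blocked      # blocked
```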

## Reach a private address

By default, your server connects to an allowed hostname only at a public address. If the name resolves only to private addresses, you can save the agent, but its [MCP tools are missing](https://platform.claude.com/docs/en/managed-agents/self-hosted/troubleshooting#mcp-tools-missing).

### Trust a private certificate authority

If your own certificate authority signed the host’s certificate, save the authority’s certificate as `ca.pem` and give it to your server before you allow the host. Then, allow the host and apply that change.
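
Before you install `ca.pem`, you can check that it verifies the certificate the host presents. This is a minimal sketch, assuming that OpenSSL 1.1.0 or later is installed and that you run it from a machine that can reach the host. The `check_ca` helper is hypothetical.

```bash
# Hypothetical helper. Assumes ca.pem is in the current directory.
# Usage: check_ca HOST [PORT]
check_ca() {
  local host="$1" port="${2:-443}"
  # Fail the handshake if ca.pem doesn't verify the chain or the name doesn't match.
  if openssl s_client -connect "$host:$port" -servername "$host" \
    -CAfile ca.pem -verify_hostname "$host" -verify_return_error \
    </dev/null >/dev/null; then
    echo "ca.pem verifies $host"
  else
    echo "Couldn't verify $host with ca.pem" >&2
    return 1
  fi
}
```

For example, run `check_ca mcp.internal.example.com`. The check also fails if the connection itself fails, so read the OpenSSL error output to tell the two cases apart.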

<Tabs>
  <Tab title="Kubernetes">
    If your server values file already sets `server.trustedCA.configMapName`, add the certificate to that ConfigMap’s `ca.pem`. Otherwise, set that value to `cma-trusted-ca` and create the ConfigMap:

    ```bash
    kubectl -n cma-server create configmap cma-trusted-ca --from-file=ca.pem
    ```
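
    In the values file, the setting might look like this sketch, assuming that the dotted name maps to nested keys:

    ```yaml
    # Assumption: server.trustedCA.configMapName is written as nested keys.
    server:
      trustedCA:
        configMapName: cma-trusted-ca
    ```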
  </Tab>

  <Tab title="Docker Compose">
    If `.env` already sets `SSL_CERT_FILE`, add the certificate to the file that it names. Otherwise, mount the certificate in your server’s container:

    1. Put `ca.pem` beside `docker-compose.yml` and run `chmod go+r ca.pem`.
    2. In `docker-compose.yml`, uncomment the mount to `/etc/cma-server/ca.pem`. If the `cma-server` service has its own `volumes:` list, add the mount there too.
    3. In `.env`, set `SSL_CERT_FILE=/etc/cma-server/ca.pem`.
    4. In a terminal with no `ANTHROPIC_`, `CMA_`, `SSL_CERT_`, or proxy variables set, run `docker compose up -d --force-recreate cma-server`. Use the same `COMPOSE_FILE` value or `-f` options that started the stack.
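
    If you add the mount to the service’s own `volumes:` list in step 2, the entry might look like this sketch. The `./ca.pem` source path and the `:ro` option are assumptions, so match the commented mount in your `docker-compose.yml` if it differs.

    ```yaml
    services:
      cma-server:
        volumes:
          # Assumption: ca.pem is beside docker-compose.yml and is mounted read-only.
          - ./ca.pem:/etc/cma-server/ca.pem:ro
    ```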
  </Tab>
</Tabs>
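
On Docker Compose, you can check your terminal for the variables named in step 4 before you recreate the container. This sketch uses a hypothetical `conflicting_vars` helper and assumes that the proxy variables are `HTTP_PROXY`, `HTTPS_PROXY`, `ALL_PROXY`, and `NO_PROXY`, in uppercase or lowercase.

```bash
# Hypothetical helper. Reads NAME=value lines and prints only the matching names,
# so secret values don't appear on screen.
conflicting_vars() {
  # Assumption: these are the proxy variable names to look for.
  cut -d= -f1 |
    grep -E '^(ANTHROPIC_|CMA_|SSL_CERT_)|^(HTTPS?|ALL|NO)_PROXY$|^(https?|all|no)_proxy$' ||
    true # grep exits with 1 when nothing matches.
}

env | conflicting_vars
```

If the command prints any names, `unset` them or open a terminal that doesn’t set them. Docker Compose gives shell variables precedence over values in `.env`.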

### Allow a private hostname

List the MCP server by hostname when the name resolves to an address in `10.0.0.0/8`, `172.16.0.0/12`, or `192.168.0.0/16`.
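
To check whether an address falls in one of these ranges, you can use a sketch like the following. The `in_private_range` helper is hypothetical and assumes that its input is a valid dotted IPv4 address.

```bash
# Hypothetical helper. Assumes the argument is a valid dotted IPv4 address.
in_private_range() {
  case "$1" in
    10.*) return 0 ;;                                      # 10.0.0.0/8
    172.1[6-9].* | 172.2[0-9].* | 172.3[01].*) return 0 ;; # 172.16.0.0/12 spans 172.16 to 172.31
    192.168.*) return 0 ;;                                 # 192.168.0.0/16
    *) return 1 ;;
  esac
}

in_private_range 172.20.0.5 && echo yes || echo no # yes
in_private_range 172.32.0.5 && echo yes || echo no # no
```

Look up the addresses from your server’s network, for example with `dig +short mcp.internal.example.com A`, because DNS answers can differ between networks.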

<Warning>
  List a hostname as private only if you control its DNS records. Whoever controls them can point your server at other private addresses in your network.
</Warning>

Add the hostname to `mcp.allowed_hostnames` and, without a port, to `mcp.private_hostnames`:

```yaml
mcp:
  allowed_hostnames:
    - mcp.internal.example.com
  private_hostnames:
    - mcp.internal.example.com
```

Then, [apply the change](https://platform.claude.com/docs/en/managed-agents/self-hosted/configuration-reference#apply-a-change-to-the-settings-file).

### Allow a private IP address

Use an IP address when the MCP server’s address is outside those three ranges or you don’t control its DNS records. List the address only if you trust your other allowed MCP servers, because they can redirect requests to it.

Add the address to `mcp.allowed_hostnames`, apply the change, and use the address in the agent’s MCP server URL. The MCP server’s certificate must include the address.
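
As a minimal sketch, the entry might look like this. The address `100.64.0.10` is a placeholder.

```yaml
mcp:
  allowed_hostnames:
    # Placeholder address. Use the same address in the agent's MCP server URL.
    - 100.64.0.10
```

To check that the certificate includes the address, you can pass `-verify_ip 100.64.0.10` and `-verify_return_error` to `openssl s_client`.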

## Use OAuth credentials

If an MCP server uses OAuth, store its tokens in an `mcp_oauth` [vault credential](https://platform.claude.com/docs/en/managed-agents/vaults). Your server needs the following to store and refresh them:

* **Encrypted storage:** Your server refuses the credential unless it has an encryption key or a [secret manager](https://platform.claude.com/docs/en/managed-agents/self-hosted/agent-identity#secret-manager). The Kubernetes and Docker Compose installs set the encryption key.
* **Access to the token endpoint:** Add the token endpoint’s exact hostname to `mcp.allowed_hostnames`. Otherwise, your server can’t refresh the access token, and the agent loses access when the token expires.
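
For example, if the token endpoint is on a different host than the MCP server, list both hosts. In this sketch, both hostnames are placeholders.

```yaml
mcp:
  allowed_hostnames:
    # Placeholder MCP server host.
    - mcp.example.com
    # Placeholder host of the OAuth token endpoint.
    - auth.example.com
```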

## Considerations

* **Responses over 8 MiB are refused:** The model reads an error instead of the tool’s result.
* **Long results are shortened:** Your server stores up to 8 MiB of a result, but the model might read only part of it. To store less, lower `mcp.max_result_bytes` in the [MCP server settings](https://platform.claude.com/docs/en/managed-agents/self-hosted/configuration-reference#mcp-servers).
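
For example, this sketch lowers the stored size to 1 MiB. It assumes that the setting takes a whole number of bytes, and the 1 MiB value is only an illustration.

```yaml
mcp:
  # Assumption: the value is an integer byte count. 1 MiB = 1024 * 1024 bytes.
  max_result_bytes: 1048576
```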

## Next steps

<CardGroup cols={2}>
  <Card title="Authenticate with vaults" icon="lock" href="https://platform.claude.com/docs/en/managed-agents/vaults">
    Store the credentials that your MCP servers require.
  </Card>
</CardGroup>