---
title: Scheduled deployments for self-hosted Claude Managed Agents
url: https://platform.claude.com/docs/en/managed-agents/self-hosted/scheduled-deployments
description: Check that scheduled runs start on your server, see whose access they use, and stop the runs of someone who leaves.
---

<Note>
  To request access to self-hosted Claude Managed Agents, contact your Anthropic account team. If you belong to a Claude Console organization that already has access, [sign in to the Claude Console](https://platform.claude.com) and switch to that organization. Then reload this page.
</Note>

A scheduled deployment runs an agent at set times, so recurring work happens without anyone starting it. For each run, your self-hosted Claude Managed Agents server starts a new session.

## When to use scheduled deployments

Use scheduled deployments when you:

* Have work that repeats, such as a nightly report
* Want agents to run on a schedule without maintaining a scheduler of your own

If your own authorization service replaces the built-in roles, scheduled deployments aren’t available, and existing ones stop running without an alert. Have a scheduler such as cron [start each session](https://platform.claude.com/docs/en/managed-agents/self-hosted/call-the-api#start-a-session) instead.
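
The following minimal sketch shows one way to write the script that cron runs. The `start_session` helper, the script path, and the 02:00 schedule are hypothetical. The URL, headers, and body are parameters because their exact values come from your server's API setup.

```python
# Hypothetical crontab entry that runs this file every night at 02:00:
#   0 2 * * * /usr/bin/python3 /opt/agents/start_session.py
import json
import sys
import urllib.request


def start_session(url, headers, body, send=urllib.request.urlopen):
    """Hypothetical helper: POST the request and return a process exit code."""
    request = urllib.request.Request(
        url,
        data=json.dumps(body).encode("utf-8"),
        headers={**headers, "content-type": "application/json"},
        method="POST",
    )
    try:
        with send(request, timeout=30) as response:
            response.read()
    except OSError as error:  # Covers HTTP errors, connection errors, and timeouts.
        print(f"session did not start: {error}", file=sys.stderr)
        return 1
    return 0
```

End the script with `sys.exit(start_session(url, headers, body))`. It stays silent on success and exits with a nonzero code on failure, which gives your scheduler something to alert on.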

## Create a scheduled deployment

<Warning>
  Your server doesn’t archive the sessions of finished runs. On Kubernetes, each session keeps its own volume, which is 10 GiB unless you change `sandbox.workspace.size`. At 10 GiB, an hourly schedule adds 240 GiB a day until you [free the sessions’ volumes](https://platform.claude.com/docs/en/managed-agents/self-hosted/kubernetes#free-a-sessions-volume).
</Warning>
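
To estimate the storage for your own schedule, multiply runs per day by days by volume size. This sketch assumes that every run starts a session and that you free no volumes during the period. The `retained_gib` helper is hypothetical.

```python
def retained_gib(runs_per_day, days, volume_gib=10):
    """Hypothetical helper: volume capacity kept by finished runs, in GiB."""
    # Assumption: one volume per run, and none are freed during the period.
    return runs_per_day * days * volume_gib


print(retained_gib(24, 1))  # Hourly schedule, one day: 240
print(retained_gib(24, 7))  # Hourly schedule, one week: 1680
print(retained_gib(1, 30))  # Nightly schedule, 30 days: 300
```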

[Point your client at your server](https://platform.claude.com/docs/en/managed-agents/self-hosted/call-the-api#point-your-client-at-your-server) and then [create a scheduled deployment](https://platform.claude.com/docs/en/managed-agents/scheduled-deployments#create-a-scheduled-deployment) as you would on the hosted service. Your server accepts only user messages as initial events and only memory stores as resources. A scheduled deployment therefore can’t use a repository or an uploaded file.
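
If you move definitions over from the hosted service, a local check can flag the parts that your server doesn’t accept. In this sketch, the `unsupported_parts` helper is hypothetical, and the `type` field and its values are assumptions to confirm against the API reference.

```python
# Assumption: these type names stand in for the values in the API reference.
USER_MESSAGE = "user.message"
MEMORY_STORE = "memory_store"


def unsupported_parts(initial_events, resources):
    """Hypothetical helper: list events and resources the server wouldn't accept."""
    problems = [
        f"event: {event['type']}"
        for event in initial_events
        if event["type"] != USER_MESSAGE
    ]
    problems += [
        f"resource: {resource['type']}"
        for resource in resources
        if resource["type"] != MEMORY_STORE
    ]
    return problems


events = [{"type": USER_MESSAGE}]
resources = [{"type": MEMORY_STORE}, {"type": "file"}]
print(unsupported_parts(events, resources))  # ['resource: file']
```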

The credential that you create a scheduled deployment with determines what its runs can access:

* **A person’s sign-in:** Runs act as that person with the default access of the `user` role, even if the person is an administrator. If the runs need another person’s subagent, skill, or memory store, your server saves the scheduled deployment but refuses every run.
* **The server API key:** Runs have an administrator’s access, and they continue after you replace the key.
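
Because your server saves a scheduled deployment whose runs it then refuses, it can help to compare owners before you create one with a person’s sign-in. This sketch is a simplified model, not the server’s own check. The helper and names are hypothetical.

```python
def blocking_dependencies(creator, owners):
    """Hypothetical helper: list dependencies that would get every run refused.

    owners maps each subagent, skill, or memory store to the person who owns it.
    """
    # A person's sign-in runs with the user role, even for an administrator.
    return sorted(name for name, owner in owners.items() if owner != creator)


owners = {"report-skill": "alice", "team-memory": "bob"}
print(blocking_dependencies("alice", owners))  # ['team-memory']
```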

Only the creator can update a scheduled deployment, unpause it, or run it manually. An administrator can read, pause, or archive anyone’s scheduled deployment.
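
These management rules can be sketched as a single check. The `may_manage` helper and action names are hypothetical. The sketch covers only the two rules above.

```python
CREATOR_ONLY = {"update", "unpause", "run"}
ADMIN_ALLOWED = {"read", "pause", "archive"}


def may_manage(action, caller, creator, caller_is_admin):
    """Hypothetical helper: model who can act on a scheduled deployment."""
    if action in CREATOR_ONLY:
        return caller == creator
    if action in ADMIN_ALLOWED and caller_is_admin:
        return True
    raise ValueError(f"not covered by these rules: {action}")


print(may_manage("pause", "admin", "alice", True))  # True
print(may_manage("unpause", "admin", "alice", True))  # False
```

As the example shows, an administrator who pauses another person’s scheduled deployment needs that person to unpause it.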

## Check that runs start

When something that a schedule uses, such as a vault, is archived or missing, your server refuses the run and pauses the schedule. With the server API key, [list the runs that have errors](https://platform.claude.com/docs/en/managed-agents/scheduled-deployments#deployment-runs). Use each error to [fix a scheduled deployment that stops starting sessions](https://platform.claude.com/docs/en/managed-agents/self-hosted/troubleshooting#scheduled-runs-fail).

To get an alert when a scheduled run starts no session, first [send your server’s metrics](https://platform.claude.com/docs/en/managed-agents/self-hosted-data-and-access#where-the-log-traces-and-metrics-go) to Prometheus. Then, load the `CMAScheduledRunsMissed` rule from `monitoring/prometheus-alerts.yaml` in your release’s archive. When the alert fires, look for `deployment_id` in the server’s log to find the scheduled deployment.

A run counts as a success as soon as its session starts, even if a model call then fails. To confirm that the agent finished the work, read the session history.

## Stop the runs of someone who leaves

When a person leaves or loses their role, their scheduled deployments keep starting sessions in their name. To stop the runs permanently, follow these steps as an administrator:

1. In your identity provider, look up the person’s subject. It’s their `sub` claim unless you [set `subject_claim`](https://platform.claude.com/docs/en/managed-agents/self-hosted/configuration-reference#issuer-entries) to another claim.
2. [List scheduled deployments](https://platform.claude.com/docs/en/api/beta/deployments) with the percent-encoded subject in the `created_by_ids[]` query parameter. Send both the `managed-agents-2026-04-01` and `self-hosted-2026-12-01` betas. Otherwise, your server lists everyone’s scheduled deployments.
3. Check that each result names the person as its creator.
4. [Archive each scheduled deployment](https://platform.claude.com/docs/en/managed-agents/scheduled-deployments#managing-deployment-lifecycle) that the person created.

If the person also had the server API key, review the scheduled deployments created with that key. To list them, use `server` as the subject.
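
Step 2 can be sketched as follows. The helper, the server URL, and the subject are hypothetical, and the sketch ignores pagination.

```python
import urllib.request
from urllib.parse import quote

BETAS = "managed-agents-2026-04-01,self-hosted-2026-12-01"


def list_request(base_url, auth_headers, subject):
    """Hypothetical helper: build (but don't send) the filtered list request."""
    # safe="" also encodes "/", which quote() leaves alone by default.
    encoded = quote(subject, safe="")
    url = f"{base_url}/v1/deployments?created_by_ids[]={encoded}"
    headers = {
        **auth_headers,
        "anthropic-version": "2026-10-21",
        "anthropic-beta": BETAS,
    }
    return urllib.request.Request(url, headers=headers)


request = list_request("https://agents.example.com", {}, "idp|user-42")
print(request.full_url)
# https://agents.example.com/v1/deployments?created_by_ids[]=idp%7Cuser-42
```

Send the request with `urllib.request.urlopen`, and pass `server` as the subject to list the scheduled deployments created with the server API key.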

## Late and skipped runs

A run can start late or not at all in these situations:

| Situation | What happens |
| ----- | ----- |
| Every server is busy | The run waits up to 30 minutes so that people’s messages go first, and then it starts. A schedule that comes due several times during the wait runs once. |
| The run meets a temporary error, such as a rate limit | Your server retries every 2 minutes for up to an hour. A schedule that runs more often than hourly gets no retries. |
| Every server is down | After the outage, only the latest missed run starts, and only if it’s less than an hour late. |
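
The retry and outage rows of this table can be modeled as follows. This is a sketch of the documented behavior, not the server’s scheduler, and the helpers and times are hypothetical.

```python
from datetime import datetime, timedelta

HOUR = timedelta(hours=1)


def gets_retries(interval):
    """Hypothetical helper: schedules more frequent than hourly get no retries."""
    return interval >= HOUR


def run_after_outage(missed, recovered_at):
    """Hypothetical helper: return the one missed run that starts, or None."""
    if not missed:
        return None
    latest = max(missed)  # Earlier missed runs never start.
    return latest if recovered_at - latest < HOUR else None


recovered = datetime(2026, 1, 5, 3, 40)
hourly = [datetime(2026, 1, 5, hour) for hour in (1, 2, 3)]
nightly = [datetime(2026, 1, 5, 2)]

print(run_after_outage(hourly, recovered))  # 2026-01-05 03:00:00
print(run_after_outage(nightly, recovered))  # None
print(gets_retries(timedelta(minutes=15)))  # False
```

In this example, the nightly run is 100 minutes late when the servers recover, so it doesn’t start.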

To find skipped runs, search the server’s log for `skipped a deployment's scheduled runs`. If busy servers often delay runs, add a server or raise `scheduler.max_concurrent_turns`.

## Considerations

* **A run can stop to wait for a person:** A wait for approval can hold a worker for an hour. Give the agent tools that need no approval, and say in the run’s first message that nobody is there to answer questions.
* **Restoring a backup can restart schedules:** A restore undoes the pauses and archives made after the backup, so [pause the restored schedules](https://platform.claude.com/docs/en/managed-agents/self-hosted/restore-a-backup#schedules-and-workflows) before you start a server.

## Next steps

<CardGroup cols={2}>
  <Card title="Scheduled deployments" icon="arrows-clockwise" href="https://platform.claude.com/docs/en/managed-agents/scheduled-deployments">
    Write a schedule, set a budget on each run, and start a run manually.
  </Card>
</CardGroup>