---
title: Web tools for self-hosted Claude Managed Agents
url: https://platform.claude.com/docs/en/managed-agents/self-hosted/web-tools
description: Turn on web search and web fetch for your agents and limit which sites they can read.
---

<Note>
  To request access to self-hosted Claude Managed Agents, contact your Anthropic account team. If you belong to a Claude Console organization that already has access, [sign in to the Claude Console](https://platform.claude.com) and switch to that organization. Then reload this page.
</Note>

The `web_search` and `web_fetch` tools let agents search the web and read pages through your inference provider. On a self-hosted Claude Managed Agents server, both tools are off by default.

## When to use web tools

Use web tools when you:

* Want agents to research a topic or read current documentation
* Want agents to keep their web access after you move them from the hosted service

If search queries and URLs must stay under your control, give agents web access through your own [MCP server](https://platform.claude.com/docs/en/managed-agents/self-hosted/mcp-servers) instead.

## Turn on web tools

<Warning>
  Search queries and fetched URLs can contain text from a session. That text can reach the search service that your inference provider uses and the sites that an agent reads.
</Warning>

To make web tools available to your agents, follow these steps:

1. Check that your [inference provider supports the web tools](https://platform.claude.com/docs/en/managed-agents/self-hosted/inference-provider/feature-support#web-tools) that you need.

2. If you use a model gateway, ask its owner to confirm that it forwards the `web_search` and `web_fetch` tool definitions unchanged to a provider that runs them. If the gateway rejects the definitions, every turn fails for agents that use the default toolset.

3. In your [settings file](https://platform.claude.com/docs/en/managed-agents/self-hosted/configuration-reference#where-settings-go), turn on the tools:

   ```yaml
   web_tools:
     enabled: true
   ```

4. [Apply the change](https://platform.claude.com/docs/en/managed-agents/self-hosted/configuration-reference#apply-a-change-to-the-settings-file).

After you turn on web tools, each agent’s own [web search and web fetch restrictions](https://platform.claude.com/docs/en/managed-agents/tools-web-restrictions) determine what that agent can read, as on the hosted service.

## Limit what agents can read

To set limits for every agent on your server, add one or more of the following [web tool settings](https://platform.claude.com/docs/en/managed-agents/self-hosted/configuration-reference#web-tools-and-skills) and [apply the change](https://platform.claude.com/docs/en/managed-agents/self-hosted/configuration-reference#apply-a-change-to-the-settings-file). Adding any of them also turns on web tools.

| Setting | What it does |
| ----- | ----- |
| `web_tools.allowed_domains` | Limits agents to the domains that you list and their subdomains. |
| `web_tools.blocked_domains` | Blocks the domains that you list. You can’t combine it with `web_tools.allowed_domains`. |
| `web_tools.max_content_tokens` | Limits how many tokens of each fetched page the model reads. |
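
The following sketch shows how these settings might look in your settings file. It assumes that each dotted setting name nests under `web_tools` the same way `enabled` does, and that a domain setting takes a YAML list of domain names. The domains and the token limit are placeholders, so check the configuration reference for the exact format.

```yaml
web_tools:
  # Assumption: domains are a YAML list of names. These values are placeholders.
  allowed_domains:
    - example.com # Also covers subdomains, such as docs.example.com
    - example.org
  # Placeholder value: caps how many tokens of each fetched page the model reads.
  max_content_tokens: 10000
  # To block domains instead, replace allowed_domains with blocked_domains.
  # The two settings can't be combined.
  # blocked_domains:
  #   - example.net
```

The sketch leaves out `enabled: true` because adding any of these settings already turns on web tools.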

Your server [refuses to save an agent](https://platform.claude.com/docs/en/managed-agents/self-hosted/troubleshooting#web-tools-refused) that conflicts with these limits, such as one that lists a domain you don’t allow. If an existing agent conflicts, update it before you start sessions with it.
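
As a minimal sketch of such a conflict, the YAML below stands for your server settings.

```yaml
# Server settings
web_tools:
  allowed_domains:
    - example.com
```

Suppose an agent’s `web_fetch` entry lists both `example.com` and `example.org` in its own `allowed_domains`. `example.com` is on the server’s list, but `example.org` isn’t, so the agent conflicts with the limits.

In this case, you could resolve the conflict by removing `example.org` from the agent or by adding it to the server’s `web_tools.allowed_domains`.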

## Considerations

* **Domain lists don’t limit search queries:** Each query still goes to the search service, even if you set allowed or blocked domains.
* **Web tools run outside your sandboxes:** Your inference provider runs each search and fetch, so a sandbox’s network rules don’t apply to them.
* **Agents fetch only URLs from certain sources:** A URL must come from a user message, a custom tool result, a search result, or a fetched page. If a URL appears only in a system prompt, a file, or an MCP tool result, send it in a user message so that the agent can fetch it.
* **Each fetch adds a model request:** Your inference provider bills you for that request.

## Next steps

<CardGroup cols={2}>
  <Card title="Permission policies" icon="shield" href="https://platform.claude.com/docs/en/managed-agents/permission-policies">
    Require approval before an agent searches or fetches.
  </Card>
</CardGroup>
