---
title: Agent identity and credentials
url: https://platform.claude.com/docs/en/managed-agents/self-hosted/agent-identity
description: Have your self-hosted Claude Managed Agents server sign a short-lived token that names each agent, keep vault credentials in your secret manager, and keep secrets out of sandboxes with the egress gateway.
---

<Note>
  To request access to self-hosted Claude Managed Agents, contact your Anthropic account team. If you belong to a Claude Console organization that already has access, [sign in to the Claude Console](https://platform.claude.com) and switch to that organization. Then reload this page.
</Note>

This page shows how to let the systems outside your server trust an agent, and where to keep the credentials that your agents use:

* [Agent identity](https://platform.claude.com/docs/en/managed-agents/self-hosted/agent-identity#agent-identity): Let an MCP server or gateway give each agent its own access. The server signs a short-lived token that names the agent.
* [Secret manager](https://platform.claude.com/docs/en/managed-agents/self-hosted/agent-identity#secret-manager): Keep the secrets of vault credentials out of the server’s database. The server writes them to AWS Secrets Manager, Google Cloud Secret Manager, HashiCorp Vault, or Azure Key Vault.
* [Environment variable credentials](https://platform.claude.com/docs/en/managed-agents/self-hosted/agent-identity#environment-variable-credentials): Let an agent’s commands call a service while the sandbox holds only a placeholder. The egress gateway puts the real value into the agent’s requests.

## Agent identity

Your server can sign a short-lived JSON Web Token (JWT) that names an agent, and send it with that agent’s MCP calls. The receiver, an MCP server or gateway, checks the token against public keys that you publish, and can then give each agent its own access. Have the receiver [accept an agent’s tokens](https://platform.claude.com/docs/en/managed-agents/self-hosted/agent-identity#what-the-receiver-checks) before the agent [starts to send them](https://platform.claude.com/docs/en/managed-agents/self-hosted/agent-identity#send-the-token-to-an-mcp-server), or the agent’s calls can fail.

### Set up the issuer

Take care not to repeat steps 2 and 3 by accident. Repeating them can overwrite your signing key and publish a different one, and receivers then refuse the tokens that your servers sign.

1. **Choose the issuer URL.** You publish your public keys at this URL in step 3, and receivers fetch them from it. A static web host works. Don’t use your server’s address, because the server doesn’t serve the keys at the paths that receivers fetch. Use an `https://` URL with no path or trailing slash, on a hostname that you can keep.

2. **Create the signing key.** Run these commands at the top of the extracted archive:

   ```bash
   mkdir -m 700 agent-identity
   openssl genpkey -algorithm RSA -pkeyopt rsa_keygen_bits:2048 -out agent-identity/signing-key.pem
   ```

3. **Publish the public keys.** This command writes them to `issuer-files/.well-known/`. Serve `issuer-files` at the root of the issuer’s hostname, with the content type `application/json`.

   ```bash
   CMA_AGENT_IDENTITY__ISSUER=https://agents.example.com \
   CMA_AGENT_IDENTITY__KEY_FILE=./agent-identity/signing-key.pem \
     ./cma-server export-issuer -out issuer-files
   ```

4. **Give the server the key.**

   <Tabs>
     <Tab title="Docker Compose">
       1. If the archive has a `compose` directory, move the key’s directory into it: `mv agent-identity compose/agent-identity`.
       2. In `docker-compose.yml`, delete the `volumes: *server_mounts` line of the `cma-server` service, and uncomment the `volumes:` block below it. If you changed the `x-server-mounts` list, make the same change in that block, because the `cma-server` service no longer reads the list.
       3. In the directory that holds `agent-identity`, run `sudo chown -R root:root agent-identity`, unless you use Docker Desktop on macOS or rootless Docker.
     </Tab>

     <Tab title="Kubernetes">
       Run `kubectl -n cma-server create secret generic cma-agent-identity --from-file=agent-identity/signing-key.pem`. Then set `server.agentIdentity.secretName` to `cma-agent-identity` in the server chart’s values file.
     </Tab>
   </Tabs>

5. **Change the [settings file](https://platform.claude.com/docs/en/managed-agents/self-hosted/configuration-reference#where-settings-go).** List the receiver’s hostname in [`mcp.allowed_hostnames`](https://platform.claude.com/docs/en/managed-agents/self-hosted/mcp-servers#allow-an-mcp-server), and add this section:

   ```yaml
   agent_identity:
     issuer: https://agents.example.com
     key_file: /run/cma-server/agent-identity/signing-key.pem
     direct:
       audiences:
         - audience: https://mcp-gateway.example.com
           urls:
             - https://mcp-gateway.example.com
   ```

   Each `audience` names one receiver, as an `https://` URL. Its `urls` are the URL prefixes of the MCP servers that can receive a token for it.

6. **Restart the server.** In the Compose stack, run `docker compose up -d` from the Compose file’s directory rather than a plain restart.

   On Kubernetes, or after a change to the settings or key files alone, follow [Apply a change to the settings file](https://platform.claude.com/docs/en/managed-agents/self-hosted/configuration-reference#apply-a-change-to-the-settings-file) instead.
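
You can check steps 1 and 3 from any machine that reaches the issuer. This is a minimal sketch, assuming that `curl` is installed and that the key set is at its default path, `/.well-known/jwks.json`. The function names are hypothetical.

```bash
# Hypothetical helper: succeeds for an https:// URL with no path, trailing slash, query, or fragment.
valid_issuer_url() {
  case $1 in
    https://*/* | https://*\?* | https://*\#* | https://) return 1 ;;
    https://*) return 0 ;;
    *) return 1 ;;
  esac
}

# Hypothetical helper: fetches the key set and checks the status code and content type.
# Assumes the default key set path.
check_key_set() {
  valid_issuer_url "$1" || { echo "not a valid issuer URL: $1" >&2; return 1; }
  answer=$(curl -sS -o /dev/null -w '%{http_code} %{content_type}' "$1/.well-known/jwks.json") || return 1
  case $answer in
    "200 application/json"*) echo "key set is served" ;;
    *) echo "unexpected answer: $answer" >&2; return 1 ;;
  esac
}
```

For example, run `check_key_set https://agents.example.com`.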

To change the key later, keep to these rules:

* **A planned change:** Publish the new key, and wait until every receiver has it before your servers sign with it. Keep the old one published until its tokens expire (see [`published_key_files`](https://platform.claude.com/docs/en/managed-agents/self-hosted/configuration-reference#agent-identity)).
* **A leak:** Right away, publish a key set that holds only a new key, clear your web host’s cache, and [restart every server](https://platform.claude.com/docs/en/managed-agents/self-hosted/configuration-reference#apply-a-change-to-the-settings-file) with the new key. Keep the leaked key out of `published_key_files`, and check that each server logs the new key’s ID as `signing_key_id`.
* **Receivers after a leak:** Receivers accept the leaked key until they get the new key set, so have each receiver’s owner fetch or paste that set now. Have the owner confirm that every instance dropped the leaked key, and then revoke each session or credential issued for your tokens.
* **A rollback after a change or leak:** When you [roll back an upgrade](https://platform.claude.com/docs/en/managed-agents/self-hosted/roll-back), the old release starts from its old values files or Compose directory. If they hold or name an earlier key, first replace it with the key in use and its files. In that case, also match `published_key_files` to the settings in use, because the old list can return a leaked key to your key set.
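
Each of these rules depends on which key IDs your web host serves. This sketch looks for one `kid` in the published key set, assuming that `curl` is installed and that the set is at its default path. The function name is hypothetical.

```bash
# Hypothetical helper. Arguments: issuer URL, key ID.
# Exit code 0: the key is published. 1: it isn't. 2: the key set couldn't be fetched.
kid_published() {
  # Assumes the default key set path.
  keys=$(curl -fsS "$1/.well-known/jwks.json") || return 2
  # Drop whitespace so that compact and indented JSON match the same fixed string.
  printf '%s' "$keys" | tr -d ' \t\r\n' | grep -qF "\"kid\":\"$2\""
}
```

After a leak, look for exit code `0` with the new key’s ID and `1` with the leaked key’s ID. The check shows only what your web host serves, not what a receiver has cached.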

With [workload authorization grants](https://platform.claude.com/docs/en/managed-agents/self-hosted/workload-authorization-grants), each authorization server counts as a receiver in a planned key change or leak. So does the client registration for each [`client_id` setting](https://platform.claude.com/docs/en/managed-agents/self-hosted/configuration-reference#workload-authorization-grant-settings). Send every authorization server’s administrator each key set that you publish. For a leak, see [If the signing key leaks](https://platform.claude.com/docs/en/managed-agents/self-hosted/workload-authorization-grants#if-the-signing-key-leaks).

To keep the private key out of files, use `key_secret` (your [secret manager](https://platform.claude.com/docs/en/managed-agents/self-hosted/agent-identity#secret-manager)) or `kms_key` (AWS KMS or Google Cloud KMS). [Configuration reference](https://platform.claude.com/docs/en/managed-agents/self-hosted/configuration-reference#agent-identity) describes both settings.

### Send the token to an MCP server

Whoever holds a token can act as the agent at its audience until the token expires. So send tokens only to MCP servers whose operator you trust. The `urls` in step 5 of [Set up the issuer](https://platform.claude.com/docs/en/managed-agents/self-hosted/agent-identity#set-up-the-issuer) limit where your server sends a token.

[MCP connector](https://platform.claude.com/docs/en/managed-agents/mcp-connector) describes the fields of an agent’s MCP server entry. Add an `auth` field to that entry:

```yaml
mcp_servers:
  - type: url
    name: tickets
    url: https://mcp-gateway.example.com/tickets
    auth:
      type: agent_token
      audience: https://mcp-gateway.example.com
```

For each tool listing or tool call, your server signs a new token. It sends the token as `Authorization: Bearer <token>` in place of a vault credential.

To send both the token and a [vault credential](https://platform.claude.com/docs/en/managed-agents/vaults), replace the `auth` field with an `agent_token_header` field:

```yaml
mcp_servers:
  - type: url
    name: tickets
    url: https://mcp-gateway.example.com/tickets
    agent_token_header:
      audience: https://mcp-gateway.example.com
```

The vault credential goes in the `Authorization` header, as it does for an entry with neither field. The token goes in an `Agent-Identity-Token` header, with no `Bearer` prefix.
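
The two fields put the token in different headers, so a receiver has to know which one to read. This sketch picks the token out of raw request headers, assuming one `Name: value` header per line. The function name is hypothetical.

```bash
# Hypothetical helper. Reads request headers on stdin and prints the agent token.
# Argument: the field that the MCP server entry uses, auth or agent_token_header.
# Assumes a space after each header name's colon.
agent_token_from_headers() {
  tr -d '\r' | awk -v field="$1" '
    { name = tolower($1) }  # header names are case-insensitive
    field == "auth" && name == "authorization:" && tolower($2) == "bearer" { print $3 }
    field == "agent_token_header" && name == "agent-identity-token:" { print $2 }'
}
```

With `agent_token_header`, the function ignores `Authorization`, because that header holds the vault credential.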

With either field, your Managed Agents server doesn’t give the token to the model or to the worker that runs the agent’s shell and file tools. If the MCP server repeats the token in an answer, your Managed Agents server replaces it with `[agent token removed]`. This replacement has two limits:

* **The token:** The replacement covers only a simple echo of the token, such as in an MCP tool’s error message. An MCP server can still write the token into a tool result cut into pieces or encoded another way. The model reads that result, and so can anyone who can read the session’s events, including the worker.
* **Vault secrets:** A secret stored in a vault isn’t removed from a tool result, even for a simple echo.
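
A small model shows why an encoded token gets through. This sketch assumes a plain literal match, which is an illustration and not your server’s implementation. The function name and the token value are hypothetical.

```bash
# Hypothetical model of a literal replacement. Reads text on stdin. Argument: the token.
redact_literal() {
  [ -n "$1" ] || return 2
  TOKEN=$1 awk '{
    out = ""; rest = $0; t = ENVIRON["TOKEN"]
    while ((i = index(rest, t)) > 0) {
      out = out substr(rest, 1, i - 1) "[agent token removed]"
      rest = substr(rest, i + length(t))
    }
    print out rest
  }'
}

token=aaa.bbb.ccc   # hypothetical token

# A simple echo is replaced. Prints: bad token [agent token removed]
printf 'bad token %s\n' "$token" | redact_literal "$token"

# The Base64 form doesn't match, so it passes through. Prints: YWFhLmJiYi5jY2M=
printf '%s' "$token" | base64 | redact_literal "$token"
```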

The SDK doesn’t have the `auth` and `agent_token_header` fields. In SDK code, add the field to the MCP server entry as an extra field, or send the request as plain JSON.

These pages show how to send extra fields:

[Python SDK](https://platform.claude.com/docs/en/cli-sdks-libraries/sdks/python#undocumented-request-params) · [TypeScript SDK](https://platform.claude.com/docs/en/cli-sdks-libraries/sdks/typescript#undocumented-request-params) · [Go SDK](https://platform.claude.com/docs/en/cli-sdks-libraries/sdks/go#request-fields) · [Java SDK](https://platform.claude.com/docs/en/cli-sdks-libraries/sdks/java#undocumented-parameters) · [PHP SDK](https://platform.claude.com/docs/en/cli-sdks-libraries/sdks/php#undocumented-request-parameters) · [Ruby SDK](https://platform.claude.com/docs/en/cli-sdks-libraries/sdks/ruby#undocumented-request-params)

Some of those pages show extra fields only at the top level of a request, not inside a list entry. In that case, make `mcp_servers` itself the extra field. Send the whole list that way, with `auth` or `agent_token_header` in its entry.
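
As plain JSON, the list has the same fields as the YAML entry with `auth`. This sketch prints only the `mcp_servers` part of a request and leaves out the agent’s other fields. The function name is hypothetical.

```bash
# Hypothetical helper. Arguments: entry name, MCP server URL, audience.
# Assumes that the arguments need no JSON escaping.
mcp_servers_json() {
  cat <<EOF
{
  "mcp_servers": [
    {
      "type": "url",
      "name": "$1",
      "url": "$2",
      "auth": {"type": "agent_token", "audience": "$3"}
    }
  ]
}
EOF
}
```

For example, run `mcp_servers_json tickets https://mcp-gateway.example.com/tickets https://mcp-gateway.example.com`.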

To stop an agent’s tokens, remove the entry from the agent, or archive the agent. A token already sent stays valid until its `exp`, at most 5 minutes by default.

### What the receiver checks

Have the receiver accept a request only if all of these hold:

* The signature verifies under a key in your key set, `<issuer>/.well-known/jwks.json`. The right key is the one whose ID matches `kid` in the token’s header. For an RSA key, the algorithm is `RS256`.
* `iss` equals your issuer URL, and `aud` equals the receiver’s audience.
* `exp` is in the future, and `iat` is not in the future.
* `typ` in the token’s header is `agent+jwt`, and `token_use` is `agent`.
* An access rule allows `agent_id`, because any agent’s author can ask for a token for the receiver’s audience. Subagents need rules for their own IDs.

If your server sets [`jwks_uri`](https://platform.claude.com/docs/en/managed-agents/self-hosted/configuration-reference#agent-identity), the key set is at that URL instead.
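
To debug a refused token, you can repeat these checks by hand. This is a minimal sketch for an RSA key, not code for a receiver, which should use a JWT library. It assumes flat JSON claims and a single string in `aud`. It also takes the public key as a PEM file instead of finding it by `kid` in the key set. The function names are hypothetical.

```bash
# Decodes one Base64url segment by restoring the standard alphabet and the padding.
b64url_decode() {
  segment=$(printf '%s' "$1" | tr '_-' '/+')
  case $(( ${#segment} % 4 )) in
    2) segment="$segment==" ;;
    3) segment="$segment=" ;;
  esac
  printf '%s' "$segment" | base64 -d
}

# Prints one string or number field. Assumes flat, one-line JSON and values without spaces.
json_field() {
  printf '%s\n' "$2" | sed -n "s/.*\"$1\"[[:space:]]*:[[:space:]]*\"\{0,1\}\([^\",}[:space:]]*\).*/\1/p"
}

# Arguments: token, public key in PEM form. Verifies the RS256 signature over "header.payload".
verify_rs256() {
  sig_file=$(mktemp)
  b64url_decode "${1##*.}" > "$sig_file"
  if printf '%s' "${1%.*}" | openssl dgst -sha256 -verify "$2" -signature "$sig_file" >/dev/null 2>&1
  then rc=0; else rc=1; fi
  rm -f "$sig_file"
  return "$rc"
}

# Arguments: token, issuer, audience, space-separated list of allowed agent IDs.
check_claims() {
  header=$(b64url_decode "${1%%.*}")
  rest=${1#*.}
  payload=$(b64url_decode "${rest%%.*}")
  now=$(date +%s)
  exp=$(json_field exp "$payload")
  iat=$(json_field iat "$payload")
  agent=$(json_field agent_id "$payload")
  [ "$(json_field alg "$header")" = RS256 ] &&
    [ "$(json_field typ "$header")" = agent+jwt ] &&
    [ "$(json_field iss "$payload")" = "$2" ] &&
    [ "$(json_field aud "$payload")" = "$3" ] &&
    [ "$(json_field token_use "$payload")" = agent ] &&
    [ -n "$exp" ] && [ "$exp" -gt "$now" ] &&
    [ -n "$iat" ] && [ "$iat" -le "$now" ] &&
    [ -n "$agent" ] &&
    case " $4 " in *" $agent "*) true ;; *) false ;; esac
}
```

A token is acceptable only if both `verify_rs256` and `check_claims` succeed. To get the PEM file from the signing key, run `openssl pkey -in agent-identity/signing-key.pem -pubout -out public.pem`.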

Then apply these rules:

* Base each agent’s access rules on the `agent_id` claim, the agent’s ID in the API.
* Accept a repeated `jti`, because one listing or call can take several requests with the same token.
* Have a gateway call each tool with its own credential, and never pass the token on.

With [single sign-on](https://platform.claude.com/docs/en/managed-agents/self-hosted/configure#single-sign-on), the token of a tool call can also name the caller that created the session, in the `actor_sub` and `actor_iss` claims. `actor_sub` doesn’t mean that the caller approved the call. The model chooses each call.

Some tokens can lack `actor_sub`, such as these:

* The token of a tool listing
* The token of a subagent’s call
* Every token of a session that the server API key created

If a rule depends on the caller, refuse a tool call that has no `actor_sub`.
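
One way to combine these rules is a table that denies by default. In this sketch, the function name, the tool names, and the caller’s issuer and subject are hypothetical, and the token’s signature and claims are assumed to be checked already.

```bash
# Hypothetical access rule. Arguments: agent_id, tool, actor_iss, actor_sub (the last two can be empty).
allow_call() {
  agent_id=$1 tool=$2 actor_iss=${3:-} actor_sub=${4:-}
  case "$agent_id:$tool" in
    # Depends on the agent only.
    agent_011CYm1BLqPXpQRk5khsSXrs:search_tickets) return 0 ;;
    # Depends on the caller too, so a token with no actor_sub fails.
    agent_011CYm1BLqPXpQRk5khsSXrs:close_ticket)
      [ "$actor_iss" = https://sso.example.com ] && [ "$actor_sub" = user-123 ] ;;
    # Every other agent, including a subagent with no rule of its own.
    *) return 1 ;;
  esac
}
```

The rule compares `actor_iss` together with `actor_sub`, because a subject is unique only within its issuer.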

### Test the MCP gateway

The `check-gateway` command sends valid and invalid tokens to an MCP gateway. Give the command a settings file of its own, here `check-gateway.yaml`:

1. Copy into the file only the `mcp` and `agent_identity` sections of the server’s settings, and `limits.mcp_call_timeout` if the server sets it.
2. In the copy, change `key_file` to the key’s path on the machine where you run the command, such as `./agent-identity/signing-key.pem`. If you moved the directory into `compose`, that’s `./compose/agent-identity/signing-key.pem`.
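
With the example values from [Set up the issuer](https://platform.claude.com/docs/en/managed-agents/self-hosted/agent-identity#set-up-the-issuer), the file could look like this sketch. It assumes that `mcp.allowed_hostnames` is a YAML list and that your `mcp` section has no other settings, so copy your server’s real section instead of this one.

```yaml
mcp:
  allowed_hostnames:              # assumed list form; copy your server's section
    - mcp-gateway.example.com
agent_identity:
  issuer: https://agents.example.com
  key_file: ./agent-identity/signing-key.pem   # the path on this machine
  direct:
    audiences:
      - audience: https://mcp-gateway.example.com
        urls:
          - https://mcp-gateway.example.com
```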

For `-agent`, give the ID of an agent that the gateway allows. If root owns the key, use `sudo`.

```bash
./cma-server check-gateway -config check-gateway.yaml -agent agent_011CYm1BLqPXpQRk5khsSXrs \
  -url https://mcp-gateway.example.com/tickets
```

The command prints one line for each request that it sends, with the gateway’s answer. A run that passes then prints a line that starts with `check-gateway: PASS`, and exits with code `0`. A run that fails says what went wrong, on a line that starts with `check-gateway:`, and exits with code `1`.

#### Test the `Agent-Identity-Token` header

Each run tests one header, `Authorization` by default. To test `Agent-Identity-Token` instead, add `-agent-token-header`.

The command sends no [vault credential](https://platform.claude.com/docs/en/managed-agents/vaults). If a receiver requires that credential to list tools, the command always fails, so test that receiver in a session instead. Neither the command nor a session shows whether the receiver rejects a vault credential that arrives without a token, so have the receiver’s owner confirm that it does.
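
To see which header a gateway handles correctly, you can run the command once for each header and read its exit code. The function name and the `CMA_SERVER` variable in this sketch are hypothetical.

```bash
# Hypothetical variable: the path of the server binary.
CMA_SERVER=${CMA_SERVER:-./cma-server}

# Hypothetical helper. Arguments: agent ID, MCP server URL.
# Prints one result per header, and sends the command's own output to stderr.
report_gateway_headers() {
  for header in Authorization Agent-Identity-Token; do
    flag=
    if [ "$header" = Agent-Identity-Token ]; then flag=-agent-token-header; fi
    # $flag is unquoted on purpose, so that an empty value adds no argument.
    if "$CMA_SERVER" check-gateway -config check-gateway.yaml -agent "$1" -url "$2" $flag >&2
    then echo "$header: pass"
    else echo "$header: fail"
    fi
  done
}
```

A gateway has to pass only for the header that your agents’ entries use.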

## Secret manager

By default, the server stores the secrets of [vault credentials](https://platform.claude.com/docs/en/managed-agents/vaults) in its database. With a `secret_store` section, the server writes each new vault credential’s secret to your secret manager, under a name prefix that you reserve for it. The database keeps only a reference.

Add the block for your secret manager to the [settings file](https://platform.claude.com/docs/en/managed-agents/self-hosted/configuration-reference#where-settings-go):

<Tabs>
  <Tab title="AWS Secrets Manager">
    ```yaml
    secret_store:
      type: aws_secrets_manager
      region: us-east-1
      prefix: cma-server/prod/
    ```
  </Tab>

  <Tab title="Google Cloud Secret Manager">
    ```yaml
    secret_store:
      type: gcp_secret_manager
      project: my-project        # the project ID, not its number
      prefix: cma-server-prod--
    ```
  </Tab>

  <Tab title="Azure Key Vault">
    ```yaml
    secret_store:
      type: azure_key_vault
      vault_url: https://my-vault.vault.azure.net
      prefix: cma-server-prod--
    ```
  </Tab>

  <Tab title="HashiCorp Vault">
    ```yaml
    secret_store:
      type: hashicorp_vault
      address: https://vault.internal:8200
      prefix: cma-server/prod/
      approle:
        role_id: <role-id>
        secret_id_file: /run/vault/secret-id
      #kubernetes: { role: cma-server }
      #token_file: /run/vault/token
    ```

    Set exactly one of the three login methods:

    * **`approle`:** Use it with Docker Compose, on a host, or with the server Helm chart. The server logs in with a role ID, and with a secret ID that it reads from a file.
    * **`kubernetes`:** Use it only on a Kubernetes install of your own, whose server pod has a service account token. The server logs in with that token. The server Helm chart gives the server’s pods no such token, so this method doesn’t work with the chart.
    * **`token_file`:** Use it for any other Vault login method. Run Vault Agent beside the server, and have it write its token to this file.

    With the server Helm chart, give the server the secret ID in a Secret:

    1. Put the secret ID in a Secret in the server’s namespace, and name that Secret in the chart’s `server.extensionFiles.secretName`.
    2. Set `approle.secret_id_file` to the secret ID’s path. The chart mounts each key of that Secret as a file under `/run/cma-server/extension-files/`, so a key named `secret-id` is at `/run/cma-server/extension-files/secret-id`.

    For the `kubernetes` method, bind the Vault Kubernetes role to the server’s namespace and service account, not to the sandboxes’ namespace, `cma`.
  </Tab>
</Tabs>
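
For HashiCorp Vault’s `approle` method with the server Helm chart, the Secret could be created as in this sketch. It assumes that the server’s namespace is `cma-server`, and the function name is hypothetical.

```bash
# Hypothetical helper. Arguments: a name for the Secret, the local file that holds the secret ID.
# Assumes the namespace cma-server. Prints the path to use for approle.secret_id_file.
create_secret_id_secret() {
  kubectl -n cma-server create secret generic "$1" --from-file=secret-id="$2" >&2 &&
    echo /run/cma-server/extension-files/secret-id
}
```

Set `server.extensionFiles.secretName` to the name that you passed as the first argument.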

### Grant access

Give the server one identity, and confine it to the prefix. The `iam/` directory of the archive has a file for each secret manager:

* **AWS Secrets Manager:** Replace the placeholders in `aws-secrets-manager-policy.json`, and attach the policy to the identity that the server runs as.
* **Google Cloud Secret Manager:** Run the commands in the comments of `gcp-secret-manager-role.yaml`.
* **Azure Key Vault:** An Azure role covers a whole key vault, not a prefix. So give the deployment a key vault of its own, one that uses Azure role-based access control. Replace `SUBSCRIPTION_ID` in `azure-key-vault-role.json`, and create a custom role from it. Assign the role on the key vault to the identity that the server runs as.
* **HashiCorp Vault:** Replace the placeholders in `hashicorp-vault-policy.hcl`, and attach the policy to the identity that the server runs as.

The server authenticates to AWS and Google Cloud as it does for inference. It authenticates to Azure Key Vault with Microsoft Entra ID, as it does for [Microsoft Foundry](https://platform.claude.com/docs/en/managed-agents/self-hosted/inference-provider#microsoft-foundry).
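
For Azure Key Vault, the grant could be scripted with the Azure CLI as in this sketch. It assumes that you run it at the top of the archive, that the server’s identity is a service principal or managed identity, and that you pass the role name from the JSON file. The function name is hypothetical.

```bash
# Hypothetical helper.
# Arguments: subscription ID, key vault resource ID, object ID of the server's identity, role name.
grant_key_vault_access() {
  role_file=$(mktemp)
  # Fill in the placeholder, create the custom role, and assign it on the key vault only.
  # Assumes that the identity is a service principal or managed identity.
  if sed "s/SUBSCRIPTION_ID/$1/g" iam/azure-key-vault-role.json > "$role_file" &&
    az role definition create --role-definition "@$role_file" &&
    az role assignment create --assignee-object-id "$3" \
      --assignee-principal-type ServicePrincipal --role "$4" --scope "$2"
  then rc=0; else rc=1; fi
  rm -f "$role_file"
  return "$rc"
}
```

A new custom role can take a short time to become available. If only the assignment fails, run that `az` command again.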

### Check the setup

Run `validate-store` before the first start and after any policy change. It creates, reads, and deletes a test secret under the prefix, without starting the server. Run the command where the server runs, with the server’s environment:

* **Docker Compose:** Run it in the server’s container. On Arm, replace `linux_amd64` in this command with `linux_arm64`:

  ```bash
  docker compose exec cma-server /opt/cma-server/bin/linux_amd64/cma-server validate-store -config /etc/cma-server/config.yaml
  ```

* **On a host:**

  ```bash
  ./cma-server validate-store -config /etc/cma-server/config.yaml
  ```

* **Kubernetes:** Run the same command as a Job under the server’s service account.

A run that passes ends with a line that says `pass`, and exits with code `0`.

With Azure Key Vault, run this check against your key vault before you rely on it.
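
In a script for the Compose stack, you can pick the binary’s directory from the machine’s architecture. This sketch assumes that the container has the same architecture as the machine that runs the script. The function names are hypothetical.

```bash
# Hypothetical helper: maps the output of uname -m to the binary's directory.
server_platform() {
  case $1 in
    x86_64 | amd64) echo linux_amd64 ;;
    aarch64 | arm64) echo linux_arm64 ;;
    *) echo "unknown architecture: $1" >&2; return 1 ;;
  esac
}

# Hypothetical helper: returns the exit code of validate-store.
# Assumes that the container's architecture matches the host's.
validate_store_in_compose() {
  platform=$(server_platform "$(uname -m)") || return 2
  # -T turns off the pseudo-terminal, which a script may not have.
  docker compose exec -T cma-server "/opt/cma-server/bin/$platform/cma-server" \
    validate-store -config /etc/cma-server/config.yaml
}
```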

### Secret manager limits

* **Choose the settings once.** After any of these changes, the server no longer finds the secrets that it wrote before the change:

  * You remove the `secret_store` section.
  * You change `type`, `prefix`, `region`, `project`, `vault_url`, `mount`, or `namespace`. The last two are optional HashiCorp Vault settings.
  * You point `address` at another Vault.

  The server finds those secrets again only when you restore the old values.

* **One identity reads the whole prefix.** If two groups must not be able to reach each other’s credentials, give each group its own deployment. Each deployment needs its own prefix or key vault and its own identity.
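
Before you apply a new settings file, you can compare the values that the first limit names. This sketch assumes a top-level `secret_store` section with two-space indentation, and it reads only the two files that you give it. The function names are hypothetical.

```bash
# Hypothetical helper: prints the settings that locate the stored secrets.
# Assumes a top-level secret_store section with two-space indentation.
store_location() {
  awk '
    /^secret_store:/ { inside = 1; next }
    /^[^ #]/ { inside = 0 }   # the next top-level key ends the section
    inside && /^  (type|prefix|region|project|vault_url|mount|namespace|address):/ { print $1, $2 }
  ' "$1" | sort
}

# Hypothetical helper. Arguments: the settings file in use, the new settings file.
store_unchanged() {
  [ "$(store_location "$1")" = "$(store_location "$2")" ]
}
```

The check also fails when a new `address` points at the same Vault, so review that case by hand.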

## Environment variable credentials

With an [environment variable credential](https://platform.claude.com/docs/en/managed-agents/vaults#add-a-credential), an agent’s commands can call a service while the sandbox holds only a placeholder for the secret. The egress gateway puts the real value into requests to the hosts that the credential lists.

The gateway, `cma-egress`, is a proxy in the release archive that stands between your sandboxes and the internet. It is off by default, and your server accepts these credentials only with the gateway on.

With the gateway on, two limits apply to your sandboxes:

* Sandboxes reach the internet only through the gateway.
* The gateway connects only to the hosts that you list in the server’s `egress.allowed_hostnames` setting.

List exact public hostnames, with no wildcards. Include every host that your agents’ commands download from.
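
A quick syntax check can catch wildcards and URLs in your list. This sketch approximates the rule with a pattern and isn’t your server’s validation. It can’t tell whether a host is public. The function name is hypothetical.

```bash
# Hypothetical helper. Argument: a comma-separated list of hosts.
# Prints each entry that isn't a plain dotted hostname with an optional port, and prints nothing if all are.
bad_hostnames() {
  label='[a-z0-9]([a-z0-9-]*[a-z0-9])?'
  printf '%s\n' "$1" | tr ',' '\n' | grep -Evi "^$label(\.$label)+(:[0-9]+)?\$" || true
}
```

For example, `bad_hostnames 'api.github.com,*.github.com'` prints `*.github.com`.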

If you built your own sandbox image, start the worker through `cma-with-egress`, as [Build your own sandbox image](https://platform.claude.com/docs/en/managed-agents/self-hosted/call-the-api#what-an-image-of-your-own-needs) shows.

### Turn on the gateway in the Compose stack

From the directory that holds `docker-compose.yml`, add two lines to `.env`. The first lists the hosts that the gateway connects to, with commas between them. The second loads the gateway’s Compose file. Then start the stack:

```bash
echo 'CMA_EGRESS__ALLOWED_HOSTNAMES=api.github.com' >> .env
echo 'COMPOSE_FILE=docker-compose.yml:docker-compose.egress.yml' >> .env
docker compose up --build -d
```

If you use another Compose file too, add it to the `COMPOSE_FILE` line. A `COMPOSE_FILE` variable in your shell overrides the one in `.env`, so unset the shell’s variable.

The gateway’s file sets the server’s other `egress` settings, so don’t add an `egress` section to `compose.config.yaml`.
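
These conditions can be checked before you start the stack. This sketch assumes that `.env` and `compose.config.yaml` are both in the current directory, and the function name is hypothetical.

```bash
# Hypothetical helper: prints each problem that it finds, and fails if there is one.
# Assumes that .env and compose.config.yaml are in the current directory.
egress_preflight() {
  rc=0
  if [ -n "${COMPOSE_FILE+set}" ]; then
    echo "unset COMPOSE_FILE in your shell"; rc=1
  fi
  if ! grep -qs '^COMPOSE_FILE=.*docker-compose\.egress\.yml' .env; then
    echo ".env doesn't load docker-compose.egress.yml"; rc=1
  fi
  if ! grep -qs '^CMA_EGRESS__ALLOWED_HOSTNAMES=.' .env; then
    echo ".env lists no hosts"; rc=1
  fi
  if grep -qs '^egress:' compose.config.yaml; then
    echo "remove the egress section from compose.config.yaml"; rc=1
  fi
  return "$rc"
}
```

For example, run `egress_preflight && docker compose up --build -d`.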

### Turn on the gateway on Kubernetes

These steps start from the deployment in [Deploy on Kubernetes](https://platform.claude.com/docs/en/managed-agents/self-hosted/kubernetes). They use that page’s `REGISTRY`, `TAG`, and `PLATFORM` variables and its two values files. Run the commands from the top directory of the installed release’s archive, with OpenSSL 3.0 or later.

#### Prepare the cluster

In these cases, prepare your cluster first:

* **You use Azure Kubernetes Service (AKS):** Meet the [AKS requirements for `gateway` mode](https://platform.claude.com/docs/en/managed-agents/self-hosted/kubernetes#other-clusters).
* **You use node-level DNS:** Turn it off on sandbox nodes, because sandboxes that can reach it fail their [startup checks](https://platform.claude.com/docs/en/managed-agents/self-hosted/kubernetes#startup-checks).
* **Your own network policies allow cluster DNS:** [Exclude sandboxes from those policies](https://platform.claude.com/docs/en/managed-agents/self-hosted/kubernetes#cluster-dns).

#### Check your server’s ports

The server chart’s upgrade in these steps also adds a network policy over the servers’ pods. Check two of the ports that it covers before you start:

* **Port 9464, the metrics port:** The policy closes it. If Prometheus scrapes that port, set `server.telemetry.prometheus.scraper.namespace` in `cma-server-values.yaml` to the namespace that Prometheus runs in.
* **Port 8400, the API’s port:** The policy admits every source. If a policy of your own limits who reaches port 8400, that limit stops working. Network policies add up, so a connection gets through if any one policy admits it.

To keep your own limit on port 8400, add `egressGateway.ownAPIPortPolicy: true` when you edit `cma-server-values.yaml` in step 4 of [Install the egress gateway](https://platform.claude.com/docs/en/managed-agents/self-hosted/agent-identity#install-the-gateway). Your policies must then allow these sources on that port:

* Your clients or load balancer
* Sandboxes and the dispatcher in the `cma` namespace
* Pods labeled `anthropic.com/role: environment` in the `cma-server` namespace

With that setting, allow any Prometheus scraper on port 9464 in your own policies instead of setting `scraper.namespace`.
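
A policy of your own could look like this sketch. The policy name, the client CIDR, and the `monitoring` namespace are hypothetical. It assumes that the servers’ pods carry the label `anthropic.com/role: server`, and it admits the whole `cma` namespace, which is wider than sandboxes and the dispatcher.

```yaml
apiVersion: networking.k8s.io/v1
kind: NetworkPolicy
metadata:
  name: cma-server-own-ports          # hypothetical name
  namespace: cma-server
spec:
  podSelector:
    matchLabels:
      anthropic.com/role: server      # assumed pod label; check it on your pods
  policyTypes:
    - Ingress
  ingress:
    - ports:
        - protocol: TCP
          port: 8400
      from:
        - ipBlock:
            cidr: 10.0.0.0/24         # hypothetical: your clients or load balancer
        - namespaceSelector:
            matchLabels:
              kubernetes.io/metadata.name: cma
        - podSelector:                # pods in the policy's own namespace
            matchLabels:
              anthropic.com/role: environment
    - ports:
        - protocol: TCP
          port: 9464
      from:
        - namespaceSelector:
            matchLabels:
              kubernetes.io/metadata.name: monitoring   # hypothetical: where Prometheus runs
```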

#### Install the egress gateway

If a tool such as Argo CD manages your deployment, turn off its automated sync, or it can undo your changes and restart what you stop. Leave it off until everything runs again and the tool’s source matches what you deployed.

To install the egress gateway, follow these steps:

<Steps>
  <Step title="Build and push the gateway’s image">
    ```bash
    docker buildx build --platform "$PLATFORM" -f kubernetes/egress/Dockerfile -t "$REGISTRY/cma-egress:$TAG" --push .
    ```
  </Step>

  <Step title="Create the certificate authority and the gateway key">
    ```bash
    (umask 077 && openssl req -x509 -newkey ec -pkeyopt ec_paramgen_curve:P-384 -pkeyopt ec_param_enc:named_curve -nodes -days 825 \
      -subj "/CN=cma-server egress gateway" \
      -addext "basicConstraints=critical,CA:TRUE,pathlen:0" \
      -addext "keyUsage=critical,keyCertSign,cRLSign" \
      -addext "subjectKeyIdentifier=hash" \
      -keyout egress-ca.key -out egress-ca.crt)
    kubectl -n cma create secret tls cma-egress-ca --cert=egress-ca.crt --key=egress-ca.key
    kubectl -n cma-server create configmap cma-egress-ca --from-file=ca.crt=egress-ca.crt
    GATEWAY_KEY=$(openssl rand -hex 32)
    printf %s "$GATEWAY_KEY" | kubectl -n cma create secret generic cma-egress-gateway-key --from-file=gateway-key=/dev/stdin
    printf %s "$GATEWAY_KEY" | kubectl -n cma-server create secret generic cma-egress-gateway-key --from-file=gateway-key=/dev/stdin
    unset GATEWAY_KEY
    ```

    Then delete `egress-ca.key`, the certificate authority’s private key. Anyone who holds it can impersonate any website to your sandboxes. The certificate is valid for 825 days. See [Renew the certificate](https://platform.claude.com/docs/en/managed-agents/self-hosted/agent-identity#renew-the-certificate).
  </Step>

  <Step title="Remove the sandboxes of earlier sessions">
    <Warning>
      This step permanently deletes the `/workspace` files of every session in the environment, including finished ones. First, [copy the files that you need](https://platform.claude.com/docs/en/managed-agents/self-hosted/restore-a-backup#copy-files).
    </Warning>

    If the environment has run no sessions, skip this step. Sandboxes from before the change can’t start their workers afterward, so delete them all:

    ```bash
    kubectl -n cma scale deployment cma-dispatcher --replicas=0
    kubectl -n cma delete sandboxwarmpools --all
    kubectl -n cma delete sandboxclaims --all
    ```

    On Google Kubernetes Engine (GKE), also run this command:

    ```bash
    kubectl -n cma delete sandboxes --all
    ```

    Repeat `kubectl -n cma get sandboxes,pods,pvc` until it finds nothing. The `helm upgrade` in the step “Turn on the sandboxes’ side” starts the dispatcher again.
  </Step>

  <Step title="Turn on the server’s side">
    Choose a free IPv4 address in the cluster’s Service range for the gateway. The `CLUSTER-IP` column of `kubectl get svc -A` shows addresses in that range. Add this to `cma-server-values.yaml`. If the file already has a `server` block, merge these lines into it:

    ```yaml
    egressGateway:
      enabled: true
      proxyAddress: 34.118.224.53:3128   # the address that you chose, and port 3128
    server:
      config:
        egress:
          allowed_hostnames:
            - api.github.com
    ```

    Then run the upgrade:

    ```bash
    helm upgrade cma-server kubernetes/server/chart --namespace cma-server -f cma-server-values.yaml --wait
    ```
  </Step>

  <Step title="Turn on the sandboxes’ side">
    Run `kubectl -n cma-server get svc` to list the server’s two Services. In a new install, they are named `cma-server` and `cma-server-egress`.

    In `cma-values.yaml`, change `egress.mode` to `gateway`, and add a `gateway` block under `egress`. Give the block the two names that the command listed:

    ```yaml
    egress:
      mode: gateway
      gateway:
        serviceIP: 34.118.224.53   # the address that you chose
        serverService: cma-server
        serverEgressService: cma-server-egress
        apiServerCIDRs:
          - 203.0.113.10/32        # the cluster's API endpoint
    ```

    Keep the file’s other `egress` values. To print the API endpoint’s addresses and port, run `kubectl get endpoints kubernetes -n default`. If the port isn’t 443, also set `egress.gateway.apiServerPort`.

    If Amazon VPC CNI enforces network policy, leave `apiServerPort` at `443`. In that case, also add the `CLUSTER-IP` from `kubectl get service kubernetes -n default` to `apiServerCIDRs` as a `/32`.

    Then run the upgrade:

    ```bash
    helm upgrade cma kubernetes/chart --namespace cma -f cma-values.yaml --wait
    ```

    If the upgrade stops on a conflict over `.spec.replicas`, run `kubectl -n cma scale deployment cma-dispatcher --replicas=1`, and then run the upgrade again.
  </Step>
</Steps>
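
Three of the manual checks in these steps can be scripted. This sketch assumes that `kubectl` points at your cluster and that the addresses are IPv4. The function names and the wait times are hypothetical.

```bash
# Hypothetical helper for removing sandboxes: polls every 5 seconds until nothing is left.
# Argument: the number of tries, 60 by default.
wait_until_empty() {
  tries=${1:-60}
  while [ "$tries" -gt 0 ]; do
    # A failed query must not count as an empty answer.
    left=$(kubectl -n cma get sandboxes,pods,pvc -o name) || return 2
    if [ -z "$left" ]; then return 0; fi
    tries=$((tries - 1))
    sleep 5
  done
  return 1
}

# Hypothetical helper: succeeds if no Service has this cluster IP.
# It doesn't check that the address is in the Service range.
address_is_free() {
  used=$(kubectl get svc -A -o jsonpath='{.items[*].spec.clusterIP}') || return 2
  case " $used " in
    *" $1 "*) return 1 ;;
    *) return 0 ;;
  esac
}

# Hypothetical helper: prints each API endpoint address as a /32 for apiServerCIDRs. Assumes IPv4.
api_server_cidrs() {
  ips=$(kubectl get endpoints kubernetes -n default -o jsonpath='{.subsets[*].addresses[*].ip}') || return 2
  for ip in $ips; do echo "$ip/32"; done
}
```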

### Add a credential

Create an environment variable credential as [Add a credential](https://platform.claude.com/docs/en/managed-agents/vaults#add-a-credential) shows. The hosted guides say that these credentials aren’t supported with self-hosted sandboxes. That describes the hosted service, not your server.

Your server adds rules of its own. If a request breaks one, the server refuses it with a `400` error that names the field. Two of those rules follow:

* `networking` (C#, Go: `Networking`) must have the type `limited`, and every host in `allowed_hosts` (Java, PHP: `allowedHosts`; C#, Go: `AllowedHosts`) must be on the server’s `egress.allowed_hostnames` list.
* `injection_location` (Java, PHP: `injectionLocation`; C#, Go: `InjectionLocation`) is required, and must be `{"header": true}` in JSON.
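
This sketch applies both rules to a credential with one host. It prints only these two fields, assumes that `allowed_hosts` belongs to `networking`, and leaves the rest of the request to the vault guide. The function name is hypothetical.

```bash
# Hypothetical helper. Arguments: the server's comma-separated host list, the credential's host.
credential_fields() {
  case ",$1," in
    *",$2,"*) ;;   # the host is on the server's list
    *) echo "$2 isn't in egress.allowed_hostnames" >&2; return 1 ;;
  esac
  # Assumes that allowed_hosts is a field of networking.
  printf '{"networking": {"type": "limited", "allowed_hosts": ["%s"]}, "injection_location": {"header": true}}\n' "$2"
}
```

For example, run `credential_fields api.github.com,pypi.org api.github.com`.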

After you add a host to the server’s list, apply the change. On Docker Compose, run `docker compose up -d`. On Kubernetes, follow [Apply a change to the settings file](https://platform.claude.com/docs/en/managed-agents/self-hosted/configuration-reference#apply-a-change-to-the-settings-file).

### Check the egress gateway

Create a session with the credential’s vault, and ask the agent to run two commands. This example is for a credential named `GITHUB_TOKEN` that lists `api.github.com`:

```bash
printenv GITHUB_TOKEN
curl -sS -H "Authorization: Bearer $GITHUB_TOKEN" https://api.github.com/user
```

The first command prints a placeholder that starts with `cma_ph_`. The second prints the profile of the token’s GitHub account, because the gateway replaced the placeholder with the token. If a request goes to a host that isn’t on your list, the gateway refuses it with a `403` error.

On Kubernetes, if every request gets a `503` error, your cluster’s network probably rewrites the pods’ addresses, as the `--masquerade-all` option of kube-proxy does. The gateway tells sandboxes apart by their pods’ addresses, so those addresses must reach it unchanged.
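
To sort these errors, the agent can run a probe in the sandbox. This sketch assumes that the error can arrive either as the answer to the request or as the answer to the proxy’s `CONNECT`, so it reads both. The function name is hypothetical.

```bash
# Hypothetical helper. Argument: a URL. Prints the status code and a likely cause.
probe_gateway() {
  codes=$(curl -s -o /dev/null -w '%{http_code} %{http_connect}' "$1" || true)
  code=${codes% *}
  # curl reports 000 when it got no answer to the request, so use the CONNECT status.
  if [ "$code" = 000 ]; then code=${codes#* }; fi
  case $code in
    403) echo "403: check that the host is on your list" ;;
    503) echo "503: check whether the network rewrites pod addresses" ;;
    000) echo "000: no answer" ;;
    *) echo "$code" ;;
  esac
}
```

The service behind the gateway can return the same codes, so probe more than one listed host before you draw a conclusion.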

### Renew the certificate

On Kubernetes, renew the certificate while no session runs. Repeat the whole step “Create the certificate authority and the gateway key” in [Turn on the gateway on Kubernetes](https://platform.claude.com/docs/en/managed-agents/self-hosted/agent-identity#turn-on-the-gateway-on-kubernetes). The step creates a new certificate authority and gateway key, so you don’t need the `egress-ca.key` file that you deleted.

Make one change: add `--dry-run=client -o yaml | kubectl apply -f -` to the end of each of the four lines that run `kubectl create`. For example, a line that ends in `--from-file=gateway-key=/dev/stdin` then ends in `--from-file=gateway-key=/dev/stdin --dry-run=client -o yaml | kubectl apply -f -`.
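
With that change, the part of the step after the `openssl req` command could look like this sketch. It assumes that the new `egress-ca.crt` and `egress-ca.key` files are in the current directory, and the function name is hypothetical.

```bash
# Hypothetical wrapper. Assumes new egress-ca.crt and egress-ca.key files in the current directory.
# The parentheses run the body in a subshell, so GATEWAY_KEY doesn't stay in your shell.
apply_gateway_secrets() (
  kubectl -n cma create secret tls cma-egress-ca --cert=egress-ca.crt --key=egress-ca.key \
    --dry-run=client -o yaml | kubectl apply -f - || exit 1
  kubectl -n cma-server create configmap cma-egress-ca --from-file=ca.crt=egress-ca.crt \
    --dry-run=client -o yaml | kubectl apply -f - || exit 1
  GATEWAY_KEY=$(openssl rand -hex 32) || exit 1
  # Both namespaces get the same new key.
  for namespace in cma cma-server; do
    printf %s "$GATEWAY_KEY" | kubectl -n "$namespace" create secret generic cma-egress-gateway-key \
      --from-file=gateway-key=/dev/stdin --dry-run=client -o yaml | kubectl apply -f - || exit 1
  done
)
```

Delete the new `egress-ca.key` file afterward, as in the original step.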

Then restart the servers and the gateway:

```bash
kubectl -n cma-server rollout restart deployment -l anthropic.com/role=server
kubectl -n cma rollout restart deployment/cma-egress
```

### Egress gateway limits

* **Headers:** The gateway puts a value only into a request header, never into a URL or a body. By default, the only header is `Authorization`. To allow others, list them together with `Authorization` in `egress.swap_header_names`, or in `CMA_EGRESS__SWAP_HEADER_NAMES` in `.env` for the Compose stack.
* **Programs that ignore proxy variables:** Sandboxes find the gateway through `HTTPS_PROXY` and related variables. Java tools such as Maven and Gradle don’t read those variables, so they can’t reach any host.