---
title: Configuration reference
url: https://platform.claude.com/docs/en/managed-agents/self-hosted/configuration-reference
description: See where the settings of a self-hosted Claude Managed Agents server go, and look up each setting's key, environment variable, default, and purpose.
---

<Note>
  To request access to self-hosted Claude Managed Agents, contact your Anthropic account team.
</Note>

This page shows where the settings of a self-hosted Claude Managed Agents server go, and lists them. To set up a feature, see [Single sign-on](https://platform.claude.com/docs/en/managed-agents/self-hosted/configure), [Agent identity and credentials](https://platform.claude.com/docs/en/managed-agents/self-hosted/agent-identity), and [Inference provider](https://platform.claude.com/docs/en/managed-agents/self-hosted/inference-provider).

## Where settings go

The server reads its settings from one YAML file, and its credentials from its environment.

* **Docker Compose:** The file is `compose.config.yaml`, beside `docker-compose.yml` in the extracted archive.
* **Kubernetes:** The file is the `server.config` value of the server Helm chart. Edit it in your values file. See [Deploy on Kubernetes](https://platform.claude.com/docs/en/managed-agents/self-hosted/kubernetes).
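
The following sketch shows one setting in both places. The two documents are excerpts of two different files.

```yaml
# compose.config.yaml (Docker Compose): settings start at the top level.
logging:
  format: json
---
# Helm values file (Kubernetes): the same settings sit under server.config.
server:
  config:
    logging:
      format: json
```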

If the server rejects a setting that the self-hosted pages show, [upgrade the server](https://platform.claude.com/docs/en/managed-agents/self-hosted/upgrade). The `cma-server.example.yaml` file at the top of the archive annotates the common keys.

Credentials never go in the file. The server reads them from environment variables, or from the identity that your cloud attaches to the host.

### Apply a change to the settings file

After you edit the file, restart your servers and check that they started:

<Tabs>
  <Tab title="Docker Compose">
    1. From the directory that holds the file, run `docker compose restart cma-server`.
    2. Check that `docker compose ps cma-server` shows `healthy`. The restart command succeeds even if the server can’t start, so its result doesn’t confirm the change.
  </Tab>

  <Tab title="Kubernetes">
    1. From the top directory of the installed release’s archive, run `helm upgrade cma-server kubernetes/server/chart --namespace cma-server --wait` with every values file and `--set` value that your servers use now.
       * Don’t use a newer release’s archive. Unless your values set `image.tag` or `image.reference`, the chart deploys its own release’s image. A newer archive can therefore upgrade your servers and your database without the backup that [Upgrade self-hosted Claude Managed Agents](https://platform.claude.com/docs/en/managed-agents/self-hosted/upgrade) calls for.
       * Don’t leave out a values file or `--set` value. Helm can drop the values that you omit.
    2. Restart the servers with `kubectl -n cma-server rollout restart deployment -l anthropic.com/role=server`.
    3. Check the result with `kubectl -n cma-server rollout status deployment -l anthropic.com/role=server --timeout=5m`, and fix a failure right away. If the new servers can’t start, the old ones keep the old settings only until they restart.
  </Tab>
</Tabs>

### Pass a credential to the Compose stack

Unless a page says to, don’t set a variable for a setting that belongs in the settings file. If the file depends on that setting, `docker compose up` can fail and leave the server down.

In the Compose stack, the server container receives only the variables in the `environment:` list of the `cma-server` service in `docker-compose.yml`. To pass another one:

1. Add its name to that list, and set its value in `.env`.
2. If the credential is a file, put the file beside `docker-compose.yml`, and add a line such as `- ./gcp-key.json:/etc/cma-server/gcp-key.json:ro` to the `x-server-mounts` list in `docker-compose.yml`. The path after the first colon is the file’s path inside the container. Use that path as the variable’s value in `.env`, or as the value of the setting that names the file.
3. Run `docker compose up -d`. A restart doesn’t reread `.env`.
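
For a credential file, these steps can look like the following excerpt. It’s a sketch in which `YOUR_CREDENTIAL_FILE_VARIABLE` is a placeholder for the variable that your credential needs, and it shows only the lines to add. Keep the existing entries and any YAML anchors in your copy of the file.

```yaml
# docker-compose.yml (excerpt): only the added entries appear here.
x-server-mounts:
  # Host path, path inside the container, and read-only mode.
  - ./gcp-key.json:/etc/cma-server/gcp-key.json:ro

services:
  cma-server:
    environment:
      # Name only: the value comes from .env.
      # Placeholder: use the variable that your credential needs.
      - YOUR_CREDENTIAL_FILE_VARIABLE
```

The matching line in `.env` uses the container path, not the host path: `YOUR_CREDENTIAL_FILE_VARIABLE=/etc/cma-server/gcp-key.json`.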

An upgrade replaces `docker-compose.yml`, so repeat these edits in the new release’s file before you start its stack.

## How to read the tables

Each setting has a key in the [settings file](https://platform.claude.com/docs/en/managed-agents/self-hosted/configuration-reference#where-settings-go), and most settings also have an environment variable. A variable overrides the file, and the file overrides the default. The server doesn’t start if its settings file has an unknown key, and the error says where the key is.

* **Keys:** Each dot in a key is a level of nesting in the file. For example, `server.addr` is the `addr` key in the `server` section.
* **Variables:** A variable’s name is `CMA_` followed by the key in capitals, with two underscores in place of each dot. For example, `server.addr` becomes `CMA_SERVER__ADDR`.
* **File only:** The setting has no variable.
* **Environment only:** The server doesn’t start if the setting is in the file.
* **`bedrock` only, and similar labels:** The setting works only with that provider, store, or secret manager. If you set it while you use a different one, the server doesn’t start.
* **Lists:** A list is a YAML list in the file, and a comma-separated string in a variable.
* **Durations:** A duration is a number with a unit, such as `30s`, `5m`, or `1h`.
* **Integers:** An integer is plain digits, with no sign, leading zero, or underscore.
* **Text:** In the file, quote text that looks like a number or boolean, such as `"0123"`. Otherwise, the server might not start, or Helm might change the value with no error.
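
The following sketch applies these rules to a few settings from the tables. The keys and variable names come from this page, and the values are illustrative assumptions.

```yaml
# Settings file (excerpt). All values are illustrative.
server:
  addr: "0.0.0.0:8400"   # server.addr, or CMA_SERVER__ADDR
  shutdown_delay: 30s    # a duration: a number with a unit
  max_connections: 500   # an integer: plain digits only
inference:
  metadata:
    # inference.metadata.user_id, or CMA_INFERENCE__METADATA__USER_ID.
    # The quotes keep YAML from reading the text as a number.
    user_id: "0123"
```

Single underscores inside a key stay single, so `server.max_connections` becomes `CMA_SERVER__MAX_CONNECTIONS`. If you set that variable, its value overrides the `500` in the file.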

At startup, the server logs the settings that you set and most defaults, each with where its value came from, such as `server.addr=0.0.0.0:8400 (file)`. It logs `***` in place of a secret.

## Server and logging

| Setting<br />Environment variable | Default | Description |
| ----- | ----- | ----- |
| `server.addr`<br />`CMA_SERVER__ADDR` | `127.0.0.1:8400` | The address that the server listens on. |
| `server.api_key`<br />`CMA_SERVER__API_KEY` | None | The [server API key](https://platform.claude.com/docs/en/managed-agents/self-hosted#the-three-credentials). Required with `store.backend: postgres`, unless `auth.refuse_server_api_key` is `true`. With `memory`, if you set no key, the server generates one, saves it in a file, and logs the file’s path. |
| `server.id_marker`<br />`CMA_SERVER__ID_MARKER` | `local` | The marker that follows the prefix in each ID that the server creates. `local` gives `sesn_local_01…`, and `none` gives `sesn_01…`, as on the hosted service. |
| `server.shutdown_delay`<br />`CMA_SERVER__SHUTDOWN_DELAY` | `0s` | How long the server keeps serving after a stop signal, while its readiness probe answers `not_ready`. The maximum is `5m`. |
| `server.max_connections`<br />`CMA_SERVER__MAX_CONNECTIONS` | `0` | The maximum number of connections that the server holds open at once on `server.addr`. `0` means no limit. At the limit, a new connection waits until another closes or its client gives up. Event streams, worker polls, and health probes all count. On Kubernetes, the kubelet restarts a pod whose probes wait too long. |
| `logging.format`<br />`CMA_LOGGING__FORMAT` | `text` | The log format, `text` or `json`. |
| `logging.level`<br />`CMA_LOGGING__LEVEL` | `info` | The lowest level that the server logs. The values are `debug`, `info`, `warn`, and `error`. |
| `logging.errors`<br />`CMA_LOGGING__ERRORS` | `false` | Whether the log includes the error messages of `4xx` and `5xx` responses. A message can quote a value that the client sent. |
| `health.check_interval`<br />`CMA_HEALTH__CHECK_INTERVAL` | `60s` | How often the server checks its inference credential for the readiness probe. The minimum is `5s`. |
| `health.upstream_affects_readiness`<br />`CMA_HEALTH__UPSTREAM_AFFECTS_READINESS` | `true` | Whether the readiness probe answers `503` while the inference provider rejects the server’s credential. |
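
As a minimal sketch, a server behind a load balancer might combine these settings as follows. The values are assumptions for illustration, not recommendations.

```yaml
# Settings file (excerpt). All values are illustrative.
server:
  addr: "0.0.0.0:8400"   # listen on all interfaces instead of loopback only
  shutdown_delay: 15s    # keep serving while readiness answers not_ready (maximum 5m)
logging:
  format: json
  level: info
  errors: false          # error messages can quote values that the client sent
health:
  check_interval: 30s    # minimum 5s
  upstream_affects_readiness: true
```

The excerpt leaves out `server.api_key` because it is a credential. Pass it as `CMA_SERVER__API_KEY` instead.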

## Database

Every setting in this table except `store.backend` applies only with `store.backend: postgres`.

| Setting<br />Environment variable | Default | Description |
| ----- | ----- | ----- |
| `store.backend`<br />`CMA_STORE__BACKEND` | `memory` | Where the server keeps its data. The values are `memory`, which a restart erases, and `postgres`. |
| `store.database_url`<br />`CMA_STORE__DATABASE_URL` | None | The PostgreSQL connection string. Required with `postgres`. If you write your own, follow the [connection string rules](https://platform.claude.com/docs/en/managed-agents/self-hosted/upgrade/special-cases#database-connections). |
| `store.control_database_url`<br />`CMA_STORE__CONTROL_DATABASE_URL` | The value of `store.database_url` | The connection string for the server’s own upkeep connections, such as its heartbeat. |
| `store.listen_database_url`<br />`CMA_STORE__LISTEN_DATABASE_URL` | The value of `store.database_url` | The connection string for the one connection on which the server listens for notifications. A connection pooler in transaction mode can’t carry that connection. |
| `store.migrate_database_url`<br />`CMA_STORE__MIGRATE_DATABASE_URL` | The value of `store.database_url` | The connection string that the server’s `migrate` command uses. A connection pooler in transaction mode can’t carry that connection. |
| `store.migrate_grant_to`<br />`CMA_STORE__MIGRATE_GRANT_TO` | None | The database role that your servers use if a different role runs `migrate`. Each migration grants your servers’ role the privileges that it needs. On Kubernetes, set the chart’s `migrate.grantTo` instead. |
| `store.pool_max_conns`<br />`CMA_STORE__POOL_MAX_CONNS` | `24` | The maximum number of database connections that one server’s pool opens. The minimum is `4`. |
| `store.event_poll_interval`<br />`CMA_STORE__EVENT_POLL_INTERVAL` | `25ms` | How often each server asks the database for the latest events in the sessions that its clients are streaming. An event that another server recorded waits at most about this long to reach the stream. |
| `store.credentials_encryption_key`<br />`CMA_STORE__CREDENTIALS_ENCRYPTION_KEY`<br />Environment only | None | The key that encrypts stored credentials in the database, as 32 random bytes in base64. The Docker Compose and Kubernetes installs set it. The server doesn’t start without it, unless `store.allow_unencrypted_credentials` is `true`. |
| `store.allow_unencrypted_credentials`<br />`CMA_STORE__ALLOW_UNENCRYPTED_CREDENTIALS` | `false` | Whether the server can start without `store.credentials_encryption_key`. Without the key, it stores credentials in the database in plain text. Some deployments [always need the key](https://platform.claude.com/docs/en/managed-agents/self-hosted/configuration-reference#encryption-key). |
| `store.credentials_encryption_keys_retiring`<br />`CMA_STORE__CREDENTIALS_ENCRYPTION_KEYS_RETIRING`<br />Environment only | None | Earlier encryption keys that the server can still decrypt with during a key rotation. This setting needs `store.credentials_encryption_key`. |
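
The following sketch shows one way to run behind a connection pooler in transaction mode. It assumes that the connection strings contain passwords, so they go in the environment rather than in the file. The hostnames, ports, role, and database name are hypothetical.

```yaml
# Settings file (excerpt).
store:
  backend: postgres
  pool_max_conns: 24   # per server; minimum 4

# Set these in the server's environment (hypothetical hosts, ports, and names):
#
# Regular traffic goes through the pooler.
#   CMA_STORE__DATABASE_URL=postgres://cma:PASSWORD@pooler.example.com:6432/cma
# The listen and migrate connections bypass the pooler, which can't carry them.
#   CMA_STORE__LISTEN_DATABASE_URL=postgres://cma:PASSWORD@db.example.com:5432/cma
#   CMA_STORE__MIGRATE_DATABASE_URL=postgres://cma:PASSWORD@db.example.com:5432/cma
```

Without the last two variables, both connections default to `store.database_url` and would go through the pooler.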

### Encryption key

If you lose or overwrite your only copy of the encryption key, you lose the credentials that it encrypted. Even when `store.allow_unencrypted_credentials` is `true`, you need a key in these cases:

* The database has ever had one.
* You use Docker Compose.
* You set `git.allowed_hostnames`.
* You store [OAuth credentials](https://platform.claude.com/docs/en/managed-agents/self-hosted/mcp-servers#oauth) without a secret manager.

On Kubernetes, the Secret that holds your server’s keys must have a `CMA_STORE__CREDENTIALS_ENCRYPTION_KEY` entry, even an empty one.
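
The following sketch shows the shape of that entry. The Secret’s name is the one that the Kubernetes install steps create, and the value is a placeholder for 32 random bytes in base64, such as the output of `openssl rand -base64 32`.

```yaml
apiVersion: v1
kind: Secret
metadata:
  name: cma-server-keys   # name from the install steps; use the Secret that your install reads
  namespace: cma-server
type: Opaque
stringData:
  # Placeholder for the base64 key. The entry must exist even if its value is "".
  CMA_STORE__CREDENTIALS_ENCRYPTION_KEY: "REPLACE_WITH_BASE64_KEY"
```

Applying a manifest like this over an existing Secret overwrites the current key, so back up that key first.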

## Inference provider

To set up a provider, see [Inference provider](https://platform.claude.com/docs/en/managed-agents/self-hosted/inference-provider).

| Setting<br />Environment variable | Default | Description |
| ----- | ----- | ----- |
| `inference.provider`<br />`CMA_INFERENCE__PROVIDER` | `anthropic` | Where the server sends model calls. The values are `anthropic`, `bedrock`, `vertex`, `foundry`, and `gateway`. |
| `inference.headers`<br />File only | None | Request headers that the server adds to every model call, as a map of header name to value. Quote every fixed value. The server refuses to start on an unquoted value that YAML doesn’t read as text, such as `true` or `0042`. A value can also [identify the call or its session](https://platform.claude.com/docs/en/managed-agents/self-hosted/configuration-reference#request-headers). |
| `inference.model_fallback`<br />`CMA_INFERENCE__MODEL_FALLBACK` | `true` | `anthropic` only. Whether model calls ask for [server-side fallback](https://platform.claude.com/docs/en/build-with-claude/refusals-and-fallback/server-side-fallback). Those calls carry a `fallbacks` field and the header `anthropic-beta: server-side-fallback-2026-07-01`. A proxy that you name in `ANTHROPIC_BASE_URL` might reject the field or the header. If it answers with a `400` or a `422`, the server sends the call again without them. |
| `inference.metadata.user_id`<br />`CMA_INFERENCE__METADATA__USER_ID` | None | `anthropic` and `foundry` only, or `gateway` with `format: anthropic-messages`. One identifier that the server sends as `metadata.user_id` with every model call. The startup log prints it. Without this setting, the server sends the label `cma-server`. You can’t turn `metadata.user_id` off. If the provider or a proxy rejects it, every model call fails. See [What leaves your network](https://platform.claude.com/docs/en/managed-agents/self-hosted-data-and-access#what-leaves-your-network). |

### Request headers

To meter usage by agent or person, write a value in `inference.headers` as `{ from: <source> }`. The sources include the following:

| Source | Value |
| ----- | ----- |
| `request_id` | The ID of the model call |
| `session_id` | The ID of the session |
| `agent_id` | The ID of the session’s agent, even on a subagent’s calls |
| `environment_id` | The ID of the session’s environment |
| `creator_subject` | The single sign-on subject of the session’s creator (`server` for the server API key) |
| `creator_issuer` | The `issuer_url` of the creator’s identity provider (`cma` for the server API key) |

The two creator sources are for metering at your own model gateway, not for granting access. The server omits them from calls to an inference provider’s own hostname. A subject can be an email address, so have your model gateway remove both headers before it forwards a call.
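
A minimal sketch of `inference.headers` that mixes fixed values with sourced ones follows. The sources come from the table, and the header names and fixed values are hypothetical.

```yaml
# Settings file (excerpt). The header names and fixed values are hypothetical.
inference:
  headers:
    # Fixed values: quote every one.
    X-Team: "platform"
    X-Cost-Center: "0042"
    # Sourced values: the server fills them in for each model call.
    X-Session-Id: { from: session_id }
    X-Agent-Id: { from: agent_id }
    # For metering at your gateway, which should remove both before forwarding.
    X-Creator-Subject: { from: creator_subject }
    X-Creator-Issuer: { from: creator_issuer }
```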

### Earlier thinking

The server can send a model’s earlier thinking back with each call so that the model [keeps its reasoning](https://platform.claude.com/docs/en/build-with-claude/preserved-thinking/prefix-checks#outcomes).

| Setting<br />Environment variable | Default | Description |
| ----- | ----- | ----- |
| `inference.thinking_binding`<br />`CMA_INFERENCE__THINKING_BINDING` | `true` (`false` with `gateway`) | `anthropic` and `bedrock` only, or `gateway` with `format: anthropic-messages`. Whether the server sends the `thinking.block_binding` field and the `thinking-binding-controls-2026-08-01` beta. |

When the setting is off or unavailable, [models that omit thinking text by default](https://platform.claude.com/docs/en/build-with-claude/thinking/reference/configuration#display-defaults-by-model) lose their earlier reasoning, and the server reports no error.

Change the default in these cases:

* **Your model gateway [forwards the field and the beta](https://platform.claude.com/docs/en/managed-agents/self-hosted/inference-provider#model-gateway):** Turn the setting on for the `gateway` provider.
* **Turns fail because your provider or model gateway refuses the field or the beta:** Turn the setting off. Some refusals don’t fail the turn, because the server resends the call without the field and the beta.
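
The first case can be sketched as follows, assuming that your gateway forwards both the field and the beta. The excerpt omits the gateway’s other required settings.

```yaml
# Settings file (excerpt). The url, model_map, and credentials settings are omitted.
inference:
  provider: gateway
  # The default is false with gateway.
  # Assumption: the gateway forwards thinking.block_binding and the beta.
  thinking_binding: true
  gateway:
    format: anthropic-messages   # the only gateway format this setting works with
```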

### Cloud providers

| Setting<br />Environment variable | Default | Description |
| ----- | ----- | ----- |
| `inference.region`<br />`CMA_INFERENCE__REGION` | None | `bedrock` and `vertex` only. The AWS Region, or the location in Google Cloud’s Agent Platform. Required with `vertex`. Without it, `bedrock` uses the Region that the AWS SDK’s default chain finds. |
| `inference.project_id`<br />`CMA_INFERENCE__PROJECT_ID` | None | `vertex` only. The Google Cloud project that the calls are made in. Required unless the Google credential names a project. |
| `inference.api`<br />`CMA_INFERENCE__API` | `invoke_model` | `bedrock` only. The Amazon Bedrock API that carries the calls, `invoke_model` or `messages`. `messages` is the endpoint that [Claude in Amazon Bedrock (`bedrock-mantle`)](https://platform.claude.com/docs/en/build-with-claude/claude-in-amazon-bedrock) describes. With it, the server’s AWS role needs `bedrock-mantle:CreateInference` in place of `bedrock:InvokeModel` and `bedrock:InvokeModelWithResponseStream`. |
| `inference.list_models`<br />`CMA_INFERENCE__LIST_MODELS` | `true` | `bedrock` only. Whether the server reads Amazon Bedrock’s lists of Claude models. With those lists, agents can use a model that came out after your server’s release. |
| `inference.model_id_prefix`<br />`CMA_INFERENCE__MODEL_ID_PREFIX` | `us.anthropic.` | `bedrock` only. The text that the server puts before each model ID. With `inference.api: messages`, the default is `anthropic.`. |
| `inference.model_id_overrides`<br />File only | None | `bedrock`, `vertex`, and `foundry` only. A map of model ID to the exact ID that the provider expects. With `foundry`, that ID is a deployment name. |
| `inference.foundry.resource`<br />`CMA_INFERENCE__FOUNDRY__RESOURCE` | None | `foundry` only. The name of the Foundry resource. Set this or `inference.foundry.base_url`, not both. |
| `inference.foundry.base_url`<br />`CMA_INFERENCE__FOUNDRY__BASE_URL` | None | `foundry` only. The URL of the resource at another address, such as a proxy. The URL ends in `/anthropic`. Without this setting, calls go to `https://<resource>.services.ai.azure.com/anthropic`. |
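
The following sketch shows two alternative configurations, one for `bedrock` and one for `foundry`. Use one or the other, because a setting for a different provider stops the server from starting. The Region, resource name, model IDs, and deployment name are hypothetical.

```yaml
# Alternative 1: Amazon Bedrock through the messages endpoint.
inference:
  provider: bedrock
  region: us-east-1   # illustrative Region
  api: messages       # the role needs bedrock-mantle:CreateInference
  model_id_overrides:
    # Hypothetical IDs: a model ID, then the exact ID that the provider expects.
    example-model: "example-bedrock-model-id"
---
# Alternative 2: Foundry, addressed by resource name.
inference:
  provider: foundry
  foundry:
    resource: example-resource   # hypothetical; don't also set base_url
  model_id_overrides:
    example-model: "example-deployment"   # hypothetical deployment name
```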

### Model gateway

These settings apply only with `inference.provider: gateway`. See [Model gateway](https://platform.claude.com/docs/en/managed-agents/self-hosted/inference-provider#model-gateway).

| Setting<br />Environment variable | Default | Description |
| ----- | ----- | ----- |
| `inference.gateway.url`<br />`CMA_INFERENCE__GATEWAY__URL` | None | Required. The URL that receives model calls. With `bedrock-invoke` and `vertex-raw-predict`, `{model}` marks where the model ID goes. With `vertex-raw-predict`, the URL must end in `/{model}:rawPredict`. |
| `inference.gateway.format`<br />`CMA_INFERENCE__GATEWAY__FORMAT` | None | Required. The request format that the gateway accepts: `bedrock-invoke`, `anthropic-messages`, or `vertex-raw-predict`. |
| `inference.gateway.model_map`<br />File only | None | Required. A map of each model ID that agents can name to the ID that the gateway expects. Quote every value, as for `inference.headers`. |
| `inference.gateway.streaming`<br />`CMA_INFERENCE__GATEWAY__STREAMING` | `true` with `anthropic-messages` and `false` with other formats | Whether the server sends the format’s streamed call, so that replies arrive as the model produces them. With `bedrock-invoke`, that call goes to the same URL with `-with-response-stream` appended. With `vertex-raw-predict`, that call goes to the same URL with `:streamRawPredict` in place of `:rawPredict`. Leave `:rawPredict` in `inference.gateway.url`. |
| `inference.credentials.supplier`<br />`CMA_INFERENCE__CREDENTIALS__SUPPLIER` | None | Required. Where the gateway’s credential comes from. `env` means one long-lived key, `oauth_exchange` means short-lived tokens, and `azure` means Microsoft Entra ID tokens issued to the server’s own Azure identity. |
| `inference.credentials.env.var`<br />`CMA_INFERENCE__CREDENTIALS__ENV__VAR` | None | Required with `env`. The name of the environment variable that holds the key. |
| `inference.credentials.azure.scope`<br />`CMA_INFERENCE__CREDENTIALS__AZURE__SCOPE` | None | Required with `azure`. The scope that the server requests tokens for: the application ID URI or the application ID of your gateway’s app registration, followed by `/.default`. |
| `inference.credentials.send_as.header`<br />`CMA_INFERENCE__CREDENTIALS__SEND_AS__HEADER` | `Authorization` | The request header that carries the credential. |
| `inference.credentials.send_as.scheme`<br />`CMA_INFERENCE__CREDENTIALS__SEND_AS__SCHEME` | `Bearer` | The word that precedes the credential in the header. Under any header other than `Authorization`, the default is no scheme. |
| `inference.credentials.renew_before`<br />`CMA_INFERENCE__CREDENTIALS__RENEW_BEFORE` | `90s` | With `oauth_exchange`, how early the server replaces a token. It stops using a cached token this long before the token expires, and gets another one for the next model call. Keep the value below your tokens’ lifetime. The server refuses any token that is valid for less than this value. |
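
A minimal sketch of a `bedrock-invoke` gateway with one long-lived key follows. The URL, model IDs, variable name, and header name are hypothetical.

```yaml
# Settings file (excerpt). The URL, IDs, and names are hypothetical.
inference:
  provider: gateway
  gateway:
    # {model} marks where the model ID goes.
    url: "https://gateway.example.com/model/{model}/invoke"
    format: bedrock-invoke
    streaming: true   # the default is false with this format
    model_map:
      example-model: "example-gateway-model-id"
  credentials:
    supplier: env
    env:
      var: GATEWAY_API_KEY   # the variable's name, not the key itself
    send_as:
      header: X-Api-Key      # not Authorization, so the default is no scheme
```

With this URL, streamed calls go to `https://gateway.example.com/model/{model}/invoke-with-response-stream`.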

### Short-lived gateway tokens

These settings apply only with `inference.credentials.supplier: oauth_exchange`. See [Short-lived tokens](https://platform.claude.com/docs/en/managed-agents/self-hosted/inference-provider#short-lived-tokens). The `exchange` settings are optional as a group. Without them, the server sends the gateway what the callback returns.

| Setting<br />Environment variable | Default | Description |
| ----- | ----- | ----- |
| `inference.credentials.assertion.url`<br />`CMA_INFERENCE__CREDENTIALS__ASSERTION__URL` | None | Required. The URL of the HTTP callback that returns a signed assertion. |
| `inference.credentials.assertion.auth.type`<br />`CMA_INFERENCE__CREDENTIALS__ASSERTION__AUTH__TYPE` | None | Required. How the server authenticates to the callback, `mtls` or `bearer_file`. |
| `inference.credentials.assertion.auth.cert_file`<br />`CMA_INFERENCE__CREDENTIALS__ASSERTION__AUTH__CERT_FILE` | None | Required with `mtls`. The path of the server’s client certificate. |
| `inference.credentials.assertion.auth.key_file`<br />`CMA_INFERENCE__CREDENTIALS__ASSERTION__AUTH__KEY_FILE` | None | Required with `mtls`. The path of the client certificate’s private key. |
| `inference.credentials.assertion.auth.token_file`<br />`CMA_INFERENCE__CREDENTIALS__ASSERTION__AUTH__TOKEN_FILE` | None | Required with `bearer_file`. The path of a file that holds the bearer token. |
| `inference.credentials.assertion.auth.ca_file`<br />`CMA_INFERENCE__CREDENTIALS__ASSERTION__AUTH__CA_FILE` | None | The path of a PEM file with the certificate authorities that the server trusts for the callback. |
| `inference.credentials.assertion.forward_metadata`<br />`CMA_INFERENCE__CREDENTIALS__ASSERTION__FORWARD_METADATA` | None | The session metadata keys whose values the server sends to the callback. They arrive as `session.metadata` in the request body. The values are whatever the API caller wrote, so check them against your own records. |
| `inference.credentials.exchange.token_url`<br />`CMA_INFERENCE__CREDENTIALS__EXCHANGE__TOKEN_URL` | None | Required for an exchange. The OAuth token endpoint where the server exchanges the assertion for a token. |
| `inference.credentials.exchange.grant_type`<br />`CMA_INFERENCE__CREDENTIALS__EXCHANGE__GRANT_TYPE` | None | Required for an exchange. The `grant_type` that the server sends, such as `urn:ietf:params:oauth:grant-type:jwt-bearer`. |
| `inference.credentials.exchange.client_id`<br />`CMA_INFERENCE__CREDENTIALS__EXCHANGE__CLIENT_ID` | None | Required with `exchange.auth`. The server’s OAuth client ID. |
| `inference.credentials.exchange.scope`<br />`CMA_INFERENCE__CREDENTIALS__EXCHANGE__SCOPE` | None | The scopes that the server requests, separated by spaces. |
| `inference.credentials.exchange.params`<br />File only | None | Up to 16 extra request parameters, as a map of parameter name to value. |
| `inference.credentials.exchange.auth.type`<br />`CMA_INFERENCE__CREDENTIALS__EXCHANGE__AUTH__TYPE` | None | How the server authenticates to the token endpoint. For a client secret, use `client_secret_basic` or `client_secret_post`. |
| `inference.credentials.exchange.auth.secret_file`<br />`CMA_INFERENCE__CREDENTIALS__EXCHANGE__AUTH__SECRET_FILE` | None | Required with `client_secret_basic` or `client_secret_post`. The path of a file that holds the client secret. |
| `inference.credentials.exchange.encoding`<br />`CMA_INFERENCE__CREDENTIALS__EXCHANGE__ENCODING` | `form` | How the server encodes the exchange request, `form` or `multipart`. |
| `inference.credentials.exchange.expiry`<br />`CMA_INFERENCE__CREDENTIALS__EXCHANGE__EXPIRY` | `expires_in` | Where the server reads the token’s lifetime. `expires_in` means the earlier of the response’s `expires_in` and the token’s `exp` claim. `jwt_exp` means the `exp` claim alone. |
| `inference.credentials.exchange.headers`<br />File only | None | Extra request headers for the token endpoint, as a map of header name to value. Quote every value, as for `inference.headers`. |
| `inference.credentials.exchange.ca_file`<br />`CMA_INFERENCE__CREDENTIALS__EXCHANGE__CA_FILE` | None | The path of a PEM file with the certificate authorities that the server trusts for the token endpoint. |
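
The following sketch shows a callback that uses mutual TLS, followed by an exchange that uses a client secret. The URLs, file paths, metadata keys, client ID, and scope are hypothetical, and the `inference.gateway` settings are omitted.

```yaml
# Settings file (excerpt). The URLs, paths, and names are hypothetical.
inference:
  provider: gateway
  credentials:
    supplier: oauth_exchange
    renew_before: 90s   # keep this below the token lifetime
    assertion:
      url: "https://assertion.example.com/sign"
      auth:
        type: mtls
        cert_file: /etc/cma-server/client.crt
        key_file: /etc/cma-server/client.key
      # In a variable, this list is the string "team,project".
      forward_metadata: [team, project]
    # Optional as a group. Without it, the gateway gets what the callback returns.
    exchange:
      token_url: "https://login.example.com/oauth2/token"
      grant_type: "urn:ietf:params:oauth:grant-type:jwt-bearer"
      client_id: cma-server   # required because exchange.auth is set
      scope: "models.invoke"
      auth:
        type: client_secret_basic
        secret_file: /etc/cma-server/client-secret
```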

## Single sign-on

To set up sign-in, see [Single sign-on](https://platform.claude.com/docs/en/managed-agents/self-hosted/configure).

| Setting<br />Environment variable | Default | Description |
| ----- | ----- | ----- |
| `auth.issuers`<br />File only | None | The OpenID Connect issuers whose tokens the server accepts. See [Issuer entries](https://platform.claude.com/docs/en/managed-agents/self-hosted/configuration-reference#issuer-entries). |
| `auth.refuse_server_api_key`<br />File only | `false` | Whether the server refuses the server API key on every route. `true` needs at least one issuer. Every admin CLI command that takes the key then fails. |

### Issuer entries

Each entry of `auth.issuers` takes these fields:

| Field | Default | Description |
| ----- | ----- | ----- |
| `name` | None | Required. A label for the issuer in log lines. The server also records it as part of the creator of each resource. |
| `issuer_url` | None | Required. The issuer’s URL, exactly as in the `iss` claim of its tokens. The server fetches signing keys from this host and from the `jwks_uri` host that the issuer’s discovery document names. If your network limits outbound connections, admit both hosts. |
| `audiences` | None | Required. The values that a token’s `aud` claim can carry. To accept tokens that an application already holds, list its client ID. Do this only if its tokens go nowhere else, because the server accepts them from anyone who holds one. |
| `roles` | None | A list of `group` and `role` pairs. A group matches exactly, or as a pattern in which `*` stands for any run of characters and `?` for one character. A role is `admin`, `developer`, or `user`. The highest matching role wins. Set `roles`, `default_role`, or both. |
| `default_role` | None | The role of a caller whose groups match no `roles` entry. Set it only if everyone who can get a token for this audience should have access. |
| `subject_claim` | `sub` | The claim that identifies the caller. A name that starts with `/` is a JSON Pointer into nested claims. |
| `stable_subject` | `false` | Applies only if `subject_claim` names a claim other than `sub` or `oid`. Set `true` to confirm that your provider never changes a person’s value of that claim and never gives it to someone else. The server doesn’t check this. With `false`, [agent tokens](https://platform.claude.com/docs/en/managed-agents/self-hosted/configuration-reference#agent-identity) omit the `actor_sub` and `actor_iss` claims. |
| `groups_claim` | `groups` | The claim that lists the caller’s groups. A name that starts with `/` is a JSON Pointer into nested claims. |
| `jwks_file` | None | The path of a JSON Web Key Set file. The server reads signing keys from it and never contacts the issuer. |
| `login_client_id` | None | The client ID of the application that [terminal login](https://platform.claude.com/docs/en/managed-agents/self-hosted/configure#let-developers-log-in-from-a-terminal) uses. Only one issuer can set it. |
| `login_scopes` | `[openid]` | The scopes that the login requests. This field needs `login_client_id`. |
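
A minimal sketch of one issuer entry follows. The name, URL, audience, claim path, and groups are hypothetical, and the sketch assumes that each `roles` entry is a map with `group` and `role` keys.

```yaml
# Settings file (excerpt). The names, URL, and groups are hypothetical.
auth:
  issuers:
    - name: corp-sso
      issuer_url: "https://login.example.com"   # exactly as in the iss claim
      audiences: [cma-server]
      # A JSON Pointer to the groups claim nested in the org claim.
      groups_claim: /org/groups
      # Assumption: each entry is a map with group and role keys.
      roles:
        - group: platform-admins   # exact match
          role: admin
        - group: "eng-*"           # pattern: * matches any run of characters
          role: developer
```

A caller in both `platform-admins` and `eng-web` matches two entries and gets the higher role. The entry sets no `default_role`, so it assigns no role to a caller whose groups match neither entry.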

## Secret manager

To set up a store, see [Secret manager](https://platform.claude.com/docs/en/managed-agents/self-hosted/agent-identity#secret-manager).

| Setting<br />Environment variable | Default | Description |
| ----- | ----- | ----- |
| `secret_store.type`<br />`CMA_SECRET_STORE__TYPE` | None | The secret manager that holds vault credentials. The values are `aws_secrets_manager`, `gcp_secret_manager`, `azure_key_vault`, and `hashicorp_vault`. Without it, vault credentials stay in the database. |
| `secret_store.prefix`<br />`CMA_SECRET_STORE__PREFIX` | None | Required with `secret_store.type`. The start of the name of every secret that the server creates. It must end with `/` for `aws_secrets_manager` and `hashicorp_vault`, with `-` or `_` for `gcp_secret_manager`, and with `-` for `azure_key_vault`. |
| `secret_store.region`<br />`CMA_SECRET_STORE__REGION` | None | `aws_secrets_manager` only, and required there. The AWS Region that holds the secrets. |
| `secret_store.project`<br />`CMA_SECRET_STORE__PROJECT` | None | `gcp_secret_manager` only, and required there. The ID of the Google Cloud project that holds the secrets. |
| `secret_store.vault_url`<br />`CMA_SECRET_STORE__VAULT_URL` | None | `azure_key_vault` only, and required there. The key vault’s URL, such as `https://my-vault.vault.azure.net`. |
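
The following sketch shows two alternative stores and how the end of the prefix differs between them. The prefix, Region, and vault URL are illustrative assumptions.

```yaml
# Alternative 1: AWS Secrets Manager. The values are illustrative.
secret_store:
  type: aws_secrets_manager
  prefix: cma/        # must end with /
  region: us-east-1
---
# Alternative 2: Azure Key Vault. The values are illustrative.
secret_store:
  type: azure_key_vault
  prefix: cma-        # must end with -
  vault_url: "https://my-vault.vault.azure.net"
```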

### HashiCorp Vault

These settings apply only with `secret_store.type: hashicorp_vault`. Set exactly one login method: `token_file`, `kubernetes`, or `approle`.

| Setting<br />Environment variable | Default | Description |
| ----- | ----- | ----- |
| `secret_store.address`<br />`CMA_SECRET_STORE__ADDRESS` | None | Required. The Vault server’s `https://` URL. |
| `secret_store.namespace`<br />`CMA_SECRET_STORE__NAMESPACE` | None | The Vault Enterprise namespace that holds the mount and the login method. |
| `secret_store.mount`<br />`CMA_SECRET_STORE__MOUNT` | `secret` | The path of the KV version 2 secrets engine. |
| `secret_store.ca_cert_file`<br />`CMA_SECRET_STORE__CA_CERT_FILE` | None | The path of a PEM file with the certificate authority that signed Vault’s certificate. |
| `secret_store.token_file`<br />`CMA_SECRET_STORE__TOKEN_FILE` | None | The path of a file with a Vault token that another process, such as Vault Agent, keeps current. |
| `secret_store.kubernetes.role`<br />`CMA_SECRET_STORE__KUBERNETES__ROLE` | None | Required with `kubernetes`. The Vault role that the server logs in as. Bind it to the server’s service account. |
| `secret_store.kubernetes.mount_path`<br />`CMA_SECRET_STORE__KUBERNETES__MOUNT_PATH` | `kubernetes` | Where Vault mounts the Kubernetes login method. |
| `secret_store.kubernetes.service_account_token_file`<br />`CMA_SECRET_STORE__KUBERNETES__SERVICE_ACCOUNT_TOKEN_FILE` | `/var/run/secrets/kubernetes.io/serviceaccount/token` | The path of the service account token that the server presents at each login. |
| `secret_store.approle.role_id`<br />`CMA_SECRET_STORE__APPROLE__ROLE_ID` | None | Required with `approle`. The ID of the AppRole role that the server logs in as. |
| `secret_store.approle.secret_id_file`<br />`CMA_SECRET_STORE__APPROLE__SECRET_ID_FILE` | None | Required with `approle`. The path of a file with the role’s `secret_id`. |
| `secret_store.approle.mount_path`<br />`CMA_SECRET_STORE__APPROLE__MOUNT_PATH` | `approle` | Where Vault mounts the AppRole login method. |
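
A minimal sketch that uses the `kubernetes` login method follows. The address, prefix, certificate path, and role name are hypothetical.

```yaml
# Settings file (excerpt). The address, prefix, path, and role are hypothetical.
secret_store:
  type: hashicorp_vault
  prefix: cma/   # must end with /
  address: "https://vault.example.com:8200"
  mount: secret  # the default KV version 2 path
  ca_cert_file: /etc/cma-server/vault-ca.pem
  # Exactly one login method: don't also set token_file or approle.
  kubernetes:
    role: cma-server   # bind this role to the server's service account
```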

## Agent identity

To set up agent tokens, see [Agent identity](https://platform.claude.com/docs/en/managed-agents/self-hosted/agent-identity#agent-identity). Any setting in this table turns the feature on. The server then needs `agent_identity.issuer` and exactly one place for the signing key: `key_file`, `key_secret`, or `kms_key`.

| Setting<br />Environment variable | Default | Description |
| ----- | ----- | ----- |
| `agent_identity.issuer`<br />`CMA_AGENT_IDENTITY__ISSUER` | None | The `https://` URL that agent tokens carry as their `iss` claim. |
| `agent_identity.key_file`<br />`CMA_AGENT_IDENTITY__KEY_FILE` | None | The path of the PEM private key that signs the tokens. |
| `agent_identity.key_secret`<br />`CMA_AGENT_IDENTITY__KEY_SECRET` | None | The name of the secret that holds the PEM private key in your secret manager, without `secret_store.prefix`. |
| `agent_identity.kms_key.provider`<br />`CMA_AGENT_IDENTITY__KMS_KEY__PROVIDER` | None | The key management service that holds the signing key, `aws_kms` or `gcp_kms`. |
| `agent_identity.kms_key.key`<br />`CMA_AGENT_IDENTITY__KMS_KEY__KEY` | None | Required with `kms_key.provider`. The key’s ARN for `aws_kms`, or the resource name of one key version for `gcp_kms`. |
| `agent_identity.published_key_files`<br />`CMA_AGENT_IDENTITY__PUBLISHED_KEY_FILES` | None | The paths of extra PEM public keys for the key set. Listing a key doesn’t make the server sign with it. The listed keys reach your web host only after you give the list to `export-issuer` and publish the exported files again. Use this setting when you [rotate the signing key](https://platform.claude.com/docs/en/managed-agents/self-hosted/agent-identity#set-up-the-issuer). |
| `agent_identity.token_lifetime`<br />`CMA_AGENT_IDENTITY__TOKEN_LIFETIME` | `5m` | The time from a token’s `iat` claim to its `exp` claim. A token already sent stays valid until its `exp`. The minimum is `limits.mcp_call_timeout` plus `1m`, and the maximum is `15m`. |
| `agent_identity.jwks_uri`<br />`CMA_AGENT_IDENTITY__JWKS_URI` | `<issuer>/.well-known/jwks.json` | The URL that the issuer’s discovery document gives for the key set. Set it only if you host the key set somewhere other than under the issuer URL. Give it to `export-issuer` too. After each key change, update the key set at every URL that serves your keys. |
| `agent_identity.direct.audiences`<br />File only | None | The receivers that can get a token. Each entry has an `audience` URL and `urls`, the URL prefixes of that receiver’s MCP servers. |
| `agent_identity.actor.enabled`<br />`CMA_AGENT_IDENTITY__ACTOR__ENABLED` | `true` | Whether the server adds the `actor_sub` and `actor_iss` claims to the token of a tool call. `actor_sub` is the subject of the caller that created the session. `actor_iss` is the `issuer_url` of the `auth.issuers` entry that the caller signed in through. Neither claim means that the caller approved the call. |
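
As a minimal sketch, the following fragment sets an issuer, one place for the signing key, and one receiver. The URLs and the file path are hypothetical placeholders.

```yaml
agent_identity:
  issuer: https://agents.example.com            # hypothetical issuer URL
  key_file: /etc/cma/agent-signing-key.pem      # hypothetical path; set only one of key_file, key_secret, or kms_key
  token_lifetime: 5m                            # the default
  direct:
    audiences:
      - audience: https://tools.example.com     # hypothetical receiver
        urls:
          - https://tools.example.com/mcp       # URL prefix of that receiver's MCP servers
```

With the default `limits.mcp_call_timeout` of `4m`, the default `token_lifetime` of `5m` is also its minimum.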

## Egress gateway

To set up the gateway, see [Environment variable credentials](https://platform.claude.com/docs/en/managed-agents/self-hosted/agent-identity#environment-variable-credentials). The other settings in this table need `egress.gateway_enabled: true`. If you set any of them without it, the server doesn’t start.

| Setting<br />Environment variable | Default | Description |
| ----- | ----- | ----- |
| `egress.gateway_enabled`<br />`CMA_EGRESS__GATEWAY_ENABLED` | `false` | Whether the server works with the egress gateway and accepts `environment_variable` vault credentials. |
| `egress.allowed_hostnames`<br />`CMA_EGRESS__ALLOWED_HOSTNAMES` | None | The exact public hostnames that sandboxes can reach through the gateway. An entry with no port, such as `api.example.com`, allows port 443 for `https` URLs and port 80 for `http` URLs. An entry with a port, such as `api.example.com:8443`, allows that port alone. |
| `egress.swap_header_names`<br />`CMA_EGRESS__SWAP_HEADER_NAMES` | `Authorization` | The request headers in which the gateway can put a credential’s value. A list of your own replaces the default, so include `Authorization` in it. |
| `egress.gateway_listen`<br />`CMA_EGRESS__GATEWAY_LISTEN` | `:8410` | The address of the server’s second listener, which serves only the gateway. The default listens on every interface. |
| `egress.gateway_key_file`<br />`CMA_EGRESS__GATEWAY_KEY_FILE` | None | Required with `egress.gateway_enabled: true`. The path of a file with the key that the gateway presents to the server. |
| `egress.ca_cert_file`<br />`CMA_EGRESS__CA_CERT_FILE` | None | Required with `egress.gateway_enabled: true`. The path of the PEM certificate of the gateway’s certificate authority. |
| `egress.gateway_proxy_address`<br />`CMA_EGRESS__GATEWAY_PROXY_ADDRESS` | None | Required with `egress.gateway_enabled: true`. The `host:port` at which sandboxes reach the gateway’s proxy port. |
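
The following sketch turns the gateway on with its three required settings and adds a second header for credentials. The hostnames, paths, proxy port, and `X-Api-Key` header are hypothetical.

```yaml
egress:
  gateway_enabled: true
  gateway_key_file: /etc/cma/gateway-key              # hypothetical path
  ca_cert_file: /etc/cma/gateway-ca.pem               # hypothetical path
  gateway_proxy_address: "gateway.example.com:3128"   # hypothetical host and port
  allowed_hostnames:
    - api.example.com               # port 443 for https URLs, port 80 for http URLs
    - "metrics.example.com:8443"    # port 8443 alone
  swap_header_names:
    - Authorization                 # keep it, because this list replaces the default
    - X-Api-Key                     # hypothetical extra header
```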

## MCP servers

To allow an MCP server, see [MCP servers for self-hosted Claude Managed Agents](https://platform.claude.com/docs/en/managed-agents/self-hosted/mcp-servers).

| Setting<br />Environment variable | Default | Description |
| ----- | ----- | ----- |
| `mcp.allowed_hostnames`<br />`CMA_MCP__ALLOWED_HOSTNAMES` | None | The exact hostnames of the MCP servers that the server can connect to. Without it, the server connects to none. List a host either alone, which allows every port, or as one `host:port` entry for each port. The server doesn’t start if you list a host both ways. |
| `mcp.private_hostnames`<br />File only | None | The hostnames from `mcp.allowed_hostnames` that can resolve to a private address. |
| `mcp.max_result_bytes`<br />`CMA_MCP__MAX_RESULT_BYTES` | `8388608` (8 MiB) | The most bytes of one MCP tool result that a session keeps. The server drops the rest. The minimum is `1024`. Even with a higher value, the server refuses a response over 8 MiB. |
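
The following sketch shows both ways to list a host, each on a different hostname. All hostnames are hypothetical.

```yaml
mcp:
  allowed_hostnames:
    - mcp.internal.example.com      # hypothetical; listed alone, so every port is allowed
    - "mcp.example.com:443"         # hypothetical; one entry for each port
    - "mcp.example.com:8443"
  private_hostnames:
    - mcp.internal.example.com      # can resolve to a private address
```

Adding `mcp.example.com` with no port to this list would list that host both ways, and the server wouldn’t start.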

## Workload authorization grant settings

To set up grants, see [Workload authorization grants](https://platform.claude.com/docs/en/managed-agents/self-hosted/workload-authorization-grants). Grants also need the [agent identity settings](https://platform.claude.com/docs/en/managed-agents/self-hosted/configuration-reference#agent-identity) and entries in [`mcp.allowed_hostnames`](https://platform.claude.com/docs/en/managed-agents/self-hosted/configuration-reference#mcp-servers).

The file-only setting `agent_identity.wag.authorization_servers` lists the OAuth authorization servers to ask for an agent’s access token. Without it, your server accepts no new vault credential of type `wag`, and calls that use a stored `wag` credential fail. Each entry takes these fields:

| Field | Default | Description |
| ----- | ----- | ----- |
| `issuer` | None | Required. The exact issuer URL in the authorization server’s metadata. |
| `urls` | None | Required. The URL prefixes of the MCP servers that it protects. A prefix matches whole path segments on the same scheme, host, and port. A prefix with no path covers every path. |
| `client_id` | None | The OAuth client ID, if the authorization server needs a registered client. The agent identity signing key authenticates the client, so there’s no client secret. |
| `allowed_step_up_scopes` | None | A list of the values beyond the credential’s scope that an MCP server can request with an `insufficient_scope` error. If the authorization server allows it, any MCP server under the entry can then add them to any agent’s token with no person’s approval. |
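
The following sketch shows one authorization server together with the agent identity and MCP settings that grants depend on. The URLs, file path, and client ID are hypothetical.

```yaml
agent_identity:
  issuer: https://agents.example.com            # hypothetical issuer URL
  key_file: /etc/cma/agent-signing-key.pem      # hypothetical path
  wag:
    authorization_servers:
      - issuer: https://auth.example.com        # hypothetical; must match the metadata exactly
        urls:
          - https://mcp.example.com/tools       # hypothetical URL prefix
        client_id: cma-agents                   # hypothetical; only if a registered client is needed
mcp:
  allowed_hostnames:
    - mcp.example.com:443
    # The issuer URL and the token endpoint share this host
    - auth.example.com:443
```

Because a prefix matches whole path segments, this one covers `https://mcp.example.com/tools/search` but not `https://mcp.example.com/tools-admin`.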

## Git repositories

To allow a Git host, see [Git repositories for self-hosted Claude Managed Agents](https://platform.claude.com/docs/en/managed-agents/self-hosted/git-repositories).

| Setting<br />Environment variable | Default | Description |
| ----- | ----- | ----- |
| `git.allowed_hostnames`<br />`CMA_GIT__ALLOWED_HOSTNAMES` | None | The Git hosts that a session’s repositories can be on. Hostnames match exactly, with no wildcards, and an entry doesn’t cover its subdomains. An entry allows port 443, or the one port that it names, as in `git.example.com:8443`. Without this setting, the server accepts no repositories. |
| `git.private_hostnames`<br />File only | None | The hostnames from `git.allowed_hostnames` that resolve to a private address, written without a port. For any other hostname, the server connects only to its public addresses. |
| `git.allowed_push_refs`<br />`CMA_GIT__ALLOWED_PUSH_REFS` | None | The branches that agents can push to, each under `refs/heads/`. An entry that ends in `/` allows every branch under it. Any other entry allows that one branch. Without this setting, agents can’t push. |
| `git.commit_author_name`<br />`CMA_GIT__COMMIT_AUTHOR_NAME` | `Claude` | The author name on the agent’s commits. Set it together with `git.commit_author_email`. |
| `git.commit_author_email`<br />`CMA_GIT__COMMIT_AUTHOR_EMAIL` | `noreply@anthropic.com` | The author email address on the agent’s commits. Set it together with `git.commit_author_name`. |
| `git.max_concurrent_transfers`<br />`CMA_GIT__MAX_CONCURRENT_TRANSFERS` | `32` | The most Git requests that one server carries at once. The minimum is `1`. |
| `git.max_session_transfer_bytes`<br />`CMA_GIT__MAX_SESSION_TRANSFER_BYTES` | `8589934592` (8 GiB) | The most Git traffic, in bytes, that one server carries for one session, uploads and downloads together. The count restarts at zero each time a sandbox picks up the session. At the limit, the server refuses the session’s next Git requests with a `403`. `0` means no limit. Otherwise, the minimum is `1048576`. |
| `git.max_push_bytes`<br />`CMA_GIT__MAX_PUSH_BYTES` | `2147483648` (2 GiB) | The most bytes that one push can send. The minimum is `1048576`. |
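
The following sketch allows one public host and one private host, and limits where agents can push. The `git.example.com` host, branch names, and author are hypothetical.

```yaml
git:
  allowed_hostnames:
    - github.com                    # port 443
    - "git.example.com:8443"        # hypothetical; port 8443 only
  private_hostnames:
    - git.example.com               # written without the port
  allowed_push_refs:
    - refs/heads/agents/            # hypothetical; every branch under agents/
    - refs/heads/docs-updates       # hypothetical; this branch alone
  commit_author_name: Example Agent         # hypothetical; set together with the email
  commit_author_email: agent@example.com    # hypothetical
```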

These limits apply to Git repositories:

* **Protocols:** The server doesn’t support SSH or Git LFS, and it refuses redirects, such as the one for a renamed repository.
* **Tokens:** The Git host must accept the token as the password of HTTP Basic authentication, under the username `x-access-token`.
* **URLs:** A repository URL has one owner and one repository name, so you can’t use a repository in a GitLab subgroup.
* **Hosts:** For a URL on a host that `git.allowed_hostnames` doesn’t list, the server returns a `400`. The error message says that the URL must be on `github.com`, even if you list other hosts.
* **Pushes:** The server always refuses a push that deletes a branch, or that changes anything other than a branch, such as a tag.

### Skills in repositories

An agent can follow skills in the `.claude/skills` directory of its session’s repositories, so anyone who can commit there can instruct the agent.

| Setting<br />Environment variable | Default | Description |
| ----- | ----- | ----- |
| `git.repository_skills`<br />`CMA_GIT__REPOSITORY_SKILLS` | `true` | Whether the server tells a session’s agent to look for skills in that directory. Even with `false`, an agent that lists the repository’s files can still find a skill and follow it. |

## Web tools and skills

To turn on the web tools, see [Web tools for self-hosted Claude Managed Agents](https://platform.claude.com/docs/en/managed-agents/self-hosted/web-tools).

| Setting<br />Environment variable | Default | Description |
| ----- | ----- | ----- |
| `web_tools.enabled`<br />`CMA_WEB_TOOLS__ENABLED` | `false` | Whether agents can use the `web_search` and `web_fetch` tools. If you set another `web_tools` setting, the default is `true`. |
| `web_tools.allowed_domains`<br />`CMA_WEB_TOOLS__ALLOWED_DOMAINS` | None | The only domains that agents can read through the web tools. An entry covers its subdomains. |
| `web_tools.blocked_domains`<br />`CMA_WEB_TOOLS__BLOCKED_DOMAINS` | None | Domains that no agent can read through the web tools. Set this or `web_tools.allowed_domains`, not both. |
| `web_tools.max_content_tokens`<br />`CMA_WEB_TOOLS__MAX_CONTENT_TOKENS` | None | The most tokens of one fetched page that `web_fetch` returns to the model. |
| `skills.max_name_chars`<br />`CMA_SKILLS__MAX_NAME_CHARS` | `64` | The longest `name` that a `SKILL.md` file can have. The maximum is `255`. |
| `skills.max_description_chars`<br />`CMA_SKILLS__MAX_DESCRIPTION_CHARS` | `1024` | The longest `description` that a `SKILL.md` file can have. |
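
As a sketch, the following fragment restricts the web tools to an allowlist. The domain and the token limit are hypothetical values.

```yaml
web_tools:
  enabled: true                 # optional here, because another web_tools setting makes true the default
  allowed_domains:              # don't set blocked_domains as well
    - example.com               # hypothetical; also covers subdomains such as docs.example.com
  max_content_tokens: 20000     # hypothetical limit for one fetched page
```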

## Dynamic workflows

To limit, end, or turn off workflow runs, see [Dynamic workflows for self-hosted Claude Managed Agents](https://platform.claude.com/docs/en/managed-agents/self-hosted/dynamic-workflows).

| Setting<br />Environment variable | Default | Description |
| ----- | ----- | ----- |
| `workflows.enabled`<br />`CMA_WORKFLOWS__ENABLED` | `true` | Whether agents can start workflow runs. Before you set `false`, read [Turn off dynamic workflows](https://platform.claude.com/docs/en/managed-agents/self-hosted/dynamic-workflows#turn-off), because agents that have workflows then can’t start sessions. |
| `workflows.max_agents_per_run`<br />`CMA_WORKFLOWS__MAX_AGENTS_PER_RUN` | `1000` | The most agents that one run can start in total. A run that requests more ends in an error. The minimum is `1`. The maximum is `10000` with `store.backend: postgres` and `2000` with `memory`. |
| `workflows.max_live_threads_per_run`<br />`CMA_WORKFLOWS__MAX_LIVE_THREADS_PER_RUN` | `64` | The most agents that one run can have at once. The others wait. The minimum is `1`. The maximum is `2000` with `store.backend: postgres` and `128` with `memory`. |
| `workflows.max_live_threads`<br />`CMA_WORKFLOWS__MAX_LIVE_THREADS` | `128` | The most agents that all of one session’s runs together can have at once. These agents don’t count toward `limits.max_live_subagent_threads`. The range is the same as for `workflows.max_live_threads_per_run`. |
| `workflows.max_open_runs`<br />`CMA_WORKFLOWS__MAX_OPEN_RUNS` | `10` | The most runs that one session can have open. At the limit, the server refuses to start another. The minimum is `1`, and the maximum is `10`. |
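
The following sketch lowers each workflow limit. The values are illustrative, not recommendations, and they fall within the ranges for both `postgres` and `memory`.

```yaml
workflows:
  # Illustrative values only.
  max_agents_per_run: 200         # total over the life of one run
  max_live_threads_per_run: 16    # at once, in one run
  max_live_threads: 32            # at once, across all of one session's runs
  max_open_runs: 4                # open runs in one session
```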

## File store

To set up a file store, see [Files API for self-hosted Claude Managed Agents](https://platform.claude.com/docs/en/managed-agents/self-hosted/files).

| Setting<br />Environment variable | Default | Description |
| ----- | ----- | ----- |
| `files.store.backend`<br />`CMA_FILES__STORE__BACKEND` | None | Where the server keeps the contents of files. Without it, the Files API is off. The values are `azure`, `gcs`, `s3`, and `directory`. The first three need `store.backend: postgres`, and `directory` is for servers on one host. |
| `files.store.azure.account`<br />`CMA_FILES__STORE__AZURE__ACCOUNT` | None | `azure` only. The storage account. |
| `files.store.azure.container`<br />`CMA_FILES__STORE__AZURE__CONTAINER` | None | `azure` only. The container in that storage account. |
| `files.store.gcs.bucket`<br />`CMA_FILES__STORE__GCS__BUCKET` | None | `gcs` only. The name of the bucket. |
| `files.store.s3.bucket`<br />`CMA_FILES__STORE__S3__BUCKET` | None | `s3` only. The name of the bucket. |
| `files.store.s3.region`<br />`CMA_FILES__STORE__S3__REGION` | The value of `AWS_REGION` | `s3` only. The bucket’s AWS Region. Required unless `AWS_REGION` is set. |
| `files.store.directory.path`<br />`CMA_FILES__STORE__DIRECTORY__PATH` | None | `directory` only. The path of an existing directory. |
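
A minimal sketch for an S3 file store follows. It assumes that the server already uses `store.backend: postgres`. The bucket name is hypothetical, and the Region is only an example.

```yaml
files:
  store:
    backend: s3                   # needs store.backend: postgres
    s3:
      bucket: example-cma-files   # hypothetical bucket
      region: us-east-1           # example Region; optional if AWS_REGION is set
```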

## Limits, timeouts, and scheduling

| Setting<br />Environment variable | Default | Description |
| ----- | ----- | ----- |
| `limits.max_active_sessions`<br />`CMA_LIMITS__MAX_ACTIVE_SESSIONS` | `64` | `store.backend: memory` only. The most sessions that run a turn at once. `0` means no limit. |
| `limits.max_live_subagent_threads`<br />`CMA_LIMITS__MAX_LIVE_SUBAGENT_THREADS` | `25` | The most subagent threads that one session can hold at once. A thread counts until it’s archived or terminated, so an idle thread counts. At the limit, the agent can’t start another subagent. The minimum is `1`, and the maximum is `4000`. |
| `limits.max_streams_per_session`<br />`CMA_LIMITS__MAX_STREAMS_PER_SESSION` | `64` | The most event streams that clients can have open on each server for one session and its threads. At the limit, opening another returns a `429` error. `0` means no limit. |
| `scheduler.max_concurrent_turns`<br />`CMA_SCHEDULER__MAX_CONCURRENT_TURNS` | `128` | `store.backend: postgres` only. The most turns that one server runs at once. The minimum is `1`. The server also keeps extra slots for subagent turns only: a quarter of this value, and at least `4`. With the default, one server can run 128 turns plus 32 subagent turns. Workflow agents have a separate limit of the same size as this setting. |
| `scheduler.claim_poll_interval`<br />`CMA_SCHEDULER__CLAIM_POLL_INTERVAL` | `1s` | `store.backend: postgres` only. How often a server with a free turn slot looks in the database for waiting work. The minimum is `50ms`. |
| `scheduler.sandbox_claim`<br />`CMA_SCHEDULER__SANDBOX_CLAIM` | `immediate` | When a worker can start a session’s sandbox. `immediate` means as soon as the session is created, so the first tool call waits least. `tool_call` means at the session’s first tool call that needs the sandbox, so a session that makes none uses no sandbox. |
| `limits.event_stream_idle_timeout`<br />`CMA_LIMITS__EVENT_STREAM_IDLE_TIMEOUT` | `10m` | How long a client’s event stream can go without an event before the server closes it. The value must be greater than zero. |
| `limits.model_call_timeout`<br />`CMA_LIMITS__MODEL_CALL_TIMEOUT` | `20m` | How long one model call can run, retries included, before the server cancels it. |
| `limits.stream_idle_timeout`<br />`CMA_LIMITS__STREAM_IDLE_TIMEOUT` | `5m` | How long a model call’s response can go without delivering anything before the server gives up on that attempt. |
| `limits.mcp_call_timeout`<br />`CMA_LIMITS__MCP_CALL_TIMEOUT` | `4m` | How long one MCP tool call can run before the server gives up on it. |
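
The following sketch shows how a few of these settings fit together, assuming `store.backend: postgres`. The values are illustrative, not recommendations.

```yaml
scheduler:
  max_concurrent_turns: 64    # illustrative; adds 64 / 4 = 16 slots for subagent turns
  sandbox_claim: tool_call    # start a sandbox only when a tool call needs one
limits:
  mcp_call_timeout: 8m        # illustrative; the default is 4m
```

If you use agent identity, an `8m` MCP timeout raises the minimum of `agent_identity.token_lifetime` to `9m`, so raise that setting from its `5m` default too.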

### Session size

Two limits can permanently end a very long or large session. If you change either one from its default, use at least `1048576` (1 MiB).

| Setting<br />Environment variable | Default | Description |
| ----- | ----- | ----- |
| `limits.max_event_read_bytes`<br />`CMA_LIMITS__MAX_EVENT_READ_BYTES` | `0` (based on memory) | The most bytes of one thread’s events that the server reads into memory. If a turn reads a larger thread, the session ends. |
| `limits.max_model_request_bytes`<br />`CMA_LIMITS__MAX_MODEL_REQUEST_BYTES` | `67108864` (64 MiB) | The most bytes of messages that one model call can hold. If dropping images and PDFs and then summarizing doesn’t make the messages fit, the session ends. Raise this limit only for a model gateway that accepts larger calls. |

By default, `limits.max_event_read_bytes` depends on the container’s memory limit. The startup log’s `event read limit` line shows the value in effect.

Raising `limits.max_event_read_bytes` without adding memory can make a server run out of memory. For longer sessions, raise the container’s memory limit instead. A 6 GiB memory limit gives a read limit of 1 GiB, and 10 GiB gives 2 GiB.

<Tabs>
  <Tab title="Docker Compose">
    By default, the `cma-server` container has no memory limit, which gives a read limit of 512 MiB. To raise the read limit:

    1. In `docker-compose.yml`, give the `cma-server` service a memory limit of 6 GiB or more.

    2. Wait for sessions to go idle and for their [sandboxes to stop](https://platform.claude.com/docs/en/managed-agents/self-hosted/sandbox-files#how-long-files-last), so that you don’t interrupt sessions or lose unsaved memories.

    3. In a terminal with no `ANTHROPIC_`, `CMA_`, `SSL_CERT_`, or proxy variables set, run the following command. Use the same `COMPOSE_FILE` value or `-f` options that started the stack:

       ```bash
       docker compose up -d --force-recreate cma-server
       ```

    4. Check that `docker compose ps cma-server` shows `healthy`.
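
    One way to set the limit in step 1 is the Compose `mem_limit` attribute. This sketch shows only the line to add, and assumes that the service doesn’t already set a memory limit under `deploy`.

    ```yaml
    services:
      cma-server:
        # Keep the service's existing keys. They're omitted here.
        mem_limit: 6g    # 6 GiB, which gives a read limit of 1 GiB
    ```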
  </Tab>

  <Tab title="Kubernetes">
    Raise the chart’s `server.resources.limits.memory` from its default of 6 GiB. If you set `server.goMemLimit`, raise that too. Then, [apply the change](https://platform.claude.com/docs/en/managed-agents/self-hosted/configuration-reference#apply-a-change-to-the-settings-file).
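
    As a sketch, assuming that the chart takes a standard Kubernetes memory quantity, the values file might contain:

    ```yaml
    server:
      resources:
        limits:
          memory: 10Gi    # assumed Kubernetes quantity format; gives a read limit of 2 GiB
    ```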
  </Tab>
</Tabs>

## Models and compaction

| Setting<br />Environment variable | Default | Description |
| ----- | ----- | ----- |
| `models.settings`<br />File only | None | Changes to the server’s built-in model catalog, keyed by model ID. See [Model entries](https://platform.claude.com/docs/en/managed-agents/self-hosted/configuration-reference#model-entries). |
| `compaction.triggers`<br />File only | About 90% of each model’s context window | The context size, in tokens, at which a turn on a model compacts its history, keyed by model ID. The minimum is `50000`. Each model must support compaction. |
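
The following sketch sets a compaction trigger for one model. `your-model-id` is a placeholder for a model that supports compaction, and the token count is illustrative.

```yaml
compaction:
  triggers:
    your-model-id: 120000    # placeholder ID; context size in tokens, at least 50000
```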

### Model entries

Each entry of `models.settings` changes a model in the catalog or adds one. For a model in the catalog, a field that you leave out keeps its built-in value.

| Field | Description |
| ----- | ----- |
| `fast_supported` | Whether the model accepts `speed: "fast"`. Required for a model that you add, unless its ID is a known model’s ID followed by a hyphen and more text. |
| `inference_geo_supported` | Whether the model accepts `inference_geo`. |
| `forced_tool_choice_supported` | Whether the model accepts a request that forces it to call one tool. The server sends such a request only to run a `web_search` or `web_fetch` call. With `false`, it never forces a tool on this model. |
| `system_message_supported` | Whether sessions on the model accept `system.message` events. Set `true` only after you confirm that your inference provider accepts a message with the `system` role on this model. If the provider refuses it, every later turn of a session that received the event fails, even after you set `false`. |
| `effort_supported` | Whether the model accepts an effort level. |
| `effort_levels` | The effort levels that the model accepts, from `low`, `medium`, `high`, `xhigh`, and `max`. Required with `effort_supported: true` on a model with no built-in levels. |
| `effort_default` | The effort level of a session whose agent names none. It must be one of `effort_levels`. Required with `effort_supported: true` on a model with no built-in default. |
| `thinking` | The thinking mode that the server requests, `enabled` or `adaptive`. |
| `thinking_budget` | The thinking budget, in tokens, that the server sends with `thinking: enabled`. |
| `max_tokens` | The `max_tokens` value of each model call, which can’t exceed the model’s output limit. For a model that you add, the default is `64000`, unless its ID is a known model’s ID followed by a hyphen and more text. |
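
The following sketch adds a model that isn’t in the catalog. The `acme-sonnet` ID and every value are illustrative, so check them against what your inference provider accepts.

```yaml
models:
  settings:
    acme-sonnet:                            # illustrative model ID
      fast_supported: false                 # required, because the ID doesn't extend a known model's ID
      effort_supported: true
      effort_levels: [low, medium, high]    # required with effort_supported: true on an added model
      effort_default: medium                # must be one of effort_levels
      thinking: adaptive
      max_tokens: 32000                     # illustrative; can't exceed the model's output limit
```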

### Prices

The server uses these prices to compute a session’s cost for [session budgets](https://platform.claude.com/docs/en/managed-agents/budgets). In the settings file, put each price in quotes.

| Setting<br />Environment variable | Default | Description |
| ----- | ----- | ----- |
| `pricing.models`<br />File only | Anthropic’s list prices as of your server’s release | A map of model ID to its `input` and `output` prices, in US dollars per million tokens. Models that you omit keep their defaults. |
| `pricing.session_runtime_per_hour`<br />`CMA_PRICING__SESSION_RUNTIME_PER_HOUR` | `"0"` | The price, in US dollars, of each hour that a session runs. |

You can’t give a session a budget if any of its models has no price. If an ID that you added or mapped doesn’t start with a known model’s ID, give it a price:

```yaml
pricing:
  models:
    acme-sonnet:
      input: "3"
      output: "15"
```

## Console on your server

| Setting<br />Environment variable | Default | Description |
| ----- | ----- | ----- |
| `console.serve`<br />`CMA_CONSOLE__SERVE` | `true` | Whether to serve the [console on your server](https://platform.claude.com/docs/en/managed-agents/self-hosted/console). |