---
title: Email
url: https://platform.claude.com/docs/en/managed-agents/self-hosted/email
description: Connect your self-hosted Claude Managed Agents server to an SMTP server so that it can send risk detection alerts and tell you when it pauses an agent.
---

<Note>
  To request access to self-hosted Claude Managed Agents, contact your Anthropic account team. If you belong to a Claude Console organization that already has access, [sign in to the Claude Console](https://platform.claude.com) and switch to that organization. Then reload this page.
</Note>

[Risk detection](https://platform.claude.com/docs/en/managed-agents/self-hosted/risk-detection) emails you when a daily check finds new high-risk sessions and when it pauses an agent. Set up email once, on the server, before you turn on risk detection.

## Before you begin

* **A self-hosted Claude Managed Agents release that includes risk detection:** [Upgrade every server](https://platform.claude.com/docs/en/managed-agents/self-hosted/upgrade) first.
* **An SMTP server:** It must offer STARTTLS with a certificate that your Claude Managed Agents server trusts. You can [trust your own certificate authority](https://platform.claude.com/docs/en/managed-agents/self-hosted/email#trust-your-own-certificate-authority). Your server must reach the SMTP server directly, on port 587 unless you set [another port](https://platform.claude.com/docs/en/managed-agents/self-hosted/email#email-settings).
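
You can test the SMTP requirements before you change any settings. This is a minimal sketch, assuming OpenSSL 1.1.1 or later and an SMTP server that you address by hostname. The `check_starttls` helper is hypothetical and isn’t part of the product.

```bash
# Hypothetical helper: succeeds when the SMTP server completes STARTTLS
# with a trusted certificate that matches the hostname.
check_starttls() {
  local host="$1" port="${2:-587}"   # 587 is the default port
  openssl s_client -starttls smtp -connect "$host:$port" -servername "$host" \
    -verify_hostname "$host" -verify_return_error -brief </dev/null
}
```

For example, run `check_starttls smtp.example.com` from the network where your server runs. OpenSSL uses the trust store of the machine that runs the command, which can differ from the one your server uses.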

## Set up email

1. Add your SMTP server to the [settings file](https://platform.claude.com/docs/en/managed-agents/self-hosted/configuration-reference#where-settings-go). Every email goes to all the addresses in `recipients`, and each recipient sees the others. The emails link to the address in `console.url`.

   ```yaml
   mail:
     host: smtp.example.com
     from: cma-server@example.com
     recipients:
       - alerts@example.com
     username: mailer
   console:
     url: https://cma.example.com
   ```

   If the file already has a `console` section, add `url` to it, because the server doesn’t start if the file has two `console` sections. On Kubernetes, put the settings under `config` in your existing `server` block instead of adding a second block: Helm keeps only the last of two blocks with the same name and shows no error. If you use the quickstart’s mock sign-in provider, the settings file is `compose.config.oidc.yaml`.

2. Set the password as `CMA_MAIL__PASSWORD` in the server’s environment. If the SMTP server needs no sign-in, remove `username` and set no password.

   <Tabs>
     <Tab title="Docker Compose">
       Add the password to `.env` in single quotes. Write each single quote in the password as `\'`. The password can’t end with a backslash or have one right before a single quote.

       ```text wrap
       CMA_MAIL__PASSWORD='your-password'
       ```
     </Tab>

     <Tab title="Kubernetes">
       To keep the password out of your shell history, run this command on its own, type the password, and press Enter:

       ```bash
       IFS= read -rs SMTP_PASSWORD
       ```

       Then, add the password to the `cma-server-keys` Secret with this command, which keeps the Secret’s other keys. If `server.secretName` is set, use that name instead of `cma-server-keys`. If your values file has `earlierNames: true`, look up the names to use in this page’s commands in [Earlier object and command names](https://platform.claude.com/docs/en/managed-agents/self-hosted/upgrade/special-cases#object-names).

       ```bash
       [ -n "$SMTP_PASSWORD" ] && printf '{"data":{"CMA_MAIL__PASSWORD":"%s"}}' "$(printf %s "$SMTP_PASSWORD" | base64 | tr -d '\n')" \
         | kubectl -n cma-server patch secret cma-server-keys --type merge --patch-file /dev/stdin
       unset SMTP_PASSWORD
       ```

       The command prints `patched` when it works.
     </Tab>
   </Tabs>

3. Restart the server. If a risk detection check is running, the restart makes it fail.

   <Tabs>
     <Tab title="Docker Compose">
       Use a terminal with no `ANTHROPIC_`, `CMA_`, `SSL_CERT_`, or proxy variables set. Use the same `COMPOSE_FILE` value or `-f` options that started the stack.

       Run `docker compose up -d --force-recreate cma-server`, and check that `docker compose ps cma-server` shows `healthy`. If it doesn’t, run `docker compose logs migrate cma-server`.
     </Tab>

     <Tab title="Kubernetes">
       Follow [Apply a change to the settings file](https://platform.claude.com/docs/en/managed-agents/self-hosted/configuration-reference#apply-a-change-to-the-settings-file).
     </Tab>
   </Tabs>
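
On Kubernetes, the settings from step 1 might look like this in your values file. This sketch assumes that `config` takes the settings as nested YAML with the same layout as the settings file. The addresses are placeholders.

```yaml
server:            # Your existing block. Don't add a second one.
  config:          # Assumption: nested YAML, same layout as the settings file.
    mail:
      host: smtp.example.com
      from: cma-server@example.com
      recipients:
        - alerts@example.com
      username: mailer   # The password goes in the Secret, not here.
    console:
      url: https://cma.example.com
```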
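
On Docker Compose, the quoting rules for the password in step 2 can be scripted. This is a minimal sketch, and the `env_password_line` helper is hypothetical. It rejects the two backslash positions that `.env` can’t hold and escapes each single quote.

```bash
# Hypothetical helper: prints the .env line for a password.
env_password_line() {
  local password="$1"
  case "$password" in
    # Empty, ends with a backslash, or has a backslash right before a quote.
    '' | *\\ | *\\\'*)
      echo "This password can't be written to .env." >&2
      return 1
      ;;
  esac
  # Replace each ' with \' and wrap the result in single quotes.
  printf "CMA_MAIL__PASSWORD='%s'\n" "$(printf %s "$password" | sed "s/'/\\\\'/g")"
}
```

For example, `env_password_line "it's"` prints `CMA_MAIL__PASSWORD='it\'s'`. To keep a real password out of your shell history, read it with `IFS= read -rs SMTP_PASSWORD` and pass `"$SMTP_PASSWORD"`.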
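
The Docker Compose restart in step 3 needs a terminal without certain variables, and you can check for them first. Both helpers in this sketch are hypothetical. It assumes that the proxy variables are `HTTP_PROXY`, `HTTPS_PROXY`, `ALL_PROXY`, and `NO_PROXY` in either case, and that `COMPOSE_FILE` selects the files that started the stack.

```bash
# Hypothetical helper: prints the names (never the values) of variables to unset.
list_conflicting_vars() {
  # Assumption: these four names cover the proxy variables in use.
  env | cut -d= -f1 \
    | grep -Ei '^((ANTHROPIC|CMA|SSL_CERT)_.*|(HTTP|HTTPS|ALL|NO)_PROXY)$' || true
}

# Hypothetical helper: restarts only from a clean terminal, then shows the status.
restart_cma_server() {
  local found
  found="$(list_conflicting_vars)"
  if [ -n "$found" ]; then
    printf 'Unset these variables first:\n%s\n' "$found" >&2
    return 1
  fi
  docker compose up -d --force-recreate cma-server && docker compose ps cma-server
}
```

The status might not show `healthy` right away, so run `docker compose ps cma-server` again after a short wait.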

## Check the result

Send a test email to each recipient. Run the command once per recipient, and replace `user@example.com` with that recipient’s address.

<Tabs>
  <Tab title="Docker Compose">
    On an Arm host, replace `linux_amd64` with `linux_arm64`.

    ```bash
    docker compose exec cma-server /opt/cma-server/bin/linux_amd64/cma-server check-mail \
      -config /etc/cma-server/config.yaml -to user@example.com
    ```
  </Tab>

  <Tab title="Kubernetes">
    ```bash
    kubectl -n cma-server exec deployment/cma-server -- /usr/local/bin/cma-server check-mail \
      -config /etc/cma-server/config.yaml -to user@example.com
    ```
  </Tab>
</Tabs>
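
With several recipients, a loop saves retyping. This is a minimal sketch for Docker Compose, and the `check_mail_all` helper is hypothetical. It assumes that you run it on the Docker host.

```bash
# Hypothetical helper: sends one test email to each address given as an argument.
check_mail_all() {
  local arch=linux_amd64 address
  # Pick the Arm binary on an Arm host.
  case "$(uname -m)" in
    aarch64 | arm64) arch=linux_arm64 ;;
  esac
  for address in "$@"; do
    docker compose exec cma-server "/opt/cma-server/bin/$arch/cma-server" check-mail \
      -config /etc/cma-server/config.yaml -to "$address"
  done
}
```

For example, run `check_mail_all alerts@example.com user@example.com`. The loop continues after a failure so that one run tests every address.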

The `check-mail` command reports whether the SMTP server accepted the email. If it fails, see [Settings errors](https://platform.claude.com/docs/en/managed-agents/self-hosted/risk-detection/troubleshooting#settings-errors). To confirm that your servers use the settings, look for `risk detection digest email: on` in each server’s startup log.
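
On Kubernetes, one way to search every server’s log is to loop over the pods. The `check_email_on` helper in this sketch is hypothetical. It selects the server pods by the `anthropic.com/role=server` label, and their logs must still include startup.

```bash
# Hypothetical helper: reports whether each pod logged that email is on.
check_email_on() {
  local pod
  # Select the server pods by their label.
  for pod in $(kubectl -n cma-server get pods -l anthropic.com/role=server -o name); do
    if kubectl -n cma-server logs "$pod" \
      | grep -F 'risk detection digest email: on' >/dev/null; then
      echo "$pod: on"
    else
      echo "$pod: not found"
    fi
  done
}
```

On Docker Compose, `docker compose logs cma-server | grep -F 'risk detection digest email: on'` does the same search.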

Then, [turn on risk detection for your agents](https://platform.claude.com/docs/en/managed-agents/self-hosted/risk-detection/setup).

## Technical details

### Trust your own certificate authority

* **Docker Compose:** If `.env` already sets `SSL_CERT_FILE`, add the certificate to that file. Otherwise:
  1. Save the certificate beside `docker-compose.yml` as `ca.pem`, and run `chmod go+r ca.pem`.
  2. Uncomment the mount to `/etc/cma-server/ca.pem` in `docker-compose.yml`. If the `cma-server` service has its own `volumes:` list, add the mount there too.
  3. Set `SSL_CERT_FILE=/etc/cma-server/ca.pem` in `.env`.
  4. At each upgrade, copy `ca.pem` and repeat the `docker-compose.yml` edits before you start the new stack.
* **Kubernetes:** If `server.trustedCA.configMapName` is set, add the certificate to that ConfigMap’s `ca.pem` and keep the certificates already there, because other connections can use them. Otherwise, run `kubectl -n cma-server create configmap cma-trusted-ca --from-file=ca.pem`, and set `server.trustedCA.configMapName` to `cma-trusted-ca`.
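
On Kubernetes, adding a certificate to an existing ConfigMap can be sketched as follows. The `add_ca_to_configmap` helper and its arguments are hypothetical, and it assumes that the new certificate is in PEM format.

```bash
# Hypothetical helper: appends a PEM file to the ca.pem key of a ConfigMap.
add_ca_to_configmap() {
  local name="$1" new_ca="$2" current
  [ -r "$new_ca" ] || { echo "Can't read $new_ca" >&2; return 1; }
  # The dot in the key name is escaped for JSONPath.
  current="$(kubectl -n cma-server get configmap "$name" -o 'jsonpath={.data.ca\.pem}')" || return 1
  # Build a YAML merge patch: the existing certificates, then the new one.
  {
    printf 'data:\n  ca.pem: |\n'
    { printf '%s\n' "$current"; cat "$new_ca"; } | sed 's/^/    /'
  } | kubectl -n cma-server patch configmap "$name" --type merge --patch-file /dev/stdin
}
```

For example, run `add_ca_to_configmap cma-trusted-ca smtp-ca.pem`, where `smtp-ca.pem` is a placeholder file name. A merge patch changes only `ca.pem` and keeps the ConfigMap’s other keys. If another tool manages the ConfigMap, change it there instead.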

Then, restart the server as in [Set up email](https://platform.claude.com/docs/en/managed-agents/self-hosted/email#set-up-email).
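
On Docker Compose, the mount that must be in place before the restart might look like this when `cma-server` has its own `volumes:` list. The exact form of the line, including `:ro`, is an assumption, so copy the commented mount from your own `docker-compose.yml`.

```yaml
services:
  cma-server:
    volumes:
      # Keep the mounts that are already listed here.
      # Assumption: a read-only bind mount of the file beside docker-compose.yml.
      - ./ca.pem:/etc/cma-server/ca.pem:ro
```

The path after the first colon is the one that `SSL_CERT_FILE` points to.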

### Email settings

For what each label in this table means, see [How to read the tables](https://platform.claude.com/docs/en/managed-agents/self-hosted/configuration-reference#how-settings-work). On Docker Compose and Kubernetes, put every setting except the password in the settings file. If you set any `mail` setting other than the password, the server doesn’t start until you also set the three required ones: `mail.host`, `mail.from`, and `mail.recipients`.

| Setting<br />Environment variable | Default | Description |
| ----- | ----- | ----- |
| `mail.host`<br />`CMA_MAIL__HOST` | None | Required. The hostname or IP address of the SMTP server, without a port. The SMTP server’s certificate must match it. On Docker Compose, use the full hostname. |
| `mail.port`<br />`CMA_MAIL__PORT` | `587` | The port of the SMTP server. Your server connects only with STARTTLS, and it doesn’t start if you set `465`. |
| `mail.from`<br />`CMA_MAIL__FROM` | None | Required. The address that the emails come from. It can’t include a display name. |
| `mail.recipients`<br />`CMA_MAIL__RECIPIENTS` | None | Required. The addresses that get every alert, each with no display name. |
| `mail.username`<br />`CMA_MAIL__USERNAME` | None | The name that your server uses to sign in to the SMTP server. Set both this and `mail.password`, or set neither. With only one, your server can’t send email. For the cases where it also doesn’t start, see the [risk detection settings](https://platform.claude.com/docs/en/managed-agents/self-hosted/risk-detection/settings-and-limits#settings). |
| `mail.password`<br />`CMA_MAIL__PASSWORD`<br />Environment only | None | The password for `mail.username`. |
| `console.url`<br />`CMA_CONSOLE__URL` | None | The address where people open the [console on your server](https://platform.claude.com/docs/en/managed-agents/self-hosted/console). It must use `https` and have no path. Plain `http` works only for a loopback address or `localhost`. The alerts link to it, and without it they have no link. |
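
As an example of these rules together, this sketch assumes an SMTP server that needs no sign-in and offers STARTTLS on port `2525`. The hostnames, port, and addresses are placeholders.

```yaml
mail:
  host: relay.example.com        # No port here. Must match the certificate.
  port: 2525                     # Assumption: STARTTLS is offered on this port.
  from: cma-server@example.com   # No display name.
  recipients:                    # Every address gets every alert.
    - alerts@example.com
    - security@example.com
  # No username, so CMA_MAIL__PASSWORD stays unset.
console:
  url: https://cma.example.com   # Uses https and has no path.
```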