---
title: Feature support by inference provider
url: https://platform.claude.com/docs/en/managed-agents/self-hosted/inference-provider/feature-support
description: Check which inference providers support web tools, inference regions, model fallback, and fast mode in self-hosted Claude Managed Agents.
---

<Note>
  To request access to self-hosted Claude Managed Agents, contact your Anthropic account team.
</Note>

Some features of self-hosted Claude Managed Agents depend on the [inference provider](https://platform.claude.com/docs/en/managed-agents/self-hosted/inference-provider) that answers your server’s model calls. Check support for the features you use before you choose or switch providers, because an unsupported feature doesn’t always cause an error.

This page names providers by their `inference.provider` value: `anthropic` (the Claude API), `bedrock`, `vertex`, `foundry`, or `gateway` (your own model gateway, which also has a [`format` setting](https://platform.claude.com/docs/en/managed-agents/self-hosted/configuration-reference#model-gateway)). Support can also vary by model and region, so check your provider’s documentation too.
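
As a minimal sketch, the provider value might appear in your settings file as follows. This assumes that the dotted name `inference.provider` maps to nested YAML keys, and it omits the credentials and other settings that each provider needs.

```yaml
# Assumption: `inference.provider` is written as nested keys.
inference:
  # One of: anthropic, bedrock, vertex, foundry, gateway
  provider: bedrock
```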

## Web tools

After you [turn on web tools](https://platform.claude.com/docs/en/managed-agents/self-hosted/web-tools#turn-on-web-tools), each tool is available with these providers:

| Tool | Supported providers |
| ----- | ----- |
| `web_search` | `anthropic`, `vertex`, `foundry`, and `gateway` with the `anthropic-messages` format |
| `web_fetch` | `anthropic`, `foundry`, and `gateway` with the `anthropic-messages` format |

With a provider or format that isn’t listed for a tool, agents run without that tool. You get no error, and the agent’s definition still lists the tool. To give those agents web access, use a [custom tool](https://platform.claude.com/docs/en/managed-agents/tools#custom-tools) or an [MCP server](https://platform.claude.com/docs/en/managed-agents/self-hosted/mcp-servers).
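
For a model gateway, the format decides whether the web tools are available. The following sketch selects the one format that the table lists for both tools. The setting is `inference.gateway.format`. The gateway’s connection settings are omitted.

```yaml
inference:
  provider: gateway
  gateway:
    # Any other format leaves agents without web_search and web_fetch.
    format: anthropic-messages
```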

## Inference region

With `anthropic`, an agent can [pin the region where inference runs](https://platform.claude.com/docs/en/managed-agents/agent-setup#pin-the-inference-geo) by setting `inference_geo` (java, php: `inferenceGeo`; csharp, go: `InferenceGeo`). With any other provider, your server refuses requests that set the field.
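
The following sketch shows an agent definition that pins a region, written as YAML for readability. The agent name is hypothetical, and the `model` object layout, the position of `inference_geo`, and the `us` value are assumptions to check against the agent setup page.

```yaml
name: region-pinned-agent # Hypothetical name
# Assumption: the model is an object with `id` and `inference_geo` fields.
model:
  id: claude-opus-5-5
  # Accepted only when inference.provider is `anthropic`.
  inference_geo: us # Assumed example value
```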

<Warning>
  Before you switch from `anthropic`, check that the new provider runs in the region that your agents pin. Existing agents keep running and still show their pinned region, but your server ignores the pin without warning.
</Warning>

## Model fallback

With `anthropic`, another Claude model can answer a request that a safety classifier declines. Your server requests this [server-side fallback](https://platform.claude.com/docs/en/build-with-claude/refusals-and-fallback/server-side-fallback) by default, except for agents that pin a region. Anthropic chooses the fallback model, which might be less capable than the agent’s own.

No event reports a fallback. If a fallback model wrote the latest reply, retrieving the session shows that model’s ID in place of the agent’s own.

To allow only the models that your agents name, set `inference.model_fallback` to `false` and [apply the change](https://platform.claude.com/docs/en/managed-agents/self-hosted/configuration-reference#apply-a-change-to-the-settings-file). A declined request then ends the turn with a refusal, as it does with every other provider. Remove the setting before you switch providers, because only `anthropic` accepts it.
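
A minimal sketch of that change, assuming that the dotted name `inference.model_fallback` maps to nested YAML keys in your settings file:

```yaml
# Assumption: `inference.model_fallback` is written as nested keys.
inference:
  provider: anthropic
  # Declined requests end the turn with a refusal instead of falling back.
  # Remove this line before you switch to another provider.
  model_fallback: false
```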

## Fast mode

An agent requests [fast mode](https://platform.claude.com/docs/en/build-with-claude/fast-mode) by setting `speed` (csharp, go: `Speed`) to `"fast"`. Leave the field out unless both of these are true:

* **Your server accepts fast mode for the model:** Otherwise, saving the agent fails with `fast speed not supported for model`. If your server later stops accepting fast mode for the model, for example after a provider switch, existing agents run at standard speed with no error.
* **Your provider serves the model in fast mode:** Otherwise, you can save the agent, but its turns can fail.
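
When both conditions hold, an agent definition that requests fast mode might look like this sketch, written as YAML for readability. The agent name is hypothetical, and the `model` object layout with `speed` nested inside it is an assumption.

```yaml
name: fast-agent # Hypothetical name
# Assumption: the model is an object with `id` and `speed` fields.
model:
  id: claude-opus-5-5
  # Omit this field to run at standard speed.
  speed: "fast"
```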

### Models that accept fast mode

With `anthropic` or a model gateway that uses the `anthropic-messages` format, your server accepts fast mode for these models by default:

* Claude Fable 5.2
* Claude Opus 5.5
* Claude Opus 5

Claude Opus 4.6 also accepts the setting but [runs at standard speed](https://platform.claude.com/docs/en/build-with-claude/fast-mode#checking-which-speed-was-used). Your server refuses the setting for Claude Opus 4.8, as the Claude API does.

With `bedrock` or with a model gateway in any other format, fast mode is off by default. If your provider serves a model in fast mode, set `fast_supported` to `true` in that [model’s entry](https://platform.claude.com/docs/en/managed-agents/self-hosted/configuration-reference#model-entries). Fast mode isn’t available with `vertex`.
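
A minimal sketch of such an entry, assuming that model entries live under `models.settings` as in the Microsoft Foundry steps on this page. The ID `your-model-id` is a hypothetical placeholder for the model that your provider serves in fast mode.

```yaml
# Assumption: model entries are keyed by model ID under `models.settings`.
models:
  settings:
    your-model-id: # Hypothetical placeholder
      # Lets agents save `speed: "fast"` for this model.
      fast_supported: true
```

This setting only changes what your server accepts. If the provider doesn’t serve the model in fast mode, turns can still fail.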

### Fast mode on Microsoft Foundry

With `foundry`, fast mode is a separate model. Every request to that model runs in fast mode and costs more than the standard price. Don’t set `fast_supported` on the standard `claude-opus-5-5` model. If you do, every turn fails for agents that request fast mode.

To run Claude Opus 5.5 in fast mode, follow these steps:

1. In Microsoft Foundry, deploy the `claude-opus-5-5-fast` model under that name.

2. Add the model’s ID to your [settings file](https://platform.claude.com/docs/en/managed-agents/self-hosted/configuration-reference#where-settings-go) and [apply the change](https://platform.claude.com/docs/en/managed-agents/self-hosted/configuration-reference#apply-a-change-to-the-settings-file):

   ```yaml
   models:
     settings:
       claude-opus-5-5-fast: {}
   ```

3. Set each agent’s model to `claude-opus-5-5-fast` and leave out `speed` (csharp, go: `Speed`).
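
The last step might look like the following sketch of an agent definition, written as YAML for readability. The agent name is hypothetical, and the `model` object layout is an assumption.

```yaml
name: foundry-fast-agent # Hypothetical name
# Assumption: the model is an object with an `id` field.
model:
  # The model ID selects fast mode, so there is no `speed` field.
  id: claude-opus-5-5-fast
```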

## Other features

Custom tools, MCP tools, and the tools that your workers run are available with every provider.

[Async tools](https://platform.claude.com/docs/en/managed-agents/async-tools) are available with `anthropic`, `bedrock`, `vertex`, and `foundry`. With `gateway` or in AWS GovCloud, leave out `async_tools` (java, php: `asyncTools`; csharp, go: `AsyncTools`) when you create a session.

If you plan to use risk detection, check your provider against the [risk detection availability details](https://platform.claude.com/docs/en/managed-agents/self-hosted/risk-detection/settings-and-limits#availability-details).

## Next steps

<CardGroup cols={2}>
  <Card title="Inference provider" icon="cloud" href="https://platform.claude.com/docs/en/managed-agents/self-hosted/inference-provider">
    Connect your server to a cloud provider or model gateway.
  </Card>
</CardGroup>