---
title: Inference provider
url: https://platform.claude.com/docs/en/managed-agents/self-hosted/inference-provider
description: Send model calls from your self-hosted Claude Managed Agents server to Amazon Bedrock, Claude Models on Google Cloud (Google managed), Microsoft Foundry, or a model gateway that you run, instead of the Claude API.
---

<Note>
  To request access to self-hosted Claude Managed Agents, contact your Anthropic account team. If you belong to a Claude Console organization that already has access, [sign in to the Claude Console](https://platform.claude.com) and switch to that organization. Then reload this page.
</Note>

By default, your server sends model calls to the Claude API. This page shows how to send them to a cloud provider, or to a model gateway that you run. To change the provider:

1. Put the sample from your provider’s section of this page in the server’s [settings file](https://platform.claude.com/docs/en/managed-agents/self-hosted/configuration-reference#where-settings-go).
2. Give the server the provider’s credential, as the same section shows.
3. [Restart your servers](https://platform.claude.com/docs/en/managed-agents/self-hosted/configuration-reference#apply-a-change-to-the-settings-file). On Docker Compose, if step 2 changed `.env` or `docker-compose.yml`, run `docker compose up -d` instead, because a restart doesn’t reread them.
4. [Check the provider](https://platform.claude.com/docs/en/managed-agents/self-hosted/inference-provider#check-the-provider).

The `inference.provider` setting takes these values:

| `inference.provider` | Model calls go to | The server authenticates with |
| ----- | ----- | ----- |
| `anthropic` (default) | The Claude API | `ANTHROPIC_API_KEY` |
| `bedrock` | Amazon Bedrock | Your AWS credential |
| `vertex` | Claude Models on Google Cloud (Google managed) | Google Application Default Credentials |
| `foundry` | Microsoft Foundry | A Foundry API key, or Microsoft Entra ID |
| `gateway` | A model gateway that you run | A key or token that your gateway accepts |

With any value other than `anthropic`, the server needs no Claude API key. It ignores `ANTHROPIC_API_KEY`, `ANTHROPIC_AUTH_TOKEN`, and `ANTHROPIC_BASE_URL`. The one exception is a [model gateway](https://platform.claude.com/docs/en/managed-agents/self-hosted/inference-provider#model-gateway) whose key you tell the server to read from one of those variables.

Agents name models by their Claude API IDs, such as `claude-opus-5-6`. The server translates the ID, so an agent definition works unchanged under any provider that serves that model. If the model is newer than your server’s release, you might need to [add it to the server’s settings](https://platform.claude.com/docs/en/managed-agents/self-hosted/inference-provider#use-a-newer-model).

Some tools and agent settings depend on the provider. Before you choose one, check [Feature support by inference provider](https://platform.claude.com/docs/en/managed-agents/self-hosted/inference-provider/feature-support).

## Give the server a cloud credential

How a cloud provider’s credential reaches the server depends on your install:

* **Docker Compose:** [Pass each variable and file to the server](https://platform.claude.com/docs/en/managed-agents/self-hosted/configuration-reference#pass-a-credential-to-the-compose-stack).
* **Kubernetes:** The server chart passes no AWS, Google Cloud, or Azure variables, so use your cloud’s workload identity. Create a service account with your cloud’s workload identity annotation, and set `server.serviceAccountName` to its name. The chart’s `values.yaml` names the annotation. On Azure Kubernetes Service, also set `server.azureWorkloadIdentity` to `true`.
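
The following sketch shows one way to set this up on Kubernetes. It assumes Amazon EKS with IAM roles for service accounts, so it uses the `eks.amazonaws.com/role-arn` annotation. The service account name and role ARN are hypothetical. Check the chart’s `values.yaml` for the annotation that your cloud needs.

```yaml
# service-account.yaml
apiVersion: v1
kind: ServiceAccount
metadata:
  name: cma-server-cloud # Hypothetical name.
  namespace: cma-server # The server's namespace.
  annotations:
    # Assumption: EKS with IAM roles for service accounts. The ARN is a placeholder.
    eks.amazonaws.com/role-arn: "arn:aws:iam::111122223333:role/cma-server-bedrock"
```

```yaml
# Server values file
server:
  serviceAccountName: cma-server-cloud # Must match metadata.name of the service account.
  #azureWorkloadIdentity: true # Azure Kubernetes Service only.
```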

## Amazon Bedrock

```yaml
inference:
  provider: bedrock
  region: us-east-1
  #model_id_prefix: global.anthropic.
  #model_id_overrides:
  #  claude-opus-5-6: us.anthropic.claude-opus-5-6
```

The server signs its calls with the credential that the AWS SDK’s default credential chain finds on the host, such as a task role or a pod identity. On a workstation, it can be the profile that `AWS_PROFILE` names, or the key pair in `AWS_ACCESS_KEY_ID` and `AWS_SECRET_ACCESS_KEY`.

In your AWS account, enable the models that you use. The AWS identity that the server signs with needs these permissions:

* `bedrock:InvokeModel` and `bedrock:InvokeModelWithResponseStream` on the models and inference profiles that you use.
* `bedrock:ListFoundationModels` and `bedrock:ListInferenceProfiles` on resource `*`. The server reads Amazon Bedrock’s model lists so that agents can use a model that’s newer than your server’s release. To stop the server from reading the lists, set `inference.list_models` to `false`.
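
These permissions could be written as an AWS CloudFormation managed policy, as in this minimal sketch. The resource name and statement IDs are hypothetical. The ARN patterns are assumptions that match the default `us.anthropic.` prefix, so narrow them to the models and profiles that you use.

```yaml
AWSTemplateFormatVersion: "2010-09-09"
Resources:
  CmaServerBedrockPolicy: # Hypothetical name.
    Type: AWS::IAM::ManagedPolicy
    Properties:
      PolicyDocument:
        Version: "2012-10-17"
        Statement:
          - Sid: InvokeModels
            Effect: Allow
            Action:
              - "bedrock:InvokeModel"
              - "bedrock:InvokeModelWithResponseStream"
            Resource:
              # Assumption: any Anthropic foundation model, in any region.
              - "arn:aws:bedrock:*::foundation-model/anthropic.*"
              # Assumption: inference profiles with the default prefix.
              - !Sub "arn:aws:bedrock:*:${AWS::AccountId}:inference-profile/us.anthropic.*"
          - Sid: ListModels # Lets the server read the model lists.
            Effect: Allow
            Action:
              - "bedrock:ListFoundationModels"
              - "bedrock:ListInferenceProfiles"
            Resource: "*"
```

Attach the policy to the role that the server uses. The foundation model ARN leaves the region open because a cross-region inference profile can route a call to a model in another region.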

By default, the server puts `us.anthropic.` before each model ID, so the resulting ID names a cross-region inference profile. To use another family of profiles, uncomment `model_id_prefix` and set it to that family’s prefix.
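
For example, a settings file that uses the `global.anthropic.` profiles and doesn’t read the model lists might look like this sketch. It assumes that your account has global profiles for the models that your agents name.

```yaml
inference:
  provider: bedrock
  region: us-east-1
  # Assumption: the account has global inference profiles for these models.
  model_id_prefix: global.anthropic.
  # The server doesn't read Amazon Bedrock's model lists.
  list_models: false
```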

## Claude Models on Google Cloud (Google managed)

```yaml
inference:
  provider: vertex
  region: us-east5
  project_id: my-project
  #model_id_overrides:
  #  claude-haiku-4-5: claude-haiku-4-5@20251001
```

`region` is required. It is a location of Google Cloud’s Agent Platform that offers the models you use, or `global`. `project_id` is the project that the calls are made in and billed to.

The server uses Google Application Default Credentials: the file that `GOOGLE_APPLICATION_CREDENTIALS` names, or the service account that Compute Engine, Cloud Run, or GKE attaches. That identity needs the `roles/aiplatform.user` role on the project. In the project, enable the `aiplatform.googleapis.com` API and the Claude models that you use.
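
On Docker Compose, a credential file has to be both mounted into the container and named in the variable. This sketch shows the idea. Put the file beside `docker-compose.yml`, and add a line for it to the `x-server-mounts` list in `docker-compose.yml`:

```yaml
# Mounted read-only.
- ./gcp-key.json:/etc/cma-server/gcp-key.json:ro
```

Add the variable’s name to the `environment:` list of the `cma-server` service:

```yaml
services:
  cma-server:
    environment:
      - GOOGLE_APPLICATION_CREDENTIALS
```

Then set its value in `.env`:

```bash
# The path inside the container, not the path on the host.
GOOGLE_APPLICATION_CREDENTIALS=/etc/cma-server/gcp-key.json
```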

## Microsoft Foundry

```yaml
inference:
  provider: foundry
  foundry:
    resource: my-resource
  #model_id_overrides:
  #  claude-opus-5-6: team-a-opus
```

`resource` is the name of your Foundry resource, the first part of its hostname: `<resource>.services.ai.azure.com`.

The credential comes from the server’s environment:

* **A Foundry API key:** Set `ANTHROPIC_FOUNDRY_API_KEY`. In the Compose stack, [pass the variable to the server](https://platform.claude.com/docs/en/managed-agents/self-hosted/configuration-reference#pass-a-credential-to-the-compose-stack). On Kubernetes, put the key in the `cma-server-upstream` Secret. With `earlierNames: true` in your server values file, the Secret has another name. Find it in [Earlier object and command names](https://platform.claude.com/docs/en/managed-agents/self-hosted/upgrade/special-cases#object-names).
* **Microsoft Entra ID:** Leave `ANTHROPIC_FOUNDRY_API_KEY` unset. The server then gets a token for a service principal, a workload identity on Azure Kubernetes Service, or a managed identity. The identity needs an Azure role on the Foundry resource that allows calls to its model deployments. For a service principal, set `AZURE_TENANT_ID`, `AZURE_CLIENT_ID`, and `AZURE_CLIENT_SECRET`.
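
For a service principal in the Compose stack, the three variables could be passed through from `.env`, as in this sketch. Add their names to the `environment:` list of the `cma-server` service, and set their values in `.env`.

```yaml
services:
  cma-server:
    environment:
      - AZURE_TENANT_ID
      - AZURE_CLIENT_ID
      - AZURE_CLIENT_SECRET
      # ANTHROPIC_FOUNDRY_API_KEY stays unset, so the server uses Microsoft Entra ID.
```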

A request to Foundry names a deployment, and the server sends the model ID as the deployment name. If a deployment has another name, map it with [`model_id_overrides`](https://platform.claude.com/docs/en/managed-agents/self-hosted/inference-provider#map-a-model-id-that-differs).

## Map a model ID that differs

Your cloud account can have a model under a different ID from the one that the server sends. In that case, uncomment the `model_id_overrides` lines in that provider’s sample, and map the Claude API ID to your account’s ID. Both IDs must name the same model, because the server builds each request for the model that the agent names.
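
As a minimal sketch, suppose that a Foundry deployment named `team-a-opus` serves `claude-opus-5-6`. The resource and deployment names are the placeholders from the Microsoft Foundry sample.

```yaml
inference:
  provider: foundry
  foundry:
    resource: my-resource # Placeholder resource name.
  model_id_overrides:
    # Key: the Claude API ID that agents name. Value: the ID in your account.
    # Assumption: the team-a-opus deployment serves this same model.
    claude-opus-5-6: team-a-opus
```

Agents still name `claude-opus-5-6`, and the server sends `team-a-opus` as the deployment name.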

## Model gateway

First check which requests your gateway accepts:

* **The same requests as the Claude API, with one long-lived credential:** Keep the default provider. Set `ANTHROPIC_BASE_URL` to the gateway’s address, and set `ANTHROPIC_API_KEY` or `ANTHROPIC_AUTH_TOKEN` to the credential that the gateway expects.

  * If you use `ANTHROPIC_AUTH_TOKEN`, remove `ANTHROPIC_API_KEY` in the same change. Otherwise, the server sends that key to the gateway instead. The key is in `.env` on Docker Compose. On Kubernetes, it’s in the `cma-server-upstream` Secret. If your server values file has `earlierNames: true`, find the Secret’s name in [Earlier object and command names](https://platform.claude.com/docs/en/managed-agents/self-hosted/upgrade/special-cases#object-names).
  * On Docker Compose, set these variables in `.env`, not in your shell. Your shell’s values override the ones in `.env`, so put `env -u ANTHROPIC_BASE_URL -u ANTHROPIC_API_KEY -u ANTHROPIC_AUTH_TOKEN` in front of each `docker compose` command.

* **The same requests as the Claude API, but with short-lived tokens, a credential in another header, or its own model IDs:** Set `inference.provider` to `gateway` and `inference.gateway.format` to `anthropic-messages`.

* **Amazon Bedrock’s InvokeModel format:** Set `inference.provider` to `gateway` and `inference.gateway.format` to `bedrock-invoke`.

* **The `rawPredict` format of Claude Models on Google Cloud (Google managed):** Set `inference.provider` to `gateway` and `inference.gateway.format` to `vertex-raw-predict`.

Before you restart your servers, configure your gateway to handle model calls as follows:

* **Thinking:** In Claude API requests, forward the whole `anthropic-beta` header and the `thinking.block_binding` request field. They let models keep their [earlier thinking](https://platform.claude.com/docs/en/managed-agents/self-hosted/configuration-reference#earlier-thinking).
* **Streaming:** Pass on streamed replies as they arrive, or [long replies can fail](https://platform.claude.com/docs/en/managed-agents/self-hosted/troubleshooting#long-replies-fail).
* **Caching:** Add no [`cache_control` breakpoints](https://platform.claude.com/docs/en/build-with-claude/prompt-caching) if you keep the default provider. Add at most one if you use the `gateway` provider. If your gateway adds more, some turns can fail.

This sample sets `inference.provider` to `gateway` and `inference.gateway.format` to `bedrock-invoke` for a gateway that takes one long-lived key. Put the key in an environment variable and name the variable, never the value:

```yaml
inference:
  provider: gateway
  gateway:
    url: "https://llm-gateway.example.com/v1/model/{model}/invoke"
    format: bedrock-invoke
    # Quote every model_map value.
    model_map:
      claude-opus-5-6: "us.anthropic.claude-opus-5-6"
      claude-sonnet-5: "us.anthropic.claude-sonnet-5"
  credentials:
    supplier: env
    env: { var: LLM_GATEWAY_KEY }
    send_as: { header: x-api-key }
```

* `url` is the gateway’s model route. `{model}` marks where the model ID goes. The URL must start with `https://` and end in `/invoke`.

* `model_map` maps each model ID that an agent can name to the ID that the gateway expects. The server refuses a model that has no entry.

* `send_as` names the header that carries the key. Without it, the server sends `Authorization: Bearer <key>`.

* In the Compose stack, [pass the variable](https://platform.claude.com/docs/en/managed-agents/self-hosted/configuration-reference#pass-a-credential-to-the-compose-stack) to the server.

* On Kubernetes, put the key in the `cma-server-upstream` Secret before you run `helm install` or `helm upgrade`, because a new server pod doesn’t start while the Secret lacks it:

  * With `earlierNames: true` in your server values file, the Secret has another name. Find it in [Earlier object and command names](https://platform.claude.com/docs/en/managed-agents/self-hosted/upgrade/special-cases#object-names).
  * Store the key under the name that `env` gives. In this sample, that’s `LLM_GATEWAY_KEY`. The server chart then passes that variable to the servers.
  * The name takes capital letters, digits, and underscores. The chart refuses a name that it or the server uses for something else, such as `HTTPS_PROXY`.
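
For this sample, the Kubernetes Secret might look like the following sketch. The key value is a placeholder. If the Secret already exists, add the key to it rather than replacing it, so that its other keys stay in place.

```yaml
apiVersion: v1
kind: Secret
metadata:
  name: cma-server-upstream # Another name if earlierNames is true.
  namespace: cma-server # The server's namespace.
type: Opaque
stringData:
  # Must match inference.credentials.env.var in the settings file.
  LLM_GATEWAY_KEY: "replace-with-your-gateway-key" # Placeholder value.
```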

For `format: anthropic-messages`, replace the `gateway` block with this one:

```yaml
inference:
  gateway:
    url: "https://llm-gateway.example.com/v1/messages"
    format: anthropic-messages
    # Quote every model_map value.
    model_map:
      claude-opus-5-6: "corp-claude-opus"
      claude-sonnet-5: "corp-claude-sonnet"
```

Here, `url` is the whole URL of the gateway’s Messages route, with no `{model}`.

To keep a model’s earlier thinking with this format, first check that your gateway forwards `anthropic-beta` and `thinking.block_binding`. Then set `inference.thinking_binding` to `true`. If the gateway drops either one, turns can fail.
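
Put together, the settings could look like this sketch. It reuses the placeholder URL, model IDs, and `credentials` block from the samples on this page, and it assumes that the gateway forwards both the header and the field.

```yaml
inference:
  provider: gateway
  # Assumption: the gateway forwards anthropic-beta and thinking.block_binding.
  thinking_binding: true
  gateway:
    url: "https://llm-gateway.example.com/v1/messages" # Placeholder URL.
    format: anthropic-messages
    # Quote every model_map value.
    model_map:
      claude-opus-5-6: "corp-claude-opus"
      claude-sonnet-5: "corp-claude-sonnet"
  credentials:
    supplier: env
    env: { var: LLM_GATEWAY_KEY }
    send_as: { header: x-api-key }
```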

For `format: vertex-raw-predict`, replace the `gateway` block with this one:

```yaml
inference:
  gateway:
    url: "https://llm-gateway.example.com/v1/projects/my-project/locations/global/publishers/anthropic/models/{model}:rawPredict"
    format: vertex-raw-predict
    # Quote every model_map value.
    model_map:
      claude-opus-5-6: "claude-opus-5-6"
      claude-sonnet-5: "claude-sonnet-5"
```

Here, `url` is the gateway’s `rawPredict` route, and it must end in `/{model}:rawPredict`. A `model_map` value can’t contain a colon. The `credentials` block stays as it is. The server sends your gateway’s own credential and gets no Google credential.

[Configuration reference](https://platform.claude.com/docs/en/managed-agents/self-hosted/configuration-reference#model-gateway) lists the gateway’s other settings, such as `streaming`, and the `inference.headers` setting.

### Short-lived tokens

If your gateway takes short-lived tokens, replace the `credentials` block with this one:

```yaml
inference:
  credentials:
    supplier: oauth_exchange
    assertion:
      url: "https://app.example.com/assertion"
      auth: { type: mtls, cert_file: /etc/callback/client.pem, key_file: /etc/callback/client.key }
    exchange:
      token_url: "https://login.example.com/oauth2/token"
      grant_type: "urn:ietf:params:oauth:grant-type:jwt-bearer"
```

The server then gets each token in two steps. First, it calls an HTTP callback that you build. The callback returns an assertion, a signed statement that’s usually a JSON Web Token (JWT). Then the server exchanges the assertion at your OAuth token endpoint for the access token that it sends to the gateway.

* `auth` is how the server authenticates to the callback. The sample uses a client certificate. To use a bearer token that the server reads from a file, set `auth: { type: bearer_file, token_file: /etc/callback/token }`.
* `exchange` names your OAuth token endpoint. By default, the server sends that endpoint only `grant_type` and the assertion. If the endpoint requires more, add `client_id`, `scope`, `params`, or `auth` to `exchange`. For their values, see [Short-lived gateway tokens](https://platform.claude.com/docs/en/managed-agents/self-hosted/configuration-reference#short-lived-gateway-tokens).
* If those fields aren’t enough, leave out `exchange`. Have your callback get the access token itself and return it in the `assertion` field, which the server then sends to the gateway.
* On Kubernetes, put the certificate files and any client secret in a Secret and name it in the chart’s `server.extensionFiles.secretName`. Point `cert_file`, `key_file`, and `secret_file` at their paths under `/run/cma-server/extension-files/`.
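
On Kubernetes, the two halves of that setup might look like this sketch. The Secret name `callback-client` is hypothetical. The sketch assumes that the Secret has the keys `client.pem` and `client.key`, and that each key appears as a file of the same name in the directory.

```yaml
# Server values file
server:
  extensionFiles:
    secretName: callback-client # Hypothetical Secret with client.pem and client.key.
```

```yaml
# Settings file
inference:
  credentials:
    supplier: oauth_exchange
    assertion:
      url: "https://app.example.com/assertion"
      auth:
        type: mtls
        # Assumption: each Secret key is mounted as a file with the same name.
        cert_file: /run/cma-server/extension-files/client.pem
        key_file: /run/cma-server/extension-files/client.key
    exchange:
      token_url: "https://login.example.com/oauth2/token"
      grant_type: "urn:ietf:params:oauth:grant-type:jwt-bearer"
```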

The server sends the callback a `POST` request with this body:

```json
{
  "version": 1,
  "purpose": "inference",
  "session": {
    "id": "sesn_011CZkZAtmR3yMPDzynEDxu7",
    "agent_id": "agent_011CYm1BLqPXpQRk5khsSXrs",
    "environment_id": "env_01595EKxaaTTGwwY3kyXdtbs"
  },
  "principal": {
    "issuer": "https://login.example.com/oauth2/default",
    "subject": "00u1a2b3c4d5e6f7g8h9"
  },
  "request_id": "req_011CSHoEeqs5C35K2UUqR7Fy"
}
```

`principal` is the caller that created the session. For a [single sign-on](https://platform.claude.com/docs/en/managed-agents/self-hosted/configure#single-sign-on) caller, `issuer` is that caller’s `issuer_url`, and `subject` is the caller’s subject. For the server API key, `principal` is `{"issuer": "cma", "subject": "server"}`. Have the callback ignore fields that it doesn’t know.

The callback answers with status `200` and this body:

```json
{ "assertion": "<signed JWT>", "reuse": "session" }
```

`reuse` says which sessions can use the token. With `session`, the default, only the session in the request can, which suits a token that names one user. With `deployment`, sessions share the token, so return `deployment` only for a token that names your organization and no person.
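
When you build the callback, it can help to write the request and response down as an API description. This OpenAPI sketch is inferred from the two sample bodies and isn’t an official schema. The `/assertion` path comes from the sample URL, and the field types come from the sample bodies.

```yaml
openapi: 3.1.0
info: { title: "Credential callback (sketch)", version: "1" }
paths:
  /assertion:
    post:
      requestBody:
        required: true
        content:
          application/json:
            schema:
              type: object
              additionalProperties: true # Accept and ignore unknown fields.
              properties:
                # Types follow the sample request.
                version: { type: integer }
                purpose: { type: string }
                request_id: { type: string }
                session:
                  type: object
                  properties:
                    id: { type: string }
                    agent_id: { type: string }
                    environment_id: { type: string }
                principal:
                  type: object
                  properties:
                    issuer: { type: string }
                    subject: { type: string }
      responses:
        "200":
          description: An assertion, or an access token if exchange is left out.
          content:
            application/json:
              schema:
                type: object
                properties:
                  assertion: { type: string }
                  reuse:
                    type: string
                    enum: [session, deployment]
                    default: session
```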

If the callback or the token endpoint fails, the turn ends with a `session.error` event of type `model_request_failed_error`, and the session stays usable. The reason is in the server log, on a line that contains `credential supplier failed`.

If the token endpoint’s reply has no `expires_in` and the token has no `exp` claim, the server sends the token but doesn’t store it. It then asks for another token on every model call.

For the other settings, such as `renew_before` and `ca_file`, see the Configuration reference’s tables of [model gateway settings](https://platform.claude.com/docs/en/managed-agents/self-hosted/configuration-reference#model-gateway) and [short-lived token settings](https://platform.claude.com/docs/en/managed-agents/self-hosted/configuration-reference#short-lived-gateway-tokens).

### Microsoft Entra ID tokens

If your gateway checks Microsoft Entra ID tokens against its own app registration, replace the `credentials` block with this one:

```yaml
inference:
  credentials:
    supplier: azure
    azure: { scope: "api://11111111-2222-3333-4444-555555555555/.default" }
```

`scope` is the application ID URI or the application ID of the gateway’s app registration, followed by `/.default`. Name only the gateway’s own registration. A token for another resource would let whoever runs the gateway act as the server there.
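
This sketch shows the other form of `scope`, the application ID, in a complete gateway configuration. The GUID, URL, and mapped model ID are placeholders, and the `anthropic-messages` format is an assumption about your gateway.

```yaml
inference:
  provider: gateway
  gateway:
    url: "https://llm-gateway.example.com/v1/messages" # Placeholder URL.
    format: anthropic-messages # Assumption: the gateway accepts Claude API requests.
    # Quote every model_map value.
    model_map:
      claude-opus-5-6: "corp-claude-opus"
  credentials:
    supplier: azure
    # Placeholder: the application ID of the gateway's own app registration.
    azure: { scope: "11111111-2222-3333-4444-555555555555/.default" }
```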

The token is issued to the server’s own Azure identity. Set up that identity as the Microsoft Entra ID option under [Microsoft Foundry](https://platform.claude.com/docs/en/managed-agents/self-hosted/inference-provider#microsoft-foundry) describes. If the registration requires an app role, assign that role to the identity before you start the server. A later assignment takes effect only when the server gets another token.

The token names that identity and no person, so a gateway that must know which person is calling needs `oauth_exchange`. Run a turn through your gateway, under the identity that your servers will use, before you rely on this supplier.

## Check the provider

After you change the settings and [restart your servers](https://platform.claude.com/docs/en/managed-agents/self-hosted/configuration-reference#apply-a-change-to-the-settings-file), look for this line in the server log. It says that the server found a credential for the provider:

```text wrap
level=INFO msg="upstream credential resolved" provider=bedrock
```

The line doesn’t prove that your account has a model enabled. A missing model shows up as a `session.error` on the first turn that uses it.

A gateway that you name in `ANTHROPIC_BASE_URL` might reject the [server-side fallback](https://platform.claude.com/docs/en/build-with-claude/refusals-and-fallback/server-side-fallback) field or header. If every turn fails for that reason, set `inference.model_fallback` to `false` in the [settings file](https://platform.claude.com/docs/en/managed-agents/self-hosted/configuration-reference#where-settings-go).
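
A minimal sketch of that setting, assuming that you kept the default provider and set `ANTHROPIC_BASE_URL` in the server’s environment:

```yaml
inference:
  provider: anthropic # The default. Assumption: ANTHROPIC_BASE_URL names the gateway.
  # For a gateway that rejects the server-side fallback field or header.
  model_fallback: false
```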

## Use a newer model

To use a model that’s newer than your server’s release, follow the row for your provider. If you change a setting, [restart your servers](https://platform.claude.com/docs/en/managed-agents/self-hosted/configuration-reference#apply-a-change-to-the-settings-file).

| `inference.provider` | What to do |
| ----- | ----- |
| `anthropic` or `bedrock` | Usually nothing. The server finds the model in the provider’s model list. |
| `vertex` or `foundry` | Add the model to [`model_id_overrides`](https://platform.claude.com/docs/en/managed-agents/self-hosted/inference-provider#map-a-model-id-that-differs). If your account uses the Claude API ID, map that ID to itself. |
| `gateway` | Add the model to [`model_map`](https://platform.claude.com/docs/en/managed-agents/self-hosted/inference-provider#model-gateway), as you do for every model. |
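
For the `vertex` row, the change might look like this sketch. `claude-example-9` is a hypothetical model ID that stands in for the newer model, and the sketch assumes that your project serves the model under its Claude API ID.

```yaml
inference:
  provider: vertex
  region: us-east5
  project_id: my-project
  model_id_overrides:
    # Hypothetical ID. Assumption: the account uses the Claude API ID, so it maps to itself.
    claude-example-9: claude-example-9
```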

With `anthropic` or `bedrock`, saving an agent fails with `model is not supported` if the server hasn’t found the model. Check for these causes:

* **The server can’t read the model list:** With `bedrock`, check the [list permissions and `inference.list_models`](https://platform.claude.com/docs/en/managed-agents/self-hosted/inference-provider#amazon-bedrock). With `anthropic`, a gateway in `ANTHROPIC_BASE_URL` might not serve the list. To use the model without the list, add a [model entry](https://platform.claude.com/docs/en/managed-agents/self-hosted/configuration-reference#model-entries).
* **Amazon Bedrock lists the model under another ID:** For example, the model has no [inference profile](https://platform.claude.com/docs/en/build-with-claude/claude-on-amazon-bedrock-legacy#api-model-ids) whose ID starts with your `model_id_prefix`. [Map the model ID](https://platform.claude.com/docs/en/managed-agents/self-hosted/inference-provider#map-a-model-id-that-differs).

With any provider, `system.message` events are off by default for a newer model. Before you turn them on, see `system_message_supported` in [Model entries](https://platform.claude.com/docs/en/managed-agents/self-hosted/configuration-reference#model-entries).

If you add a model entry, set its `effort_default`. Otherwise, the model can inherit an earlier model’s default effort level.