---
title: Single sign-on
url: https://platform.claude.com/docs/en/managed-agents/self-hosted/configure
description: Let people and services call your self-hosted Claude Managed Agents server with tokens from your identity provider.
---

<Note>
  To request access to self-hosted Claude Managed Agents, contact your Anthropic account team. If you belong to a Claude Console organization that already has access, [sign in to the Claude Console](https://platform.claude.com) and switch to that organization. Then reload this page.
</Note>

By default, your server accepts one shared key, the [server API key](https://platform.claude.com/docs/en/managed-agents/self-hosted#the-three-credentials). With single sign-on, each person or service can also call the server with a token from your OpenID Connect (OIDC) identity provider. The server assigns the caller a role based on the groups in the token. The server API key keeps working as an administrator credential.

This page explains how to add your identity provider, what each role can do, and how to let people log in from a terminal or sign in to the console on your server.

## Add your identity provider

<Steps>
  <Step title="Register the server in your identity provider">
    Register the server as an API with an identifier such as `api://cma-server`, and have clients request tokens for that identifier.
  </Step>

  <Step title="List the identity provider in the settings file">
    <Warning>
      Some providers, such as Google and GitHub Actions, sign tokens for all their customers under one issuer URL. With these providers, outsiders can get a token for your audience, so the `roles` entries in this step’s sample aren’t safe. If your provider works this way, follow [Providers that other organizations share](https://platform.claude.com/docs/en/managed-agents/self-hosted/configure#shared-issuer) when you write the entry.
    </Warning>

    Add an entry under `auth.issuers` in the [settings file](https://platform.claude.com/docs/en/managed-agents/self-hosted/configuration-reference#where-settings-go):

    ```yaml
    auth:
      issuers:
        - name: okta
          issuer_url: https://login.example.com/oauth2/default
          audiences: [api://cma-server]
          roles:
            - group: cma-admins
              role: admin
            - group: "eng-*"
              role: developer
    ```

    * `name` labels the issuer in log lines, and the server records it as part of the creator of each resource. Don’t change it once people have created resources.
    * `issuer_url` must equal the `iss` claim of your tokens.
    * `audiences` lists the values that a token’s `aud` claim can carry, such as the identifier from the first step.
    * `roles` maps a group to `admin`, `developer`, or `user`. If a token’s groups match more than one entry, the highest matching role wins.
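
    The following sketch mimics how the sample’s two `roles` entries might resolve for a token’s groups. It isn’t the server’s code. The `resolve_role` function and the group names passed to it are hypothetical, and it assumes that `admin` outranks `developer` and that `*` matches like a shell wildcard.

    ```bash
    # Hypothetical helper: print the highest role that the given groups match.
    # Assumptions: admin outranks developer, and "*" works like a shell wildcard.
    resolve_role() {
      best=none
      for group in "$@"; do
        case "$group" in
          cma-admins) best=admin ;;
          # Don't let a developer match replace an admin match.
          eng-*) [ "$best" = admin ] || best=developer ;;
        esac
      done
      echo "$best"
    }

    resolve_role eng-platform              # developer
    resolve_role eng-platform cma-admins   # admin
    resolve_role sales                     # none
    ```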

    For the other fields, see [Issuer entries](https://platform.claude.com/docs/en/managed-agents/self-hosted/configuration-reference#issuer-entries). If your provider is Microsoft Entra ID, also see [Microsoft Entra ID](https://platform.claude.com/docs/en/managed-agents/self-hosted/configure#microsoft-entra-id).
  </Step>

  <Step title="Restart your servers and check sign-in">
    [Restart your servers](https://platform.claude.com/docs/en/managed-agents/self-hosted/configuration-reference#apply-a-change-to-the-settings-file). A caller sends the token as `Authorization: Bearer <token>` on any route that accepts the server API key.

    For every request that a token authenticates, the server logs `auth=oidc`, the issuer’s `name`, and the caller’s subject (`sub=`).
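
    One way to check sign-in is to send a token with `curl` and look at the status code. This is a minimal sketch: the `check_sign_in` function is hypothetical. Pass it the URL of a route that every role can read, such as `/v1/environments`. It also sends the `anthropic-version` and `anthropic-beta` headers.

    ```bash
    # Hypothetical helper: send a token to a URL and describe the status code.
    # Pass a URL that any role can read, such as /v1/environments.
    check_sign_in() {
      code=$(curl --silent --output /dev/null --write-out '%{http_code}' \
        --header "Authorization: Bearer $2" \
        --header "anthropic-version: 2026-10-21" \
        --header "anthropic-beta: managed-agents-2026-04-01" "$1")
      case "$code" in
        2??) echo "signed in" ;;
        401) echo "401: the token failed a check" ;;
        403) echo "403: the token holds no role" ;;
        *) echo "unexpected status: $code" ;;
      esac
    }

    # Usage, with your own server and token:
    #   check_sign_in "https://cma.example.com/v1/environments" "$TOKEN"
    ```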
  </Step>
</Steps>

### If sign-in fails

| Response | Cause | The server’s log line contains |
| ----- | ----- | ----- |
| `401` | The token failed a check. The log line has the reason. | `oidc token` |
| `403` | The token’s groups match no `roles` entry. | `token holds no role` |
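
For either response, it can help to compare the token’s claims with your issuer entry: `iss` with `issuer_url`, `aud` with `audiences`, and the groups with `roles`. The following sketch prints the claims, assuming that the token is a signed JWT with three dot-separated parts. The `jwt_claims` function is hypothetical, and it doesn’t verify the signature.

```bash
# Hypothetical helper: print the JSON claims of a JWT.
# Assumption: the token has the form header.payload.signature.
# This only decodes the payload. It does NOT verify the signature.
jwt_claims() {
  # Take the second part and convert base64url to standard base64.
  payload=$(printf '%s' "$1" | cut -d. -f2 | tr '_-' '/+')
  # Restore the "=" padding that JWTs leave out.
  while [ $(( ${#payload} % 4 )) -ne 0 ]; do
    payload="${payload}="
  done
  printf '%s' "$payload" | base64 --decode
}

# Usage, with your own token:
#   jwt_claims "$TOKEN"
```

A token is a credential, so decoding it on your own machine is safer than pasting it into a website.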

### Microsoft Entra ID

Entra ID differs from other providers in two ways. The server settings for both go in the issuer entry:

* **The person:** Entra ID gives a person a different `sub` in each client application, so with the default setting the server would record one person as several creators. Set `subject_claim: oid`, because a person’s `oid` stays the same across applications.
* **The groups:** Entra ID leaves the `groups` claim out of a token if the person belongs to many groups. That person then matches no `roles` entry. To prevent this, have Entra ID emit only the groups assigned to the application. Alternatively, assign app roles to people in Entra ID, and set `groups_claim: roles` so that the server reads app roles in place of groups.
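
An entry that uses app roles might look like the following sketch. It assumes v2.0 access tokens, whose `aud` claim is the client ID of the API registration. The `name`, the app role values, and the values in angle brackets are placeholders, so copy `issuer_url` and `audiences` from the `iss` and `aud` claims of your own tokens.

```yaml
auth:
  issuers:
    - name: entra  # placeholder label
      # Assumption: v2.0 tokens. Use the exact `iss` value from your tokens.
      issuer_url: https://login.microsoftonline.com/<tenant-id>/v2.0
      audiences: ["<api-client-id>"]
      subject_claim: oid   # one creator per person across client applications
      groups_claim: roles  # read app roles in place of groups
      roles:
        # Hypothetical app role values defined in Entra ID
        - group: Cma.Admin
          role: admin
        - group: Cma.User
          role: user
```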

### Providers that other organizations share

If your provider has one `issuer_url` for all its customers, only your `roles` entries keep outsiders out. Follow these rules in the issuer entry:

* Set `groups_claim` to a claim whose values only your own callers hold, such as `repository_owner_id` for GitHub Actions. For Google, use `sub`, because Google’s tokens have no groups. Don’t match on `email`, because a personal account can have a company address.
* List each of those values in quotes as a `group`, with no `*` or `?`. Delete every other `roles` entry.
* Don’t set `default_role`.
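
For GitHub Actions, an entry that follows these rules might look like the following sketch. The `name`, the owner ID, and the choice of the `user` role are placeholders, and the audience is the sample identifier from earlier on this page.

```yaml
auth:
  issuers:
    - name: github-actions  # placeholder label
      issuer_url: https://token.actions.githubusercontent.com
      audiences: [api://cma-server]
      groups_claim: repository_owner_id
      roles:
        # Placeholder: your organization's numeric ID, in quotes, with no * or ?
        - group: "12345678"
          role: user
      # No other roles entries, and no default_role
```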

If your own authorization service replaces the built-in roles, the server doesn’t read `roles`, so that service must refuse outsiders.

## What each role can do

| Role | Agents, skills, sessions, vaults, and memory stores | Environments |
| ----- | ----- | ----- |
| `admin`, and the server API key | Sees and changes everything | Creates, changes, and deletes them, and creates their keys |
| `developer` or `user` | Sees and changes only what that caller created | Lists them, reads them, and runs sessions in them |

`developer` and `user` have the same access to these resources. A caller with either role:

* **Can’t see a resource that someone else created.** The resource is absent from lists, and a request for its ID gets the same answer as a request for an unknown ID. That includes everything created with the server API key before you turned on single sign-on.
* **Can’t share a resource** with another caller or a group.
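
The visibility rule can be sketched as a single check. This isn’t the server’s code: the `can_see` function is hypothetical, and the `issuer:subject` strings are only an assumed way to write a creator’s identity.

```bash
# Hypothetical helper: succeed if the caller can see the resource.
# Assumption: identities are written as "issuer:subject" for illustration.
can_see() {
  role=$1
  caller=$2
  creator=$3
  # Administrators see everything. Other roles see only what they created.
  [ "$role" = admin ] || [ "$caller" = "$creator" ]
}

can_see developer okta:alice okta:alice && echo visible   # visible
can_see developer okta:alice okta:bob || echo hidden      # hidden
can_see admin okta:carol okta:bob && echo visible         # visible
```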

The two roles differ if your server forwards session metadata to other services in request headers or agent tokens. A `developer` can set the forwarded keys to any value, but a `user` who sets one gets a `403` error. Those services might rely on the values, so give `developer` only to people you trust to choose them. Give everyone else `user`.

Map `admin` to exact group names, not patterns. An administrator can also start a session that uses any user’s vault, so give the role only to groups that you trust with every user’s MCP tokens.
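
A `roles` list that follows this advice might look like the following sketch. The `cma-integrators` group is hypothetical, and the other group names come from the earlier sample. The wildcard entry is safe only if your provider doesn’t share its issuer URL with other organizations.

```yaml
roles:
  - group: cma-admins       # exact name, trusted with every user's vault
    role: admin
  - group: cma-integrators  # hypothetical group, trusted to set forwarded keys
    role: developer
  - group: "eng-*"          # everyone else in these groups
    role: user
```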

## Let developers log in from a terminal

Developers can log in through your identity provider and then use the `ant` CLI under their own identity. You do the first two steps, and each developer does the last two.

<Steps>
  <Step title="Register an application in your identity provider">
    Register a native (“public”) application that has:

    * No client secret
    * The authorization code grant with PKCE
    * The redirect URI `http://127.0.0.1/callback`

    Some providers need one of the [other redirect URIs](https://platform.claude.com/docs/en/managed-agents/self-hosted/configure#other-redirect-uris).
  </Step>

  <Step title="Add the application to the issuer entry">
    Add `login_client_id` and `login_scopes` to the issuer entry:

    ```yaml
    login_client_id: 0oa1b2c3d4e5f6g7h8i9
    login_scopes: [openid, cma-server.access]
    ```

    `login_scopes` lists the scopes that your provider needs to issue a token whose `aud` claim is in the issuer entry’s `audiences` list.
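
    As a sketch of where the two fields sit, here is the earlier sample entry with them added. All values are the sample values from this page, so replace them with your own.

    ```yaml
    auth:
      issuers:
        - name: okta
          issuer_url: https://login.example.com/oauth2/default
          audiences: [api://cma-server]
          # Sample values: use your native application's client ID and scopes.
          login_client_id: 0oa1b2c3d4e5f6g7h8i9
          login_scopes: [openid, cma-server.access]
          roles:
            - group: cma-admins
              role: admin
            - group: "eng-*"
              role: developer
    ```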

    Then, [restart your servers](https://platform.claude.com/docs/en/managed-agents/self-hosted/configuration-reference#apply-a-change-to-the-settings-file).
  </Step>

  <Step title="Log in">
    Each developer runs the `login` command from the top-level directory of the extracted archive:

    ```bash
    ./cma-server-admin login https://cma.example.com
    ```

    The server’s URL must use `https://`, or `http://` with the host `localhost`, `127.0.0.1`, or `::1`. If the application uses one of the [other redirect URIs](https://platform.claude.com/docs/en/managed-agents/self-hosted/configure#other-redirect-uris), add the matching flag to the command.

    The command opens the provider’s sign-in page in a browser and then writes an `ant` CLI profile named `cma-server`.
  </Step>

  <Step title="Point the ant CLI at the server">
    Each developer keeps one terminal for this server and sets `ANTHROPIC_BASE_URL` there to the URL that `login` used. A new terminal needs the same command:

    ```bash
    export ANTHROPIC_BASE_URL=https://cma.example.com
    ```

    Without the variable, `ant` can send a request to `api.anthropic.com` instead of your server, even if you pass or activate the profile. For example, `ant beta:worker` commands ignore `--profile`, and other commands stop using the active profile after `ant auth logout`. Any key, secret, or other data in the request then goes to `api.anthropic.com` too.

    Don’t run Claude Code or `docker compose` in that terminal, because they read the same variable.

    With the variable set, `ant beta:worker` commands reach your server. To use the profile with other `ant` commands, pass `--profile cma-server`. If you also use Claude Code, make sure that a different profile is the default. Otherwise, Claude Code can send your token to the Claude API.
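
    To guard against a terminal where the variable is missing, a developer could wrap `ant` in a small check. This is a sketch: the `cma_ant` function is hypothetical, and it assumes that `ant` accepts `--profile` before the subcommand.

    ```bash
    # Hypothetical wrapper: run ant only when it points at your server.
    # Assumption: ant accepts --profile before the subcommand.
    cma_ant() {
      if [ "${ANTHROPIC_BASE_URL:-}" != "https://cma.example.com" ]; then
        echo "Set ANTHROPIC_BASE_URL to the server's URL first." >&2
        return 1
      fi
      ant --profile cma-server "$@"
    }

    # Usage, in the terminal that you keep for this server:
    #   cma_ant <subcommand>
    ```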
  </Step>
</Steps>

If a developer’s worker sent its environment key to `api.anthropic.com`, [replace the key](https://platform.claude.com/docs/en/managed-agents/self-hosted/kubernetes#replace-an-environment-key-for-your-own-workers).

When the token expires, the developer runs `login` again. To have the `ant` CLI renew the token instead, add `offline_access` to `login_scopes`.
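
With the sample scopes from this page, the setting might look like the following sketch. It assumes that your provider allows refresh tokens for the application, which some providers make you turn on separately.

```yaml
# Assumption: the provider issues refresh tokens to this application.
login_scopes: [openid, cma-server.access, offline_access]
```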

### Other redirect URIs

| Provider | Redirect URI to register | Flag that developers add to the `login` command |
| ----- | ----- | ----- |
| Microsoft Entra ID | `http://localhost/callback` | `-listen localhost:0` |
| A provider that requires the port in the redirect URI | A URI with a fixed port, such as `http://127.0.0.1:8123/callback` | `-listen 127.0.0.1:8123` |

To list the other flags, add `-h` to the `login` command.

## Let people sign in to the console on your server

The console on your server signs people in through the application that you registered for the [terminal login](https://platform.claude.com/docs/en/managed-agents/self-hosted/configure#let-developers-log-in-from-a-terminal). To finish its setup, see [Set up sign-in](https://platform.claude.com/docs/en/managed-agents/self-hosted/console#set-up-sign-in).
