---
title: Self-hosted Claude Managed Agents troubleshooting
url: https://platform.claude.com/docs/en/managed-agents/self-hosted/troubleshooting
description: Fix failed upgrades and rollbacks, stalled sessions, and missing tools in self-hosted Claude Managed Agents.
---

<Note>
  To request access to self-hosted Claude Managed Agents, contact your Anthropic account team. If you belong to a Claude Console organization that already has access, [sign in to the Claude Console](https://platform.claude.com) and switch to that organization. Then reload this page.
</Note>

Unless you’re partway through an upgrade or a rollback, first make sure that you [run the latest release](https://platform.claude.com/docs/en/managed-agents/self-hosted/upgrade) of self-hosted Claude Managed Agents. If you’re still setting up, start with [quickstart troubleshooting](https://platform.claude.com/docs/en/managed-agents/self-hosted/quickstart#troubleshooting) or the [fixes for failed sign-ins](https://platform.claude.com/docs/en/managed-agents/self-hosted/configure#if-sign-in-fails).

## Read the logs

The migration log covers the database schema change that runs before your servers start. The server log covers what happens afterward.

<Tabs>
  <Tab title="Kubernetes">
    Set `$server` to the name of your server’s Deployment:

    ```bash
    server=$(kubectl -n cma-server get deployment -l anthropic.com/role=server -o jsonpath='{.items[*].metadata.name}')
    echo "$server"
    ```

    If the output is empty, check that `kubectl` points to the right cluster.

    In the same terminal, print the migration log and the end of each server’s log:

    ```bash
    # Migration log
    kubectl -n cma-server logs "job/${server}-migrate"
    # Last 20 lines from each server, prefixed with the pod name
    kubectl -n cma-server logs -l anthropic.com/role=server --prefix --tail=20
    ```

    To search the whole server log, use `--tail=-1` instead.

    During an upgrade or a rollback, read the migration log while `helm upgrade` is still waiting. That log can disappear when the migration’s Job stops retrying.
  </Tab>

  <Tab title="Docker Compose">
    In the Compose directory, where `docker-compose.yml` is, print both logs:

    ```bash
    docker compose logs migrate cma-server
    ```
  </Tab>
</Tabs>
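
Because the migration log can disappear on Kubernetes, you might want a copy on disk. This minimal sketch combines the lookup and log commands and saves the output. The function name `save_migration_log` and the default file `migrate.log` are hypothetical, and the sketch assumes a single server Deployment.

```bash
# Hypothetical helper: follow the migration log and append it to a local file.
save_migration_log() {
  local out="${1:-migrate.log}"
  local server
  # Assumes that exactly one Deployment has this label.
  server=$(kubectl -n cma-server get deployment -l anthropic.com/role=server \
    -o jsonpath='{.items[*].metadata.name}')
  if [ -z "$server" ]; then
    echo "No server Deployment found. Check your kubectl context." >&2
    return 1
  fi
  # tee -a keeps output from earlier attempts in the same file.
  kubectl -n cma-server logs --follow "job/${server}-migrate" | tee -a "$out"
}
```

Run `save_migration_log` in a second terminal while `helm upgrade` waits. It follows one pod, so run it again if the Job retries.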

## Upgrades

When an upgrade fails, [read the logs](https://platform.claude.com/docs/en/managed-agents/self-hosted/troubleshooting#read-the-logs), fix the cause, and [start the new release](https://platform.claude.com/docs/en/managed-agents/self-hosted/upgrade#start-the-new-release) again. The migration is safe to repeat. If its log is gone on Kubernetes, rerun `helm upgrade` and read the log while Helm waits.

### `helm upgrade` hangs or times out

Check on the migration before you run `helm upgrade` again. Its Job keeps running after Helm times out, and another attempt restarts any unfinished index build.

[Read the logs](https://platform.claude.com/docs/en/managed-agents/self-hosted/troubleshooting#read-the-logs) and then check the Job’s status with `kubectl -n cma-server get job $server-migrate` in the same terminal. If the log shows no problem, a large database might only need more time. Wait for the Job to finish and then run `helm upgrade` again.
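
One way to wait is to poll the Job’s status conditions until Kubernetes marks it `Complete` or `Failed`. In this sketch, the name `wait_for_migration` and the 10-second interval are assumptions.

```bash
# Hypothetical helper: wait until the migration Job completes or fails.
wait_for_migration() {
  local job="job/$1-migrate"
  local state
  while :; do
    # List the condition types that are currently true. Stop if the lookup fails.
    state=$(kubectl -n cma-server get "$job" \
      -o jsonpath='{.status.conditions[?(@.status=="True")].type}') || return 2
    case "$state" in
      *Complete*) echo complete; return 0 ;;
      *Failed*) echo failed; return 1 ;;
    esac
    sleep 10  # Assumed polling interval
  done
}
```

For example, run `wait_for_migration "$server"` and rerun `helm upgrade` after it returns.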

If the migration log repeats `a migration still waits for {lock}` or `the database ended a migration's wait for {lock}`, another transaction is blocking the migration. Let that transaction finish if you can, because ending it discards its uncommitted work.

To end the blocking transaction, run `SELECT pg_terminate_backend(<pid>);` with the `pid` from the log line. If the line has no `pid`, get it from `pg_blocking_pids(pid)` on the waiting migration’s row in `pg_stat_activity`. After the Job finishes or fails, run `helm upgrade` again.
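
The following sketch shows one way to list blocking sessions with `psql` and end one of them. It assumes that you can reach the database with a connection string and that your role can see and terminate other sessions. The function names are hypothetical.

```bash
# Hypothetical helper: list each session that waits for a lock and what blocks it.
# $1 is an assumed PostgreSQL connection string.
list_blockers() {
  psql -X -d "$1" <<'SQL'
SELECT waiting.pid AS waiting_pid,
       blocker.pid AS blocking_pid,
       blocker.state,
       blocker.xact_start,
       left(blocker.query, 80) AS blocking_query
FROM pg_stat_activity AS waiting
CROSS JOIN LATERAL unnest(pg_blocking_pids(waiting.pid)) AS b(pid)
JOIN pg_stat_activity AS blocker ON blocker.pid = b.pid
WHERE waiting.wait_event_type = 'Lock';
SQL
}

# Hypothetical helper: end one session. This discards its uncommitted work.
end_blocker() {
  case "$2" in
    '' | *[!0-9]*) echo "The pid must be a number." >&2; return 1 ;;
  esac
  psql -X -d "$1" -c "SELECT pg_terminate_backend($2);"
}
```

Check `xact_start` and `blocking_query` before you pass a `blocking_pid` to `end_blocker`, so that you end only the transaction that you intend to.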

### The log says `servers of another release are still running`

Repeat the upgrade from [Stop running work](https://platform.claude.com/docs/en/managed-agents/self-hosted/upgrade#run-the-upgrade) and make sure that every server stops. A server that didn’t shut down cleanly still counts as running for 20 seconds, so wait that long before you retry. The refused migration left your database unchanged.
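
On Kubernetes, a check like this sketch can confirm that no server pods remain and then wait out the 20 seconds. It doesn’t stop the servers itself. The function name and the 5-second polling interval are assumptions.

```bash
# Hypothetical helper: return after every server pod is gone and 20 seconds have passed.
wait_for_servers_to_stop() {
  local pods
  while :; do
    # A failed lookup must not be mistaken for "no pods".
    pods=$(kubectl -n cma-server get pods -l anthropic.com/role=server -o name) || return 1
    if [ -z "$pods" ]; then
      break
    fi
    sleep 5  # Assumed polling interval
  done
  sleep 20  # Covers a server that did not shut down cleanly
}
```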

### The log says `has invalid keys`

Delete the setting that the message names and run the same command again. A message such as `'server' has invalid keys: {setting}` means that the release you’re starting has no such setting. On Kubernetes, settings are under `server.config` in the server values file.
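
To locate the setting in a long YAML file, you could extract its name from the message and search for it. This sketch reads the name that follows `has invalid keys:` in the message. The name `find_invalid_keys` is hypothetical.

```bash
# Hypothetical helper: print the lines of a YAML file that set a rejected key.
# $1 is the error message and $2 is the settings or values file.
find_invalid_keys() {
  printf '%s\n' "$1" |
    sed -n 's/.*has invalid keys: //p' |
    while read -r key; do
      grep -n "^[[:space:]]*${key}:" "$2" || echo "not found: $key"
    done
}
```

A key with the same name can appear in more than one section, so check each match and delete only the setting that the message names.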

### Helm reports a conflict on `.spec.replicas`

If `.spec.replicas` is the only field in conflict, run the same command again with `--force-conflicts`. The conflict means that something other than Helm last changed the number of replicas.
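
To see what changed the replica count, you can read the Deployment’s managed fields. This sketch assumes a Kubernetes version that records the `subresource` of each entry. The name `replica_managers` is hypothetical.

```bash
# Hypothetical helper: print each field manager that owns the replica count.
replica_managers() {
  kubectl -n cma-server get deployment "$1" --show-managed-fields \
    -o jsonpath='{range .metadata.managedFields[*]}{.manager}{"\t"}{.subresource}{"\t"}{.fieldsV1}{"\n"}{end}' |
    # Skip status entries, which track the observed count instead of .spec.replicas.
    awk -F'\t' '$2 != "status" && /f:replicas/ { print $1 }'
}
```

Pass the name of your server’s Deployment as the argument.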

### `tar` or `keep-names.sh` reports an error

The commands that [prepare the new release](https://platform.claude.com/docs/en/managed-agents/self-hosted/upgrade#before-you-upgrade) on Docker Compose overwrite the new `.env` and `compose.config.yaml` each time. Save any edits to those files and then retry in the same terminal. What you rerun depends on which command failed:

* **`tar`:** Fix the cause and rerun all the commands.
* **`keep-names.sh` or `cp`:** Do what the error says, and add database or volume names to the old `.env` only if it asks. Then, rerun only those two commands from the old Compose directory. Extracting the archive again would erase any fix to the new `docker-compose.yml`.

### Compose says that `CMA_PG_USER` is missing

Run `keep-names.sh` again to record your database and volume names in `.env`. Without them, Compose stops with `required variable CMA_PG_USER is missing a value`.

<Warning>
  During an upgrade, don’t add `CMA_PG_USER` or other names by hand unless [the script’s error](https://platform.claude.com/docs/en/managed-agents/self-hosted/troubleshooting#prepare-fails) asks for them. If you set only `CMA_PG_USER` or use a wrong volume name, the stack starts with an empty database.
</Warning>

To record the names, use a terminal that’s set up as in [Prepare the new release](https://platform.claude.com/docs/en/managed-agents/self-hosted/upgrade#before-you-upgrade):

1. Go to the old Compose directory and run `docker compose up -d`, because the script reads the old containers.

2. Run the script and overwrite the new `.env` with the result. Replace `<new-directory>` with the full path of the new Compose directory:

   ```bash
   sh "<new-directory>/keep-names.sh" && cp .env "<new-directory>/"
   ```

3. If the script failed or didn’t run when you first prepared the new release, also run `cp compose.config.yaml "<new-directory>/"`. Without your settings file, the server starts with default settings and no warning.

4. Redo your edits for the new release in each file that you overwrote.

5. From the old Compose directory, continue with [Start the new release](https://platform.claude.com/docs/en/managed-agents/self-hosted/upgrade#start-the-new-release), which stops the old stack first.
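
Steps 1 through 3 could be scripted as in this sketch, which also keeps a copy of the new files so that you can redo your edits in step 4. The function name, the `with-config` argument, and the `.saved` suffix are assumptions. Pass both directories as full paths.

```bash
# Hypothetical helper. The parentheses run the body in a subshell, so cd is not permanent.
record_names() (
  old="$1"
  new="$2"
  # Keep the first copy of each file that this might overwrite.
  for f in .env compose.config.yaml; do
    if [ -f "$new/$f" ] && [ ! -f "$new/$f.saved" ]; then
      cp -p "$new/$f" "$new/$f.saved" || exit 1
    fi
  done
  cd "$old" || exit 1
  docker compose up -d || exit 1  # The script reads the old containers
  sh "$new/keep-names.sh" || exit 1
  cp .env "$new/" || exit 1
  # Step 3 applies only if the first attempt did not copy the settings file.
  if [ "${3:-}" = "with-config" ]; then
    cp compose.config.yaml "$new/"
  fi
)
```

The saved `.env` can hold secrets, so delete it after you redo your edits.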

## Rollbacks and restores

### The log says `sealed under a different encryption key`

Give the old server the keys from your encryption key rotation and start it again. Set these variables in the `cma-server-keys` Secret (Kubernetes) or the old `.env` (Docker Compose):

* **`CMA_STORE__CREDENTIALS_ENCRYPTION_KEY`:** Use your newest encryption key.
* **`CMA_STORE__CREDENTIALS_ENCRYPTION_KEYS_RETIRING`:** For a redeploy, use the new release’s value if it has one. For a restore, use the encryption key that your server had when you took the backup.
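
On Kubernetes, one way to set both variables is a merge patch on the Secret. This sketch assumes that the Secret is in the `cma-server` namespace and that the keys contain no quotation marks or backslashes. The name `set_encryption_keys` is hypothetical.

```bash
# Hypothetical helper: $1 is the newest key and $2 is the retiring value.
set_encryption_keys() {
  # stringData takes plain text. Standard input keeps the keys out of the kubectl arguments.
  printf '{"stringData":{"%s":"%s","%s":"%s"}}' \
    CMA_STORE__CREDENTIALS_ENCRYPTION_KEY "$1" \
    CMA_STORE__CREDENTIALS_ENCRYPTION_KEYS_RETIRING "$2" |
    kubectl -n cma-server patch secret cma-server-keys --type merge --patch-file /dev/stdin
}
```

To keep the keys out of your shell history, read them into variables with `read -rs` and pass the variables.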

### The Compose log says `no encryption key is configured`

Give the old release the encryption key that you added during the upgrade. A server with a key can’t use unencrypted secrets, so these steps also encrypt any that remain:

1. Copy the `CMA_STORE__CREDENTIALS_ENCRYPTION_KEY` line from the new `.env` to the old one.

2. In the old Compose directory, run `docker compose down`.

3. In the new Compose directory, start the server and encrypt the secrets:

   ```bash
   docker compose up --build -d cma-server
   docker compose exec cma-server sh -ec '
     case "$(uname -m)" in x86_64) plat=linux_amd64 ;; aarch64) plat=linux_arm64 ;; esac
     exec "/opt/cma-server/bin/$plat/cma-server" reseal -config /etc/cma-server/config.yaml'
   ```

4. [Redeploy the old release](https://platform.claude.com/docs/en/managed-agents/self-hosted/roll-back#deploy-the-old-release-again).
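
Step 1 could look like this sketch, which replaces any existing key line in the old `.env` and leaves the other lines alone. It assumes one unindented `NAME=value` line for the key. The name `copy_encryption_key` is hypothetical.

```bash
# Hypothetical helper: $1 is the new Compose directory and $2 is the old one.
copy_encryption_key() {
  local name=CMA_STORE__CREDENTIALS_ENCRYPTION_KEY
  local line tmp
  # The "=" keeps this from matching the ..._KEYS_RETIRING variable.
  line=$(grep "^${name}=" "$1/.env") || {
    echo "No $name in $1/.env" >&2
    return 1
  }
  tmp=$(mktemp) || return 1
  awk -v prefix="${name}=" 'index($0, prefix) != 1' "$2/.env" > "$tmp" || return 1
  printf '%s\n' "$line" >> "$tmp"
  # Write through the existing file so that it keeps its owner and permissions.
  cat "$tmp" > "$2/.env" && rm "$tmp"
}
```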

### `helm upgrade` fails although the servers are ready

Check whether you need to replace an environment key. After the servers start, a Job checks each environment’s key against the database. A key created after the backup isn’t in the restored database, so the Job fails.

To confirm the cause and replace the key, follow these steps:

1. In a second terminal, set `$server` as in [Read the logs](https://platform.claude.com/docs/en/managed-agents/self-hosted/troubleshooting#read-the-logs).
2. Run the server’s `helm upgrade` again. While it waits, run `kubectl -n cma-server logs job/$server-environment-<environment-name>` in the second terminal. Take the name from `environments` in your server values file.
3. If the log says `Secret {namespace}/{name} records key {key}`, delete that Secret with `kubectl -n <namespace> delete secret <name>`. If the log shows another error, keep the Secret and fix that error instead.
4. Run the server’s `helm upgrade` once more. It recreates a deleted Secret with a new environment key.
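
For steps 2 and 3, this sketch reads the Job’s log and prints the delete command only when the log has the expected message. It prints the command instead of running it so that you can review it first. The name `print_secret_fix` is hypothetical.

```bash
# Hypothetical helper: $1 is the server name and $2 is the environment name.
print_secret_fix() {
  kubectl -n cma-server logs "job/$1-environment-$2" |
    # Capture the namespace and name from "Secret {namespace}/{name} records key {key}".
    sed -n 's|.*Secret \([^/ ]*\)/\([^ ]*\) records key .*|kubectl -n \1 delete secret \2|p' |
    sort -u
}
```

Empty output means that the message wasn’t found, so keep the Secret and read the log for another error.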

### Existing sessions fail after a rollback to 0.16.x or earlier

Start a new session, because these releases can’t always continue a session that the newer release served. Whether you can get the earlier session back depends on its error:

* **`model_request_failed_error` on every turn:** The session can continue after your next upgrade. The error says `The block is bound to a different conversation` on the Claude API or `the model request failed with status 400` on other providers.
* **`unknown_error`:** The session has ended and can’t continue.

## Sessions and tools

### A session stalls at a tool call

Check that a worker, the process that runs tools such as `bash`, is polling the session’s environment. Without one, Claude still replies, but the session waits with no error at the first call that needs a worker. The session continues when a worker runs the call.

A session also stalls when its [memory stores fail to mount](https://platform.claude.com/docs/en/managed-agents/self-hosted-sandboxes-operations#memory-stores-fail-to-mount).

### A turn ends with `tool_use_limit_reached_error`

Send a `user.message` to continue. If your client does this automatically, set a [session budget](https://platform.claude.com/docs/en/managed-agents/budgets). Without one, the session can spend an unlimited amount.

The error has two causes:

* **Too many replies in a row called tools:** The primary thread reached 500 such replies with no answer from a worker or client between them, as when an agent calls only MCP tools. You can’t change this limit.
* **Replies ran out of room during a tool call:** The error’s message begins with `This turn stopped because 5 model responses`. Ask for the work in smaller pieces.
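
A client that continues automatically could tell the two causes apart by the start of the message. In this sketch, the name `should_continue` and the default cap of 3 automatic messages are assumptions, and the cap doesn’t replace a session budget.

```bash
# Hypothetical helper: succeed if the client should send another user.message by itself.
# $1 is the error message, $2 is how many automatic messages were already sent.
should_continue() {
  local max="${3:-3}"  # Assumed cap
  case "$1" in
    # The replies ran out of room, so the work needs smaller pieces.
    "This turn stopped because 5 model responses"*) return 1 ;;
  esac
  [ "$2" -lt "$max" ]
}
```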

### A `bash` call is denied without a prompt

Have the agent write any invisible or control characters in the command as escape sequences. Some of these characters can hide text, so your server denies the call under the `always_ask` permission policy. Windows line endings and pasted non-breaking spaces are likely causes.
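
To find the character, you can print the denied command with its nonprinting bytes made visible. This sketch flags control characters other than tabs and every non-ASCII byte, which might not match the exact set that your server denies. The name `show_hidden` is hypothetical.

```bash
# Hypothetical helper: read a command on standard input and print the suspect lines.
show_hidden() {
  # In the C locale, control characters and non-ASCII bytes are not printable.
  LC_ALL=C grep -an '[^[:print:][:blank:]]' |
    LC_ALL=C sed -n l  # "l" prints those bytes as escapes and marks line ends with $
}

printf 'ls\necho hi\r\n' | show_hidden      # 2:echo hi\r$
printf 'echo\302\240hi\n' | show_hidden     # 1:echo\302\240hi$
```

The two `printf` calls also show the fix: `\r` and `\302\240` produce a carriage return and a non-breaking space from visible text.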

### An agent’s MCP tools are missing

Reconnect the MCP server. When a session can’t reach an MCP server, it continues without that server’s tools. To reconnect, follow these steps:

1. Correct the [connection or authentication failure](https://platform.claude.com/docs/en/managed-agents/mcp-connector#handle-connection-and-authentication-failures). For an MCP server inside your network, check that your server is allowed to [reach a private address](https://platform.claude.com/docs/en/managed-agents/self-hosted/mcp-servers#private-addresses).
2. Send the session a message. Your server retries most failed connections on each turn.
3. If the tools are still missing, start a new session, because your server never retries some failures. After a `401` error, give the new session a vault that holds the MCP server’s credential.

### A repository is missing from the sandbox

Look for a `session.error` event in the session and fix the cause that it names. A failed clone produces that event.

If there’s no error and you [build your own sandbox image](https://platform.claude.com/docs/en/managed-agents/self-hosted/call-the-api#build-your-own-sandbox-image), check that it runs `cma-with-repositories` before the worker. That script clones the session’s repositories.

### An agent with web tools is refused

Change the agent to fit your server’s `web_tools` settings or change those settings. Until they agree, saving the agent or starting a session with it returns a `400` error. The end of the message shows the cause:

* **Web tools are off:** The message ends with a phrase such as `web_search is turned off`. Either [turn on web tools](https://platform.claude.com/docs/en/managed-agents/self-hosted/web-tools#turn-on-web-tools) or set `"enabled": false` in the agent’s entry for that tool.
* **The agent exceeds your limits:** The message names a domain that isn’t allowed or a maximum content size. Update the agent to stay within your [limits on what agents can read](https://platform.claude.com/docs/en/managed-agents/self-hosted/web-tools#limit-web-tools).

### `web_fetch` refuses a URL

If the tool’s error is `url_not_in_prior_context`, have your client send the URL in a user message. The tool fetches only [URLs from certain sources](https://platform.claude.com/docs/en/managed-agents/self-hosted/web-tools#considerations).

If the fetch still fails, check whether the page redirects to another site. If it does, send the final URL instead.
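
You can check for a redirect with `curl`, as in this sketch. It follows only HTTP redirects, and it treats a different host name as another site, which is an assumption. The function names are hypothetical.

```bash
# Hypothetical helper: print the host name of a URL.
host_of() {
  printf '%s\n' "$1" | sed -E 's|^[a-z]+://([^/:?#]+).*|\1|'
}

# Hypothetical helper: follow redirects and report whether the host changed.
check_redirect() {
  local final
  final=$(curl -sSL -o /dev/null -w '%{url_effective}' "$1") || return 1
  if [ "$(host_of "$1")" = "$(host_of "$final")" ]; then
    echo "same host"
  else
    echo "send this URL instead: $final"
  fi
}
```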

### A scheduled deployment stops starting sessions

[Check the scheduled deployment’s runs](https://platform.claude.com/docs/en/managed-agents/self-hosted/scheduled-deployments#check-runs) for an error. The fix depends on the scheduled deployment’s state:

* **Paused:** Have its creator fix the error and unpause it. Your server pauses it when something that it uses, such as an environment or a vault, is archived or missing. A blocked MCP server host has the same effect.
* **Archived:** Create another scheduled deployment with an active agent. Your server archives a scheduled deployment whose agent is archived.
* **Active:** Fix the error that the runs report. The schedule continues, but every run fails until you do.

If there’s no error, check these causes:

* **Your servers were busy or down:** This causes [late and skipped runs](https://platform.claude.com/docs/en/managed-agents/self-hosted/scheduled-deployments#late-and-skipped-runs).
* **You use your own authorization service:** Schedules don’t run on a server that uses one.

### A deleted session’s last memory changes are missing

You can’t recover changes that the sandbox hadn’t saved. To give it time to save, follow these steps whenever you delete a session that uses a memory store:

1. [Point your client at your server](https://platform.claude.com/docs/en/managed-agents/self-hosted/call-the-api#point-your-client-at-your-server). In cURL samples, replace `https://api.anthropic.com` with `$ANTHROPIC_BASE_URL`. Otherwise, you send your credential to Anthropic.
2. Wait until the session isn’t `running`, because your server can refuse to archive a running session.
3. [Copy any `/workspace` files that you need](https://platform.claude.com/docs/en/managed-agents/self-hosted/restore-a-backup#copy-files), because archiving removes the volume.
4. [Archive the session](https://platform.claude.com/docs/en/managed-agents/session-operations#archiving-a-session).
5. Wait 2 minutes and then [delete the session](https://platform.claude.com/docs/en/managed-agents/session-operations#deleting-a-session).
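
This sketch shows the order of the calls. The function names are hypothetical. It skips step 3, so use it only after you have the files that you need.

```bash
# Hypothetical wrapper: $1 is the method and $2 is the path.
api() {
  curl -fsS -X "$1" \
    -H "x-api-key: $ANTHROPIC_API_KEY" \
    -H "anthropic-version: 2026-10-21" \
    -H "anthropic-beta: managed-agents-2026-04-01" \
    "$ANTHROPIC_BASE_URL$2"
}

# Hypothetical helper: wait, archive, give the sandbox time to save, then delete.
delete_session_safely() {
  local body
  case "${ANTHROPIC_BASE_URL:-}" in
    '' | https://api.anthropic.com*)
      echo "Set ANTHROPIC_BASE_URL to your own server first." >&2
      return 1 ;;
  esac
  while :; do
    body=$(api GET "/v1/sessions/$1") || return 1
    printf '%s' "$body" | grep -q '"status": *"running"' || break
    sleep 5
  done
  api POST "/v1/sessions/$1/archive" > /dev/null || return 1
  sleep 120  # 2 minutes for the sandbox to save memory changes
  api DELETE "/v1/sessions/$1"
}
```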

### Disk space is low on Docker Compose

If the disk is already full, [recover from the full disk](https://platform.claude.com/docs/en/managed-agents/self-hosted/troubleshooting#full-disk). Otherwise, remove session volumes with the following steps, which permanently delete their files. Don’t prune volumes instead, because that can [delete live sessions’ files](https://platform.claude.com/docs/en/managed-agents/self-hosted/sandbox-files#disk-space).

1. [Copy the files that you need](https://platform.claude.com/docs/en/managed-agents/self-hosted/restore-a-backup#copy-files) from sessions that you’ve finished with or that are past the [idle limit](https://platform.claude.com/docs/en/managed-agents/self-hosted/sandbox-files#how-long-files-last).

2. From your API client, archive the sessions that you’ve finished with.

3. If your stack has a custom project name, export it as `COMPOSE_PROJECT_NAME`.

4. From the directory that holds `docker-compose.yml`, remove the volumes of sessions that are archived or past the idle limit:

   ```bash
   docker compose exec sandbox cma-clean-workspaces now
   ```
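
To decide which sessions to copy from and archive, you can list the sessions that still have a volume. This sketch relies on the `<project>-ws-<session-id>` volume name. The name `sessions_with_volumes` is hypothetical.

```bash
# Hypothetical helper: print the ID of each session that has a volume. $1 is the project name.
sessions_with_volumes() {
  # The name filter also matches substrings, so sed keeps only names with this exact prefix.
  docker volume ls -q --filter "name=$1-ws-" | sed -n "s/^$1-ws-//p"
}
```

Run it before and after the cleanup command to see which volumes were removed.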

### Requests return a `529` error on Docker Compose

If the failing requests write data, check right away whether Docker’s disk is full, for example with `df -h` on Linux. Session volumes share that disk with the database. If the disk has room, retry the request, because your server might be under load.
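
To check the right disk, ask Docker where it stores its data, as in this sketch. It assumes that Docker runs directly on a Linux host and that volumes are in Docker’s data directory. The name `docker_disk_used` is hypothetical.

```bash
# Hypothetical helper: print how full the disk with the Docker data directory is, in percent.
docker_disk_used() {
  local root
  root=$(docker info -f '{{.DockerRootDir}}') || return 1
  # -P prints one line per file system, with the capacity in the fifth column.
  df -P "$root" | awk 'NR == 2 { sub(/%/, "", $5); print $5 }'
}
```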

On a full disk, PostgreSQL can stop within minutes, and then reads fail too. To free space and restart it, follow these steps:

<Steps>
  <Step title="Choose a volume to delete">
    From `docker system df -v`, choose the volume of a session that you no longer need. Its name is `<project>-ws-<session-id>`.
  </Step>

  <Step title="Stop the containers">
    Find that session’s container with `docker ps --filter label=cma-server.session=<session-id>` and stop it with `docker stop`, which also removes it. Do the same for any session that’s filling the disk.
  </Step>

  <Step title="Copy its files (optional)">
    Copying through a container fails on a full disk. On Linux, copy the files directly to another disk:

    ```bash
    # umask 077 makes the new archive readable only by you
    (umask 077 && sudo tar \
      -C "$(docker volume inspect -f '{{.Mountpoint}}' <volume-name>)" \
      -cf - . > <file-on-another-disk>)
    ```

    Check and unpack the copy as in [Copy the files that you need](https://platform.claude.com/docs/en/managed-agents/self-hosted/restore-a-backup#copy-files).
  </Step>

  <Step title="Delete the volume">
    <Warning>
      This step permanently deletes the volume’s files.
    </Warning>

    Run `docker volume rm <volume-name>`.
  </Step>

  <Step title="Restart the database">
    Set up the terminal where you run Compose commands:

    * Run `unset ANTHROPIC_BASE_URL ANTHROPIC_API_KEY ANTHROPIC_AUTH_TOKEN`. Otherwise, Compose passes their values to your server, which uses them for model calls.
    * If your stack uses extra Compose files, list every file in `COMPOSE_FILE`, including `docker-compose.yml` and any `docker-compose.override.yml`. For example, run `export COMPOSE_FILE=docker-compose.yml:docker-compose.egress.yml`.
    * If your stack has a custom project name, export it as `COMPOSE_PROJECT_NAME`.

    From the Compose directory, restart PostgreSQL and start the stack:

    ```bash
    docker compose restart postgres
    docker compose up -d
    ```
  </Step>

  <Step title="Keep the disk from filling again">
    If an agent’s command filled the disk, that command can run again, so immediately [interrupt the agent’s session](https://platform.claude.com/docs/en/managed-agents/events-and-streaming#interrupt-the-agent). Then, [free more disk space](https://platform.claude.com/docs/en/managed-agents/self-hosted/troubleshooting#low-disk-space).
  </Step>
</Steps>
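
If you don’t need a session’s files, stopping its container and deleting its volume could be combined as in this sketch. It permanently deletes the files and makes no copy. The name `free_session_volume` is hypothetical.

```bash
# Hypothetical helper: $1 is the project name and $2 is the session ID.
free_session_volume() {
  local ids
  ids=$(docker ps -q --filter "label=cma-server.session=$2") || return 1
  if [ -n "$ids" ]; then
    # Unquoted on purpose, so that each container ID is a separate argument.
    docker stop $ids || return 1
  fi
  docker volume rm "$1-ws-$2"  # Permanently deletes the files
}
```

If Docker reports that the volume is in use, the container might still be being removed. Wait a moment and run the function again.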

## Model gateways

### Every turn fails

Check the model gateway’s address and credential. If its log shows that it refuses part of the request, have it meet the [model gateway requirements](https://platform.claude.com/docs/en/managed-agents/self-hosted/inference-provider#model-gateway).

If your model gateway refuses streamed calls, every turn fails while streaming is on. If you can’t make it accept them, turn off streaming:

1. Raise the read timeouts of your model gateway and its proxies to match `limits.model_call_timeout` (20 minutes by default).
2. If you use a provider other than `gateway`, remove any [settings that `gateway` doesn’t accept](https://platform.claude.com/docs/en/managed-agents/self-hosted/configuration-reference#inference-provider), such as `inference.model_fallback`. Otherwise, your server won’t start. Then, [switch to the `gateway` provider](https://platform.claude.com/docs/en/managed-agents/self-hosted/inference-provider#model-gateway).
3. Set `inference.gateway.streaming` to `false` and [apply the change](https://platform.claude.com/docs/en/managed-agents/self-hosted/configuration-reference#apply-a-change-to-the-settings-file).

### Only long replies fail

Replies stream unless you use the `gateway` provider with its [`streaming` setting](https://platform.claude.com/docs/en/managed-agents/self-hosted/configuration-reference#model-gateway) off. That setting is off by default for the `bedrock-invoke` and `vertex-raw-predict` formats. The fix depends on whether your replies stream:

* **With streaming:** Turn off buffering in your model gateway or, if you can’t, [turn off streaming](https://platform.claude.com/docs/en/managed-agents/self-hosted/troubleshooting#every-turn-fails). When buffering holds a reply past `limits.stream_idle_timeout` (5 minutes by default), your server retries until the turn fails. Each attempt might be billed.
* **Without streaming:** Raise the read timeouts of your model gateway and its proxies to match `limits.model_call_timeout` (20 minutes by default).
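
The choice between the two fixes can be sketched as a small decision function. Streaming is on by default for the `anthropic-messages` gateway format and off for the other formats. The name `long_reply_fix` is hypothetical.

```bash
# Hypothetical helper: $1 is the provider, $2 is the gateway format,
# and $3 is inference.gateway.streaming (omit it if you did not set it).
long_reply_fix() {
  local streaming="${3:-}"
  if [ "$1" != gateway ]; then
    streaming=true  # Only the gateway provider can turn streaming off
  elif [ -z "$streaming" ]; then
    case "$2" in
      anthropic-messages) streaming=true ;;
      *) streaming=false ;;  # Default for other formats
    esac
  fi
  if [ "$streaming" = true ]; then
    echo "turn off buffering"
  else
    echo "raise read timeouts"
  fi
}

long_reply_fix gateway bedrock-invoke       # raise read timeouts
long_reply_fix gateway bedrock-invoke true  # turn off buffering
```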

## Next steps

<CardGroup cols={2}>
  <Card title="Roll back an upgrade" icon="arrows-clockwise" href="https://platform.claude.com/docs/en/managed-agents/self-hosted/roll-back">
    Return to the old release if you can’t fix the new one.
  </Card>

  <Card title="Differences from the hosted service" icon="arrows-left-right" href="https://platform.claude.com/docs/en/managed-agents/self-hosted/differences">
    Check whether a feature works differently on your server.
  </Card>
</CardGroup>
